# Claude for Manufacturing

**Maintenance status:** Reference implementation. Not actively maintained or monitored, and not accepting contributions. Issues and pull requests may not receive a response. This project is provided AS IS, without warranty.

Skills for the work a plant actually runs on: quoting make-to-order jobs,
writing nonconformances and 8Ds, diagnosing breakdowns and reporting the morning
numbers. Underneath all of it is one dataset, joined from the systems and
exports the plant already has.

You do not need to memorize anything. Describe what you need and the right skill
picks it up. Every skill that would change something pauses first: nothing is
applied, sent, or written to your systems without your say-so.

---

## Getting started

1. Install **Claude for Manufacturing** from the Claude plugin directory.
2. Say **"set us up"**. `onboarding` asks which ERP, CAD, maintenance and
   document systems you use and tests the four it works with. It reads whatever
   documents you have to hand, so it only asks what they don't answer, and
   learns your exports, shift pattern and vocabulary. It hands back a list of
   anything still missing, the skills each gap limits, and the options for
   connecting every other system you named.
3. From then on, just describe what you need.

**No connectors? Eleven of the twelve atomic skills still work.** Scheduled
exports are the designed path, not a fallback: a folder of CSVs runs them.
Connectors make the data fresher, but they are never mandatory.

The exception is `design-space-explore`, which generates CAD variants and so
needs a live CAD connection: **Autodesk Fusion on the desktop**, or a CAD
system connected through `custom-connector`. It has no export fallback. No MCP
server exists for SolidWorks, Creo, NX or Inventor, so a shop running one of
those has no path to that one skill. Its partner `trade-study-report` is
unaffected: it reads a variant manifest a person can fill in by hand.

### Connecting your systems

The plugin works with four connectors. Three are enabled in Claude itself and
are not declared by the plugin. NetSuite and Infor M3 are the two ERP options;
a plant connects one of them:

| System | What to do |
|---|---|
| **Microsoft 365** | Enable the Microsoft 365 connector in Claude's connector settings. Used for documents, mail and the export folder |
| **Oracle NetSuite** | Enable the Oracle NetSuite connector in Claude's connector settings. Read and write; the sign-in picks your account, so there is no account ID to enter here |
| **Infor M3** | Add your company's Infor M3 MCP server as a custom connector in Claude's connector settings, using the server address your Infor administrator gives you. The plugin only reads from it |

Only Autodesk Fusion is declared in this plugin's `.mcp.json`, so its address
is already set — but it still needs one action from you before it will connect:

| System | What to do |
|---|---|
| **Autodesk Fusion** | In the Fusion **desktop** app: *Preferences → General → API* → enable **Fusion MCP Server**. It runs locally on your machine and needs Fusion open with a document. If you changed the port from 27182, set `FUSION_MCP_PORT` |
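
If Fusion will not connect, it can help to check whether anything is listening
on the port at all. This is a minimal sketch, not part of the plugin: the port
number and `FUSION_MCP_PORT` come from the table above, while the loopback
address and both function names are assumptions.

```python
import os
import socket

DEFAULT_PORT = 27182  # the default port named in the table


def fusion_port(env=None):
    """Hypothetical helper: FUSION_MCP_PORT if set, otherwise the default."""
    env = os.environ if env is None else env
    return int(env.get("FUSION_MCP_PORT", DEFAULT_PORT))


def port_is_open(port, host="127.0.0.1", timeout=1.0):
    """Hypothetical helper: True if a TCP connection succeeds.

    Assumption: the server listens on the loopback address.
    """
    try:
        with socket.create_connection((host, port), timeout=timeout):
            return True
    except OSError:  # refused, timed out or otherwise unreachable
        return False


if __name__ == "__main__":
    port = fusion_port()
    state = "listening" if port_is_open(port) else "not reachable"
    print(f"port {port}: {state}")
```

An open port only shows that something accepted the connection. It does not
confirm that Fusion has a document open.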

### Running the morning report automatically

The morning plant pulse (chain 3 of the five) is built to run unattended: it
asks nothing, it is idempotent, and if last night's export did not land it still
runs and says so at the top. **What it needs from you is the trigger.** A plugin
cannot wake itself up, so schedule it: create a scheduled task in Cowork (or use
Claude Code's own scheduling) pointed at *"run the morning production report for
yesterday."*

Saying "morning report" yourself at 6:15am produces exactly the same page. That
is a legitimate way to start, and it is still ninety minutes a supervisor gets
back. Details in `shared/scheduling.md`.
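
Two of the properties that let it run unattended can be sketched in a few
lines: the day record is keyed by site and production day, so a second run replaces the first,
and a missing export becomes the first line instead of an error. The function,
the export names and the dict standing in for storage are hypothetical.

```python
from datetime import date


def run_pulse(store, site, day, export_dates):
    """Hypothetical sketch: build the report for `day` and store it by site and date."""
    lines = []
    for name, last_seen in sorted(export_dates.items()):
        # A missing or stale export is reported first; it does not stop the run.
        if last_seen is None or last_seen < day:
            lines.append(f"WARNING: {name} export for {day} did not land")
    lines.append(f"Morning plant pulse for {day}")
    store[f"{site}_{day.isoformat()}"] = lines  # same key on every run, so re-running overwrites
    return lines


store = {}  # hypothetical stand-in for wherever day records are kept
site = "Fairview"  # sample site
day = date(2025, 3, 4)
exports = {"production": day, "downtime": date(2025, 3, 3)}  # made-up dates
run_pulse(store, site, day, exports)
report = run_pulse(store, site, day, exports)  # second run, still one stored record
print("\n".join(report))
```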

Any system other than those four (your CMMS, MES, historian, quality system,
planning tool, a different ERP or CAD) reaches the plugin as a scheduled export
into a folder until you connect it. At the end of setup, `onboarding` reports
the options for every system you named: Limble, for example, publishes its own
MCP server. Say **"connect our CMMS"** or name the system, and
`custom-connector` works out the best available path and writes the setup steps
or the export specification for your IT team.

---

## What's in this repo

| Path | What it is |
|---|---|
| `skills/` | The seventeen skills — twelve atomic, five chains. Each `SKILL.md` is the entry point; detail is in each skill's `reference/` |
| `shared/` | Rules every skill links (approval gates, computed figures, replies and saved pages, live dashboards), the contracts in `shared/contracts/`, and the plant setup script in `shared/scripts/` |
| `.claude-plugin/`, `.mcp.json` | The plugin manifest and the one declared connector (Fusion) |

| Item | Detail |
|---|---|
| Version | 1.0.3 |
| Skills | 17 — 12 atomic, 5 chains |
| Contracts | 11 — handoffs between skills, and the records the dashboards and the plant setup keep |
| Connectors | 1 declared in `.mcp.json` — Autodesk Fusion. Also works with Microsoft 365, Oracle NetSuite and Infor M3 once you connect them in Claude |

To run it from a local checkout: `claude --plugin-dir .`, then say "set us up".

---

## What you can say today

**Set us up**
- "Set us up" · "get started" · "configure the plugin"
- "Our shifts changed" · "we added a plant" · "reconfigure"

`onboarding` tests which systems are reachable, finds the folder your scheduled
exports land in and confirms what each file is, pins down your shift pattern and
where the production day starts, learns what your plant calls things, and hands
back a list of anything still missing with the skills it limits. Unknowns are
deferred, never blocking — "I'd have to ask" is a complete answer.

**An RFQ came in**
- "An RFQ came in" · "can we quote this?" · "should we bid this job?"
- "Read this inquiry" · "what's missing from this RFQ?"

`customer-inquiry-intake` reads the RFQ in whatever shape it arrived — a drawing
package, a 40-line spreadsheet, a portal export, a phone photo of a marked-up
print, a forwarded thread where the real requirement is four messages down — and
pulls it into one consistent form where every field says which file and page it
came from. It keeps what was never stated separate from what was stated two
different ways, because those need different things from you. Then it checks the
job against what your plant can actually build, names the specific constraint if
one fails, and recommends bid or no-bid without ever deciding for you.
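
The split between "never stated" and "stated two different ways" can be
sketched like this, assuming each reading carries its file and page. The
`Reading` type, the field names and the sample values are hypothetical, not the
skill's contract.

```python
from dataclasses import dataclass


@dataclass(frozen=True)
class Reading:
    """Hypothetical record: one value and where it was found."""
    value: str
    file: str
    page: int


def classify(required, readings):
    """Label each required field and keep every source that mentions it."""
    result = {}
    for field in required:
        found = readings.get(field, [])
        distinct = {r.value for r in found}
        if not distinct:
            status = "never stated"  # ask the customer for it
        elif len(distinct) > 1:
            status = "conflict"  # ask the customer which one holds
        else:
            status = "stated"
        result[field] = (status, found)
    return result


# Made-up RFQ readings for illustration.
readings = {
    "material": [Reading("6061-T6", "drawing.pdf", 1)],
    "quantity": [Reading("500", "rfq.xlsx", 1), Reading("250", "thread.eml", 2)],
}
intake = classify(["material", "quantity", "finish"], readings)
for field, (status, sources) in intake.items():
    print(field, status, [(s.file, s.page) for s in sources])
```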

**Price this job**
- "Build the quote" · "price this job" · "what should we charge?"
- "Quote this RFQ" · "the customer came back on price"

`quote-build` shows its working: material at the price you actually paid on a
named purchase order rather than a standard cost, labor and machine time against
the routing, setup re-amortized at every quantity break so the price curve
explains itself, and margin on its own line where you can see it. It checks the
delivery date against real shop load before committing to one. When a customer
counters, it revises the quote in place with a record of what moved and why,
rather than leaving four versions in circulation.
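
A minimal sketch of the quantity-break arithmetic, assuming one blended hourly
rate and margin taken as a share of selling price. The function, its parameters
and all the figures are made up for illustration.

```python
def quote_breaks(quantities, material, run_hours, setup_hours, rate, margin):
    """Hypothetical sketch: per-piece cost lines at each quantity break."""
    rows = []
    for qty in quantities:
        run = run_hours * rate
        setup = setup_hours * rate / qty  # one setup spread over the batch
        cost = material + run + setup
        # Assumption: margin is a share of price, not a markup on cost.
        price = cost / (1 - margin)
        rows.append({
            "qty": qty,
            "material": round(material, 2),
            "run": round(run, 2),
            "setup": round(setup, 2),
            "margin": round(price - cost, 2),
            "price": round(price, 2),
        })
    return rows


# Made-up inputs: $12 material, 0.25 h run, 4 h setup, $80/h, 20% margin.
rows = quote_breaks([10, 100, 1000], 12.0, 0.25, 4.0, 80.0, 0.20)
for row in rows:
    print(row)
```

Material and run time stay flat per piece, so the fall in price across the
breaks comes from the setup line and the margin carried on it.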

**When the RFQ is a drawing**, the chain builds the part in Fusion from the
drawing's dimensions, tolerances and notes, and shows you the model, the
tolerance reading and the operation list for a yes. It then derives setup hours
and cycle time per operation: from the CAM toolpath where your cutting data is
on file, and from the features otherwise.

Every operation on the internal sheet names where its hours came from (a
current routing, closed-job actuals, the design, or first principles), the
spread, and how far two sources disagree. Actuals that look like backflushed
standards are flagged and never outrank the design. Hours, ranges and basis
labels never reach the customer's quote.

Without Fusion it still runs, a rung down that ladder of sources, and says so.
A part close to one you already make starts from that part's model, saved as a
new document so the original is never touched; a 3D STEP file is read rather
than rebuilt; and written specs with no drawing give a budgetary estimate,
never a firm quote.
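
One way to picture how an operation's hours get their basis label. The four
sources rank in the order they are listed, and actuals flagged as probable
backflushed standards never outrank the design; the function name is
hypothetical.

```python
# Sources rank in the order the README lists them, best available first.
ORDER = ["routing", "actuals", "design", "first principles"]


def pick_hours(estimates, backflushed=False):
    """Return (basis, hours, relative gap to the next-ranked source)."""
    order = list(ORDER)
    if backflushed:
        # Flagged actuals drop below the design.
        order.remove("actuals")
        order.insert(order.index("design") + 1, "actuals")
    ranked = [source for source in order if source in estimates]
    if not ranked:
        raise ValueError("no source of hours for this operation")
    basis = ranked[0]
    gap = None
    if len(ranked) > 1:
        gap = abs(estimates[basis] - estimates[ranked[1]]) / estimates[basis]
    return basis, estimates[basis], gap


# Made-up hours, with the actuals flagged as probable backflushed standards.
flagged = True
basis, hours, gap = pick_hours({"actuals": 2.0, "design": 2.5}, flagged)
print(basis, hours, gap)
```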

**We found bad parts**
- "Write up this nonconformance" · "raise an NCR" · "we found bad parts"
- "The inspector rejected this lot" · "a customer is complaining about a part"

`ncr-writeup` writes the nonconformance against the specific requirement it
violates, cited to a document and a page rather than asserted. It reasons out
how many parts are actually suspect and shows that reasoning, places every one
of them across all five locations — including the ones nobody has checked yet,
which it will not let read as clear — and searches your prior NCRs at the moment
of writing to tell you whether this has happened before and whether the last fix
held. If any of those parts are already at a customer, it drafts the
notification against its contractual clock without being asked.
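
A minimal sketch of why an unchecked location cannot read as clear: "nobody
looked" is stored differently from "looked and found zero". The five location
names are the ones in the NCR contract; the function and the counts here are
hypothetical placeholders.

```python
# The five containment locations.
LOCATIONS = ["at_customer", "in_transit", "wip_at_machine",
             "installed_at_customer", "finished_goods"]


def containment(suspect_total, counts):
    """`counts` holds only the locations someone has actually checked."""
    return {
        # A location absent from `counts` reads "not checked", never zero.
        "status": {loc: counts.get(loc, "not checked") for loc in LOCATIONS},
        "unaccounted": suspect_total - sum(counts.values()),
        "notify_customer": counts.get("at_customer", 0)
        + counts.get("installed_at_customer", 0) > 0,
    }


# Made-up lot: 120 suspect parts, three locations checked so far.
report = containment(120, {"wip_at_machine": 0, "finished_goods": 70,
                           "at_customer": 30})
print(report)
```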

**Why did this happen?**
- "Root cause" · "why did this happen?" · "write the 8D" · "CAPA"
- "Investigate this nonconformance" · "the customer wants a corrective action report"

`root-cause-capa` puts your sensor history, inspection measurements, maintenance
records and prior tickets on one timeline — after checking that the clocks in
those systems actually agree, and refusing to draw a correlation when they
don't. It computes the control charts and the clustering rather than eyeballing
them, then gives you ranked candidate causes with the evidence against each one
as well as for it, and the cheapest test that would settle which is right. It
drafts D1 through D5 and D7 of the 8D, and leaves D6 (implement and validate the
fix) and D8 (close out and recognize the team) empty, because those record
things that have not happened yet.
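
The clock check and a computed control chart might look like this. The sketch
uses a standard individuals chart (mean ± 2.66 × average moving range) as one
common choice; the chart type, the two-minute tolerance, the function names and
the data are all assumptions.

```python
from datetime import datetime, timedelta
from statistics import mean


def clocks_agree(pairs, tolerance=timedelta(minutes=2)):
    """`pairs` are timestamps of the same event in two systems.

    Assumption: two minutes of skew is acceptable. No pairs means no evidence.
    """
    return bool(pairs) and all(abs(a - b) <= tolerance for a, b in pairs)


def individuals_limits(values):
    """Lower limit, center line and upper limit of an individuals chart."""
    center = mean(values)
    mr_bar = mean([abs(b - a) for a, b in zip(values, values[1:])])
    return center - 2.66 * mr_bar, center, center + 2.66 * mr_bar


# Made-up data: one system logs the same stop an hour later than the other.
pairs = [(datetime(2025, 3, 4, 6, 0), datetime(2025, 3, 4, 7, 0))]
may_correlate = clocks_agree(pairs)

baseline = [10.0, 10.2, 9.9, 10.1, 9.8, 10.0]
low, center, high = individuals_limits(baseline)
signals = [x for x in [10.1, 10.9] if not low <= x <= high]
print(may_correlate, signals)
```

The chart uses one system's data, so it still stands when the clocks disagree;
only the cross-system correlation is withheld.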

**Source this part**
- "Source this part" · "send an RFQ to suppliers" · "get quotes on this"
- "We need an alternate supplier" · "who else can make this?"

`supplier-quote-request` builds the package that goes out to suppliers and, more
usefully, tells you exactly what a complete package needed that it could not
find. It mandates the shape the bids come back in — unit price at each quantity,
tooling priced separately, lead time split — so you can actually compare them
instead of spending an afternoon normalizing three different formats. It stops
outright if the drawing revision in your library disagrees with your ERP, and it
says so loudly when a part turns out to have exactly one qualified supplier.

Then it runs the loop: candidates from your approved supplier list, one draft
email per supplier for your buyer to send, a tracker that chases the quiet ones
without ever closing the event on them, each bid read into one shape with what
it left out listed, and a side-by-side comparison per quantity break with a
recommendation. It never awards. When your buyer decides, it records who and
when, and the winning price flows into the quote as a sourced outside-processing
line.
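
Pricing tooling separately matters because the cheapest bid can change from one
quantity break to the next. A minimal sketch, assuming tooling is spread over a
single order; the bid shape, supplier names and prices are hypothetical.

```python
def compare(bids, quantities):
    """Rank complete bids per quantity and list what each bid left out."""
    ranking, gaps = {}, {}
    for qty in quantities:
        priced = []
        for name, bid in bids.items():
            unit, tooling = bid["unit"].get(qty), bid["tooling"]
            if unit is None:
                gaps.setdefault(name, set()).add(f"unit price at {qty}")
            if tooling is None:
                gaps.setdefault(name, set()).add("tooling")
            if unit is not None and tooling is not None:
                # Assumption: tooling is amortized over this one order.
                priced.append((round(unit + tooling / qty, 2), name))
        ranking[qty] = sorted(priced)  # cheapest first; nothing is awarded
    return ranking, gaps


# Made-up bids. None means the supplier left the field out.
bids = {
    "A": {"unit": {100: 5.0, 1000: 4.0}, "tooling": 500.0},
    "B": {"unit": {100: 8.0, 1000: 6.0}, "tooling": 0.0},
    "C": {"unit": {100: 4.0}, "tooling": None},
}
ranking, gaps = compare(bids, [100, 1000])
print(ranking, gaps)
```

Supplier C has the lowest unit price at 100 but is left unranked, since a
missing tooling figure is not the same as free tooling.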

**A machine is down**
- "The machine is down" · "what's wrong with cell 3?" · "diagnose this"
- "Why does this keep failing?" · "which machines are hurting us most?"

`breakdown-diagnosis` reads the sensor window before the failure, the machine's
repair history including the notes your technicians actually wrote when they
closed those tickets, photos of what they can see, and the manufacturer's
troubleshooting tree — then ranks the likely causes with the cheapest test that
tells them apart. Safety implications always come first. It drafts the
preventive-maintenance change that would stop it happening again, and in batch
mode it ranks every machine by how much pain it is causing you.
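
A sketch of ranking machines two ways, by total downtime minutes
and by failure frequency. The ticket shape and the figures are made up for
illustration.

```python
from collections import defaultdict


def rank_machines(tickets):
    """Hypothetical sketch: minutes down and failures per machine, worst first."""
    minutes = defaultdict(int)
    failures = defaultdict(int)
    for machine, minutes_down in tickets:
        minutes[machine] += minutes_down
        failures[machine] += 1
    by_minutes = sorted(minutes.items(), key=lambda item: item[1], reverse=True)
    by_frequency = sorted(failures.items(), key=lambda item: item[1], reverse=True)
    return by_minutes, by_frequency


# Made-up tickets: (machine, minutes down).
tickets = [("press", 120), ("lathe", 30), ("lathe", 40)]
by_minutes, by_frequency = rank_machines(tickets)
print(by_minutes)
print(by_frequency)
```

Here the press ranks first by minutes down (120 against 70), while the lathe
ranks first by frequency (two failures against one).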

**The morning production report**
- "Morning report" · "production report" · "how did we do yesterday?"
- "What's our OEE?" · "downtime report" · "what's late?"

`daily-production-report` builds what a supervisor otherwise spends 60 to 90
minutes assembling by hand: output against plan, OEE with its three components
shown separately, the downtime log ranked both by minutes and by how often
things stopped, scrap and downtime in dollars rather than counts, what moved
since last week, and the exceptions that need a decision today. For each
exception it drafts one specific schedule move and traces what it displaces.
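
A minimal sketch of the OEE split and the two downtime rankings, using the
standard definition (availability × performance × quality). The function names
and the shift figures are made up, and your plant's rules for planned time may
differ.

```python
from collections import Counter


def oee(planned_min, down_min, ideal_cycle_min, total, good):
    """Return the three components alongside their product."""
    run_min = planned_min - down_min
    availability = run_min / planned_min
    performance = ideal_cycle_min * total / run_min
    quality = good / total
    return availability, performance, quality, availability * performance * quality


def rank_downtime(stops):
    """Rank stop reasons by total minutes and by number of stops."""
    minutes, count = Counter(), Counter()
    for reason, duration in stops:
        minutes[reason] += duration
        count[reason] += 1
    return minutes.most_common(), count.most_common()


# Made-up shift: 480 planned minutes and four stops.
stops = [("jam", 5), ("jam", 4), ("jam", 6), ("spindle", 45)]
a, p, q, overall = oee(480, sum(d for _, d in stops), 0.5, 756, 720)
by_minutes, by_count = rank_downtime(stops)
print(f"A {a:.1%}  P {p:.1%}  Q {q:.1%}  OEE {overall:.1%}")
print(by_minutes, by_count)
```

The two rankings disagree on this data: one long spindle stop leads by minutes,
while jams lead by frequency.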

Run as the morning pulse, it publishes one **Operations Command Center**
dashboard per site to your Claude artifact store on the first run and updates
that same page every run after — today's numbers, plus 14- and 30-day trends
built from the days it has stored. The NCR and 8D skills keep a **Quality
Register** dashboard the same way: every open corrective action, customer
notification clocks first. Both are private until you share them, and a run
says "updated" only when the publish actually returned.

**Pull the data together**
- "Pull the data together" · "consolidate the exports" · "build the dataset"
- "Join production to the ERP" · "why don't these numbers match?"

`data-consolidate` reads your export folder plus whatever is connected, joins it
on the identifiers you already have — part number, production work order, sales
order, lot, asset, supplier — and hands back one workbook plus a report naming
every record that did not match and what to do about it.

It works with no connector at all. Scheduled exports are the designed path, not
a fallback.
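
A minimal sketch of a join that names its misses on both sides instead of
dropping them. The column names, the two inline exports and the function are
hypothetical, and it assumes each work order appears once in the ERP export.

```python
import csv
import io

# Made-up exports standing in for two files in the export folder.
PRODUCTION = "work_order,good_qty\nWO-1,90\nWO-2,40\nWO-9,10\n"
ERP = "work_order,part\nWO-1,P-100\nWO-2,P-200\nWO-3,P-300\n"


def join(production, erp, key):
    """Return matched rows plus (source, key) for every record left over."""
    # Assumption: `key` is unique in the ERP export.
    index = {row[key].strip(): row for row in erp}
    matched, unmatched, seen = [], [], set()
    for row in production:
        value = row[key].strip()
        if value in index:
            matched.append({**index[value], **row})
            seen.add(value)
        else:
            unmatched.append(("production", value))
    unmatched += [("erp", value) for value in index if value not in seen]
    return matched, unmatched


matched, unmatched = join(
    csv.DictReader(io.StringIO(PRODUCTION)),
    csv.DictReader(io.StringIO(ERP)),
    "work_order",
)
print(len(matched), unmatched)
```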

**Explore the design space**
- "Explore the design space" · "generate variants" · "run a parameter sweep"
- "Try different wall thicknesses" · "vary this and see what happens"

`design-space-explore` generates a batch of CAD variants directly in Fusion
by applying changed parameters to the model you already have open. It never
designs from scratch and never touches the base model. It first checks
whether what you want to vary actually drives the geometry, and stops
before generating anything if it doesn't. Before it runs a single
variant it shows you the resulting count and waits for a yes, because a
live CAD connection makes 3,000 variants as easily as 30. Every variant,
including the ones that failed to regenerate, comes out in the shape
`trade-study-report` will read.
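
A full-factorial sweep multiplies the number of values per parameter. A sketch
of the count-then-confirm step for that kind of sweep; the parameter names,
values and functions are hypothetical and nothing here calls Fusion.

```python
from itertools import product
from math import prod


def variant_count(sweep):
    """Number of variants in a full-factorial sweep."""
    return prod(len(values) for values in sweep.values())


def variants(sweep, approved):
    """Return parameter sets only after an explicit yes."""
    if not approved:
        return []
    return [dict(zip(sweep, combo)) for combo in product(*sweep.values())]


# Hypothetical parameters.
small = {"wall_mm": [2.0, 2.5, 3.0, 3.5, 4.0], "ribs": [2, 3, 4, 5, 6, 7]}
large = {**small, "fillet_mm": list(range(1, 11)), "boss_mm": list(range(5, 15))}
print(variant_count(small), variant_count(large))  # 30 3000
```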

**Which design should we pick?**
- "Compare these options" · "write the trade study" · "which design should we pick?"
- "Score these against the requirements" · "how sensitive is this decision to the weighting?"

`trade-study-report` turns a filled-in matrix and whatever analysis exists
into a ranked, cited comparison — never inventing a score for a cell nobody
filled in. It runs the sensitivity analysis every time, not just when
someone asks: where the winner flips, which criterion the decision actually
rests on, and whether an option never wins under any plausible weighting.
An option that fails a hard requirement is disqualified outright, not
marked down. The memo it writes names what was ruled out and why, and the
risks that are still open even in the option it recommends.
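
A minimal sketch of the sensitivity sweep, assuming a weighted sum over two
criteria where higher scores are better. The scoring method, the criteria, the
option names and the scores are all hypothetical.

```python
def sweep(options, steps=10):
    """Vary the weight on cost from 0 to 1 and record each winner."""
    # A failed hard requirement or an empty cell keeps an option out of scoring.
    eligible = {
        name: o for name, o in options.items()
        if o["meets_hard_reqs"] and None not in (o["cost"], o["stiffness"])
    }
    winners = []
    for i in range(steps + 1):
        w = i / steps
        # Assumption: weighted sum, with the two weights adding to 1.
        scores = {
            name: w * o["cost"] + (1 - w) * o["stiffness"]
            for name, o in eligible.items()
        }
        winners.append((w, max(scores, key=scores.get)))
    flips = [(a, b) for a, b in zip(winners, winners[1:]) if a[1] != b[1]]
    never_wins = set(eligible) - {name for _, name in winners}
    return flips, never_wins, set(options) - set(eligible)


# Made-up matrix. None is a cell nobody filled in.
options = {
    "A": {"cost": 9, "stiffness": 3, "meets_hard_reqs": True},
    "B": {"cost": 5, "stiffness": 8, "meets_hard_reqs": True},
    "C": {"cost": 4, "stiffness": 4, "meets_hard_reqs": True},
    "D": {"cost": 10, "stiffness": 10, "meets_hard_reqs": False},
    "E": {"cost": 7, "stiffness": None, "meets_hard_reqs": True},
}
flips, never_wins, excluded = sweep(options)
print(flips, never_wins, excluded)
```

On this data the winner flips from B to A between cost weights of 0.5 and 0.6,
C never wins, and D is out despite having the best scores.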

**We use a system you don't support**
- "Connect our ERP" · "we use SAP" · "can you reach our MES?"
- "Set up a connector for this" · "our system isn't supported"

`custom-connector` works down a seven-tier ladder (vendor MCP, community
MCP, a scoped API wrapper, a read-only database view, a Zapier bridge,
screen automation as a last resort, or a scheduled export) and stops at
the highest rung that actually works. Most of the time the vendor already
ships an MCP server without much publicity and nothing needs building: an
admin just has to turn it on. It checks that first, not last. Whatever it
reaches, it maps onto the same dataset every other skill already reads, so
nothing downstream changes. Credentials never touch the conversation, and
it tells you exactly how the connection will eventually break before it
hands it over.
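
The ladder walk reduces to "first rung that passes its check wins". A sketch,
assuming the rungs rank in the order listed; the function and the sample set of
working rungs are hypothetical.

```python
# Assumption: rungs rank in the order the README lists them.
LADDER = [
    "vendor MCP",
    "community MCP",
    "scoped API wrapper",
    "read-only database view",
    "Zapier bridge",
    "screen automation",
    "scheduled export",
]


def best_rung(works):
    """Call `works` on each rung from the top and stop at the first pass."""
    return next((rung for rung in LADDER if works(rung)), None)


# Made-up system that offers a database view and a nightly export.
available = {"read-only database view", "scheduled export"}
choice = best_rung(lambda rung: rung in available)
print(choice)  # read-only database view
```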

---

## The skills

**Core (3):** `data-consolidate` · `onboarding` · `custom-connector`

**Sales (2):** `customer-inquiry-intake` · `quote-build`

**Quality (2):** `ncr-writeup` · `root-cause-capa`

**Supply chain (1):** `supplier-quote-request`

**Operations (2):** `breakdown-diagnosis` · `daily-production-report`

**Design (2):** `design-space-explore` · `trade-study-report`

### The five chains, all running

| Chain | Path |
|---|---|
| RFQ to quote | customer-inquiry-intake → data-consolidate → design step in Fusion → quote-build, four gates |
| Inspection to CAPA | ncr-writeup → root-cause-capa |
| Morning plant pulse *(scheduled)* | data-consolidate → daily-production-report |
| Breakdown to next report | breakdown-diagnosis → daily-production-report |
| Supplier escape to alternate source | ncr-writeup → root-cause-capa → supplier-quote-request |

Morning plant pulse is the only one with no approval gates anywhere in it —
it writes to no system of record (its dashboard lives in your own artifact
store), which is precisely why it is safe to run unattended overnight.

---

## The systems it runs on

The plugin works with four connectors: Microsoft 365 for documents, mail and the
export landing folder; Oracle NetSuite or Infor M3 for the ERP records; and
Autodesk Fusion for CAD and CAM. [Getting started](#getting-started) has what
each one needs.

Microsoft 365, NetSuite and Infor M3 are connectors you enable in Claude, so
the plugin declares none of them; NetSuite's and M3's addresses are specific
to your account. Infor M3 gives the plugin no standard cost, quote history or
routings; the skills say so and use their fallbacks
(`shared/erp-connectors.md`). Fusion is declared in `.mcp.json` at a local
address, because its MCP server runs inside the desktop app on your machine
rather than in the cloud.

A maintenance system, an MES, or a different ERP or CAD system is named during
setup and runs on exports. Where the vendor publishes an MCP server (Limble
does), `custom-connector` adds it when you choose.

Anything else reaches the plugin as a scheduled file export, which is how most
manufacturing data moves anyway. A plant that cannot give you an API can almost
always give you a nightly CSV, because it is already producing one for somebody's
spreadsheet.

---

## How it keeps you safe

- **Nothing is applied without a yes.** Corrections to your data are proposed,
  shown, and applied only on approval. Coding a fix and applying it are two
  separate decisions.
- **No invented numbers.** A figure that cannot be read is reported as
  unreadable, never guessed. An empty result is reported as empty, never as
  zero.
- **Freshness is a headline.** If an export stopped running three weeks ago, you
  are told at the top, not in a footnote.
- **Your data stays yours.** Skills read what they need for the run and write
  only what you approve. Microsoft 365 is read-only by default, so outputs come
  back to you as files and pages you place yourself — except the two
  dashboards, which live privately in your own Claude artifact store.
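
The "no invented numbers" rule comes down to keeping three outcomes apart:
unreadable, empty and a real zero. A minimal sketch, with a hypothetical helper
and made-up cells.

```python
import math


def total(cells):
    """Hypothetical helper: sum text cells without guessing."""
    if not cells:
        return "empty"  # no rows came back, which is not zero
    try:
        values = [float(cell) for cell in cells]
    except ValueError:
        return "unreadable"  # one bad cell makes the total untrustworthy
    if not all(math.isfinite(v) for v in values):
        return "unreadable"  # float() accepts "nan" and "inf"
    return sum(values)


print(total([]))             # empty
print(total(["12", "1?4"]))  # unreadable
print(total(["0", "0"]))     # 0.0
```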
