# Absent is not zero, and stale is not current

**Shared across the plugin.** Reading a gap in the data as a real value is the
single most common way a manufacturing skill produces a confident wrong answer.

The shape of it is always the same. A file did not land, a row did not match, a
field came back empty, or an export stopped running three weeks ago. The skill
reads that hole as a fact about the plant rather than a fact about the data. The
answer that comes out is clean, confident, and wrong in the direction that hides
the problem, which is the worst direction, because nothing looks like it needs
checking.

Two reasons this bites harder here than in most domains:

1. **A plant has no single database.** It has five to eight systems bought at
   different times by different departments, and the same physical thing carries
   a different identifier in each one. Joins fail constantly, and a failed join
   looks like an absence.
2. **Most of the data arrives as a file on a schedule.** Scheduled exports stop
   running silently. Nothing errors. The folder just stops getting newer, and
   every number downstream keeps being reported as if it were today's.
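
The failed join can be sketched in a few lines. This is a minimal illustration,
assuming a hypothetical crosswalk from ERP part numbers to a quality system's
own IDs; the function, identifiers and counts are all made up. The point is that
a part that did not match is returned as unmatched, never as zero scrap.

```python
def scrap_by_part(erp_parts, quality_scrap, crosswalk):
    """Hypothetical helper: join ERP parts to scrap counts via a crosswalk.

    Returns (matched, unmatched) so a failed join stays visible.
    """
    matched, unmatched = {}, []
    for part in erp_parts:
        quality_id = crosswalk.get(part)
        if quality_id is None or quality_id not in quality_scrap:
            # No identifier or no row: we could not see it, which is not zero.
            unmatched.append(part)
        else:
            matched[part] = quality_scrap[quality_id]
    return matched, unmatched


# Illustrative data only: P-200 has a recorded zero, P-300 has no crosswalk entry.
matched, unmatched = scrap_by_part(
    ["P-100", "P-200", "P-300"],
    {"Q100": 4, "Q200": 0},
    {"P-100": "Q100", "P-200": "Q200"},
)
print(matched)    # {'P-100': 4, 'P-200': 0}
print(unmatched)  # ['P-300']
```

A lookup with a default of `0` would have made P-200 and P-300 look identical.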

---

## The rule

**Before reporting any figure, ask what would make it look like this if the
plant were fine, and what would make it look like this if the data were broken.
If you cannot tell the two apart, say so instead of picking one.**

---

## Stale is not current

**Freshness is a headline, never a footnote.** Every skill that reads an export
states, up front, what each source's timestamp is and what window it covers. An
export that is weeks old and unnoticed is the normal failure, not the exotic one.

- **If last night's export did not land, say so at the top of the output.**
  Only a safety implication goes above it. A production report built on stale
  data is worse than no production report, because it gets believed and acted
  on.
- **Never silently reuse yesterday's file** in place of one that is missing.
- **Partial data is reported as partial.** When one line's or one system's
  export is missing, report on what is there and name what is not. Do not let a
  section quietly shrink.
- **Windows that do not overlap cannot be joined.** A production export covering
  1–31 August and an ERP pull covering 1 August–3 September will manufacture
  mismatches out of nothing. Check window overlap before anything else, because
  it explains most large mismatch counts.
- **A timestamp from the future is not fresh, it is untrusted.** A source
  whose created, modified or transaction dates fall after the run time has a
  clock that is ahead or data seeded wrong. That is a critical freshness
  finding: name the source and its latest such timestamp, and state no age or
  "as of" for it. A due or promised date in the future is a commitment, not a
  freshness finding.
- **Export-sourced data is named as export-sourced.** When a system that could
  have been live is being read from a file instead, say which, so nobody assumes
  they are looking at this morning.
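
One way to turn these rules into a headline per source is sketched below. The
function name, the 26-hour threshold, the wording and the dates are assumptions
for illustration; `latest` is taken to be the newest created, modified or
transaction timestamp (never a due date), or `None` when the file did not land.

```python
from datetime import datetime, timedelta, timezone


def freshness_headline(name, latest, run_time, max_age):
    """Hypothetical helper: one up-front freshness line for an exported source."""
    if latest is None:
        # Missing file: say so, and do not fall back to an older one.
        return f"{name}: export MISSING, not reported"
    if latest > run_time:
        # Future timestamp: name it, but state no age and no "as of".
        return f"{name}: UNTRUSTED, timestamp {latest.isoformat()} is after the run time"
    age = run_time - latest
    label = "STALE" if age > max_age else "current"
    return f"{name}: {label}, export as of {latest:%Y-%m-%d} ({age.days} days old)"


utc = timezone.utc
run_time = datetime(2025, 9, 2, 6, 0, tzinfo=utc)
max_age = timedelta(hours=26)  # assumed: nightly export plus some slack

# Illustrative sources only.
sources = {
    "production": None,
    "erp": datetime(2025, 9, 5, 0, 0, tzinfo=utc),
    "inspection": datetime(2025, 8, 14, 2, 0, tzinfo=utc),
}
headlines = [
    freshness_headline(name, latest, run_time, max_age)
    for name, latest in sources.items()
]
print("\n".join(headlines))
# production: export MISSING, not reported
# erp: UNTRUSTED, timestamp 2025-09-05T00:00:00+00:00 is after the run time
# inspection: STALE, export as of 2025-08-14 (19 days old)
```

The future check runs before any age is computed; otherwise a negative age would
pass the threshold and read as the freshest source of all.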

---

## Absent is not zero

1. **An empty section reads as good news.** A missing "open maintenance work
   orders" line reads as "no open maintenance," not as "we could not see it."
   Say which one it is, every time.
2. **No searchable history is not the absence of a problem.** When there are no
   prior records to check, report "no searchable history available." Silence
   reads as "no recurrence," which is a much stronger claim than the evidence
   supports.
3. **No prior history is not evidence of a one-off.** A new part or a new
   process has nothing to recur against. State that, rather than reporting a
   first occurrence as an isolated one.
4. **A constrained or paginated call describes its own slice, never the whole.**
   Totals come from an unconstrained source, or they are labelled as partial.
5. **A summary is a convenience, not a source.** When a payload offers both a
   summary and the rows it was computed from, total the rows.
6. **Zero and absent are different facts, and most systems conflate them.**
   Work out which is plausible, and say so if you cannot tell. A part with
   genuinely zero production is possible; a field the customer never populated
   is far more common.
7. **A duplicate key is never resolved silently.** The same production work
   order appearing twice with different quantities is a finding. Surface both.
8. **Two counts that disagree by an order of magnitude are a finding, not a
   rounding error.** One of them is measuring something else. Say which was used
   and why.
9. **Never narrow scope to make a number look better.** When traceability is
   incomplete (no lot recorded, no operation stamped), the suspect scope gets
   wider, not narrower, and the output says why it had to widen.
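
Rules 4 to 7 can be combined into one totalling step. A minimal sketch, assuming
hypothetical `work_order` and `qty` fields and a `complete` flag the caller sets
to `False` for a constrained or paginated read; leaving duplicated orders out of
the total is one possible choice, not the only one.

```python
from collections import defaultdict


def total_quantity(rows, summary_total=None, complete=True):
    """Hypothetical helper: total the rows and return (total, partial, findings)."""
    by_order = defaultdict(list)
    for row in rows:
        # .get() gives None for an unpopulated field, keeping it distinct from 0.
        by_order[row["work_order"]].append(row.get("qty"))

    usable, findings = [], []
    for order, values in by_order.items():
        if len(values) > 1:
            findings.append(f"duplicate {order}: {values}")  # surface every value
        elif values[0] is None:
            findings.append(f"no quantity recorded for {order}")
        else:
            usable.append(values[0])

    # Nothing usable means no total, not a total of zero.
    total = sum(usable) if usable else None
    partial = not complete or len(usable) < len(by_order)
    if summary_total is not None and summary_total != total:
        findings.append(f"summary says {summary_total}, rows total {total}")
    return total, partial, findings


# Illustrative rows only.
rows = [
    {"work_order": "WO-1", "qty": 120},
    {"work_order": "WO-2", "qty": 0},
    {"work_order": "WO-3"},
    {"work_order": "WO-4", "qty": 50},
    {"work_order": "WO-4", "qty": 55},
]
total, partial, findings = total_quantity(rows, summary_total=225)
print(total, partial)  # 120 True
print("\n".join(findings))
# no quantity recorded for WO-3
# duplicate WO-4: [50, 55]
# summary says 225, rows total 120
```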

---

## Units and custom fields

Two plant-specific versions of the same mistake:

- **Units differ and nothing announces it.** Each versus box of twelve, inches
  versus millimetres, pounds versus kilograms. Detect the unit-of-measure column
  and flag a mismatch rather than silently summing across it. A total computed
  across two units is not a total.
- **Customers add their own fields, and a missing one is not a failure.**
  NetSuite in particular is heavily customised per account. Never hard-fail on a
  custom field that is not present. Fall back, and report what could not be
  read.
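
Both can be handled in one pass, as in this sketch. The `qty`, `uom` and
`custom_lot_code` field names and the unit codes are hypothetical, not any
vendor's schema. It keeps one total per unit and notes what could not be read
instead of failing.

```python
from collections import defaultdict


def totals_by_unit(rows, custom_fields=()):
    """Hypothetical helper: return per-unit totals and notes on gaps."""
    totals = defaultdict(int)
    for row in rows:
        # A row with no unit gets its own bucket rather than an assumed unit.
        totals[row.get("uom") or "unit not recorded"] += row["qty"]

    notes = []
    if len(totals) > 1:
        notes.append("mixed units, not summed: " + ", ".join(sorted(totals)))
    for field in custom_fields:
        # A missing custom field is reported, never raised as an error.
        missing = sum(1 for row in rows if field not in row)
        if missing:
            notes.append(f"could not read {field} on {missing} of {len(rows)} rows")
    return dict(totals), notes


# Illustrative rows only: EA is each, BX12 is a box of twelve.
rows = [
    {"qty": 24, "uom": "EA", "custom_lot_code": "L-9"},
    {"qty": 3, "uom": "BX12"},
    {"qty": 10, "uom": "EA"},
]
totals, notes = totals_by_unit(rows, custom_fields=["custom_lot_code"])
print(totals)  # {'EA': 34, 'BX12': 3}
print("\n".join(notes))
# mixed units, not summed: BX12, EA
# could not read custom_lot_code on 2 of 3 rows
```

A blind sum here would report 37, which is neither a count of pieces nor a count
of boxes.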

---

## Time is a correctness problem, not a formatting one

Cross-system timestamp alignment is the highest-risk correctness issue in this
plugin, and it belongs here because a misaligned timestamp is a hole that looks
like a value.

- **Different systems record time differently.** Some record local plant time,
  some UTC, and some a naive timestamp with no zone at all. Two systems can
  place the same event an hour apart and neither is wrong about its own clock.
- **When the declared time configuration and the observed data disagree, report
  it.** Do not pick one. A real clock skew is a finding worth surfacing to the
  plant's IT.
- **Refuse to correlate across sources whose alignment cannot be established.**
  A spurious correlation presented confidently is worse than no correlation,
  because it closes an investigation.
- **A window that does not cover the event is not evidence about the event.** Do
  not reason from adjacent data as if it were the event.
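
A possible gate in front of any cross-source correlation is sketched below. It
assumes some events are already known to be the same in both systems, and uses
the median offset between those pairs as the observed skew; that technique, the
function names, the five-minute tolerance and the fixed UTC-5 plant zone are all
assumptions for illustration.

```python
from datetime import datetime, timedelta, timezone
from statistics import median


def to_utc(ts, declared_zone):
    """Return ts in UTC, or None when a naive timestamp has no declared zone."""
    if ts.tzinfo is not None:
        return ts.astimezone(timezone.utc)
    if declared_zone is None:
        return None  # guessing a zone would turn a hole into a value
    return ts.replace(tzinfo=declared_zone).astimezone(timezone.utc)


def check_alignment(pairs, zone_a, zone_b, tolerance):
    """Hypothetical helper: return (safe_to_correlate, reason)."""
    offsets = []
    for a, b in pairs:
        a_utc, b_utc = to_utc(a, zone_a), to_utc(b, zone_b)
        if a_utc is None or b_utc is None:
            return False, "naive timestamp with no declared zone"
        offsets.append((a_utc - b_utc).total_seconds())
    if not offsets:
        return False, "no shared events to establish alignment"
    skew = median(offsets)
    if abs(skew) > tolerance.total_seconds():
        # Report the disagreement; do not shift either source to hide it.
        return False, f"observed skew of {skew / 60:+.0f} min against declared zones"
    return True, "aligned"


utc = timezone.utc
plant = timezone(timedelta(hours=-5))  # assumed declared zone for system A
# Illustrative pairs: system A is naive, system B is UTC.
pairs = [
    (datetime(2025, 8, 14, 8, 0), datetime(2025, 8, 14, 14, 0, tzinfo=utc)),
    (datetime(2025, 8, 14, 9, 30), datetime(2025, 8, 14, 15, 31, tzinfo=utc)),
    (datetime(2025, 8, 14, 11, 0), datetime(2025, 8, 14, 17, 0, tzinfo=utc)),
]
result = check_alignment(pairs, plant, utc, timedelta(minutes=5))
print(result)  # (False, 'observed skew of -60 min against declared zones')
```

The fixed offset only keeps the sketch self-contained. A real plant zone would
more likely be a `zoneinfo.ZoneInfo`, so daylight saving changes are applied.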

---

## Saying it well

The plant person does not need the mechanism. They need to know which numbers to
trust and what to go fix.

> *"Production and the ERP agree on 412 of 447 work orders. The other 35 are all
> from 1–3 September, which the production export does not cover yet, so this is
> a window gap, not a data problem. Re-run after tonight's export."*

Not "35 mismatches found," which is true and useless.

> *"The inspection export last refreshed on 14 August, nineteen days ago. Every
> quality figure below is as of that date. Worth checking whether that scheduled
> job is still running."*

One sentence, and they know exactly how much to trust the number.
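
The work-order example can only be said that way if the mismatches were first
split by whether both sources cover their date. A minimal sketch of that split,
assuming inclusive date windows; the function name, work-order IDs and year are
hypothetical.

```python
from datetime import date


def split_mismatches(mismatches, window_a, window_b):
    """Hypothetical helper: return (real, window_gap) lists of work orders.

    mismatches maps work order to date; windows are inclusive (start, end) pairs.
    """
    # The shared window; if the two do not overlap, start > end and nothing is inside.
    start = max(window_a[0], window_b[0])
    end = min(window_a[1], window_b[1])
    real, window_gap = [], []
    for order, day in mismatches.items():
        (real if start <= day <= end else window_gap).append(order)
    return real, window_gap


production = (date(2025, 8, 1), date(2025, 8, 31))
erp = (date(2025, 8, 1), date(2025, 9, 3))
# Illustrative mismatches only.
mismatches = {
    "WO-7": date(2025, 9, 1),
    "WO-8": date(2025, 9, 3),
    "WO-9": date(2025, 8, 20),
}
real, window_gap = split_mismatches(mismatches, production, erp)
print(real)        # ['WO-9']
print(window_gap)  # ['WO-7', 'WO-8']
```

Only `real` needs someone to go and look; `window_gap` needs a re-run after the
next export.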

When something genuinely cannot be determined, say that and stop. **A named gap
is useful; a fabricated zero is worse than silence**, because it gets acted on,
and these outputs go to customers, auditors and quality managers.
