# Artifact style — the house look

**Shared across the plugin.** One visual system so every page a skill produces
reads as the same product. Read this before building any HTML artifact; do not
invent a new palette per skill.

**The point is not decoration.** These are operating tools for a plant: a data
quality report, a morning production report, a bad-actor ranking, a cost-basis
sheet. Legible and defensible beats flashy. No hero banners, no marketing
gradients. A shop drawing, not a landing page.

---

## The constraint that shapes everything

**Microsoft 365 is read-only by default.** Write access is an admin opt-in and
Teams has no write path at all. No skill may assume it can post a message or
write a file back into M365.

So every deliverable is produced **in the conversation** and the user places it
themselves. An artifact is a thing they open, read, and save or forward. It is
never something the plugin filed away on their behalf.

**The one exception is the two live dashboards**, Operations and the Quality
Register, which are published to the user's own Claude artifact store and
updated in place, per `live-dashboard.md`. That store is not M365 and not a
system of record. Everything on this page applies to them unchanged.

---

## When to use an artifact, and when not to

Reach for a page when the output is something the user will **refer back to,
print, take into a meeting, or hand to someone else**. A data quality report, a
morning production report, a ranked diagnosis, a scored comparison. Skip it for
a single number or a one-line answer; the chat reply is the deliverable and a
page wrapped around one sentence is noise.

**The artifact is additive, never a replacement.** The user still gets the short
answer in chat. The page is where they go for the full picture.

**Three kinds of output, and only one of them is an artifact:**

| Output | Form | Why |
|---|---|---|
| A report, dashboard, or ranked analysis | HTML artifact, this style | Read at a glance, referred back to |
| A dataset | XLSX workbook, tab per entity | Meant to be filtered, pivoted, and checked |
| A controlled document | The plant's own template | An NCR, an 8D, a quote, a supplier RFQ package and a trade study memo all have a plant-specific or customer-specific shape, captured during `onboarding`. Never restyle a controlled document into the house look. |

That last row matters. A quality manager's 8D goes to a customer in a
contractual format. House-styling it would be wrong, not nicer.

---

## Design tokens

Every color and font is a CSS custom property. Components never carry a literal
hex, so one override point recolors the whole page correctly.

```css
:root {
  --ink: #1A1D21;          /* primary text, graphite */
  --paper: #F2F3F5;        /* page background, cool grey */
  --paper-raised: #FFFFFF; /* card surfaces sitting on --paper */
  --line: #D6D9DD;         /* hairline borders and rules */
  --accent: #1F5C8B;       /* primary accent, drawing blue */
  --accent-soft: #E4EDF4;  /* accent tint for pills and highlights */

  /* Semantic, never repurposed as branding */
  --good: #2E7248;
  --good-soft: #E3EFE7;
  --warn: #A8641A;
  --warn-soft: #F7EBDA;
  --critical: #A93226;
  --critical-soft: #F9E9E7;

  --font-display: 'IBM Plex Sans Condensed', 'Arial Narrow', sans-serif;
  --font-body: 'IBM Plex Sans', -apple-system, BlinkMacSystemFont, sans-serif;
  --font-mono: 'IBM Plex Mono', 'SF Mono', Consolas, monospace;

  --text-xs: 0.75rem;   --text-sm: 0.875rem;  --text-base: 1rem;
  --text-lg: 1.125rem;  --text-xl: 1.375rem;  --text-2xl: 1.75rem;
  --text-3xl: 2.25rem;
}

@media (prefers-color-scheme: dark) {
  :root:not([data-theme="light"]) {
    --ink: #E8EAEC;
    --paper: #15181B;
    --paper-raised: #1D2126;
    --line: #2E343A;
    --accent: #6BA8D4;
    --accent-soft: #1B2C39;
    --good: #6FBF88;
    --good-soft: #1B2E22;
    --warn: #D9A15C;
    --warn-soft: #33271A;
    --critical: #DE8378;
    --critical-soft: #35201E;
  }
}

:root[data-theme="dark"] {
  --ink: #E8EAEC;
  --paper: #15181B;
  --paper-raised: #1D2126;
  --line: #2E343A;
  --accent: #6BA8D4;
  --accent-soft: #1B2C39;
  --good: #6FBF88;
  --good-soft: #1B2E22;
  --warn: #D9A15C;
  --warn-soft: #33271A;
  --critical: #DE8378;
  --critical-soft: #35201E;
}
```
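
A minimal sketch of how the page base can consume these tokens. The line height
and the use of `--accent` for links are assumptions, not house rules.

```css
/* Base rules read tokens only; no literal hex appears outside the token blocks. */
body {
  margin: 0;
  background: var(--paper);
  color: var(--ink);
  font-family: var(--font-body);
  font-size: var(--text-base);
  line-height: 1.5; /* assumption: not specified by the house style */
}

/* Assumption: links take the accent color. */
a { color: var(--accent); }
```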

**Fonts load from Google Fonts**, the one host the artifact sandbox allows:

```html
<link rel="preconnect" href="https://fonts.googleapis.com">
<link href="https://fonts.googleapis.com/css2?family=IBM+Plex+Sans+Condensed:wght@500;600&family=IBM+Plex+Sans:wght@400;500;600&family=IBM+Plex+Mono:wght@500&display=swap" rel="stylesheet">
```

---

## Type

- **Display** for page titles and section headers only, weight 600.
- **Body** for everything read as prose.
- **Mono** for every number that sits in a column: counts, quantities, minutes,
  currency, part numbers, work order numbers, dates in a table. Pair with
  `font-variant-numeric: tabular-nums`. Part numbers and work order numbers are
  identifiers, not prose, and they belong in mono so `PN-4471-B` and `PN-4471-8`
  are distinguishable at a glance.
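
The three roles can be sketched as follows. `.num` is the class the table
examples on this page already use; the heading-to-size mapping, and treating
`h3` as a section header, are assumptions.

```css
/* Display: titles and section headers, weight 600. */
h1, h2, h3 {
  font-family: var(--font-display);
  font-weight: 600;
}
/* Assumption: which size token each heading level takes. */
h1 { font-size: var(--text-2xl); }
h2 { font-size: var(--text-xl); }
h3 { font-size: var(--text-lg); }

/* Body: anything read as prose. */
p, li { font-family: var(--font-body); }

/* Mono: column numbers and identifiers. 500 is the only mono weight loaded. */
.num, code {
  font-family: var(--font-mono);
  font-weight: 500;
  font-variant-numeric: tabular-nums;
}
```

Longhand properties are deliberate here: the `font` shorthand resets
`font-variant-numeric` to `normal`, so a shorthand placed after it would drop
the tabular figures.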

---

## Layout — the panel pattern

Content sits in bordered panels (`--paper-raised` on `--paper`,
`1px solid var(--line)`, `border-radius: 4px`). Panels stack with `gap`, not
margin. Wide tables get their own `overflow-x: auto` wrapper so the page never
scrolls sideways.

```css
.panel {
  background: var(--paper-raised);
  border: 1px solid var(--line);
  border-radius: 4px;
  padding: 1.5rem;
}
.page {
  display: flex;
  flex-direction: column;
  gap: 1.25rem;
  max-width: 900px;
  margin: 0 auto;
  padding: 2rem 1.5rem;
}
```
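
A minimal sketch of that table wrapper, using the `.table-scroll` class name
from the markup on this page. Stretching the table to full width is an
assumption.

```css
/* The wrapper scrolls, so a wide table never widens the page. */
.table-scroll { overflow-x: auto; }

/* Assumption: a narrow table fills its panel; a wide one overflows the wrapper. */
.table-scroll table { width: 100%; }
```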

---

## Components

### Header

Every artifact opens the same way: the plant or site name, the page's job in one
line, and when it was generated. No hero, no illustration. Use the plant's own
vocabulary for areas and shifts, per the config profile `onboarding` captures.

```html
<header class="page-header">
  <div>
    <h1>Data Quality Report</h1>
    <p class="meta">Fairview Plant · Generated Sep 8, 2026 06:12</p>
  </div>
</header>
```
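
One plausible styling for this markup. The bottom rule, the spacing, and the
opacity on `.meta` are assumptions; the token set has no muted text color, so
the sketch dims `--ink` rather than adding one.

```css
.page-header {
  border-bottom: 1px solid var(--line); /* assumption: hairline under the header */
  padding-bottom: 0.75rem;              /* assumption */
}
.page-header h1 { margin: 0; }
.page-header .meta {
  margin: 0.25rem 0 0;       /* assumption */
  font-size: var(--text-sm); /* assumption */
  color: var(--ink);
  opacity: 0.75;             /* assumption: quieter without a new color */
}
```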

**A live dashboard's header carries two clocks**, in place of the single
"Generated" line: when this version was published, and how fresh the data
under it is. They differ, and a reader needs both to know whether a stale
number is the run's fault or the export's.

```html
<p class="meta">Fairview Plant · Updated Sep 1, 2026 04:12 · data as of Sep 1, 2026 03:52</p>
```

"Updated" is printed only on a page that was published in that run. The same
page offered in the conversation instead says *Generated [timestamp] · data as
of [timestamp]*, per `live-dashboard.md`.

### Freshness banner — required on anything built from an export

**This is the one component that is not optional.** Any page built on
export-sourced data opens with it, before the numbers, per
`absent-is-not-zero.md`. It states each source, when it last refreshed, and the
window it covers. A source that is stale or missing takes a `--critical` or
`--warn` pill and is listed first.

```html
<div class="panel freshness">
  <h2>Sources</h2>
  <div class="table-scroll">
    <table>
      <thead><tr><th>Source</th><th>Last refreshed</th><th>Covers</th><th>Status</th></tr></thead>
      <tbody>
        <tr>
          <td>Inspection export</td>
          <td class="num">Aug 14</td>
          <td class="num">Aug 1–14</td>
          <td><span class="status status--critical">19 days stale</span></td>
        </tr>
        <tr>
          <td>NetSuite</td>
          <td class="num">Sep 8 06:10</td>
          <td class="num">Aug 1 – Sep 8</td>
          <td><span class="status status--good">Live</span></td>
        </tr>
      </tbody>
    </table>
  </div>
</div>
```

Never render this section empty. A source that could not be read is a row with a
status, not an omission.
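
The banner needs little beyond `.panel`. A small sketch, with every value an
assumption; stale-first order comes from the row order in the markup, not from
CSS.

```css
/* Assumption: a compact heading so the banner does not outrank the page title. */
.freshness h2 {
  margin: 0 0 0.75rem;
  font-size: var(--text-lg);
}

/* Assumption: keep timestamps, date windows and status pills on one line each. */
.freshness .num,
.freshness .status {
  white-space: nowrap;
}
```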

### Stat tile

The one number that matters, large, with a plain line under it. The context line
is what makes it useful; a number alone is not an answer.

```html
<div class="stat-tile">
  <div class="stat-figure">412 / 447</div>
  <div class="stat-label">Work orders joined</div>
  <p class="stat-context">35 unmatched, all inside a known export window gap.</p>
</div>
```

`.stat-figure` uses `--font-mono`, `--text-3xl`, `tabular-nums`.
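
A sketch of the tile. The `.stat-figure` font, size and numerals follow the rule
above; the line height, the label and context sizes, and the spacing are
assumptions.

```css
.stat-figure {
  font-family: var(--font-mono);
  font-weight: 500; /* the only mono weight loaded */
  font-size: var(--text-3xl);
  font-variant-numeric: tabular-nums;
  line-height: 1.1; /* assumption */
}

/* Assumption: label and context sizes and spacing. */
.stat-label {
  font-size: var(--text-sm);
  font-weight: 600;
}
.stat-context {
  margin: 0.25rem 0 0;
  font-size: var(--text-sm);
}
```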

### Status pill

A small rectangular stamp with a slight radius, uppercase, letter-spaced.
Semantic colors only, never the accent.

```html
<span class="status status--good">Matched</span>
<span class="status status--warn">Review</span>
<span class="status status--critical">Blocking</span>
```

```css
.status {
  display: inline-block;
  padding: 0.15rem 0.55rem;
  border-radius: 2px;
  font: 600 var(--text-xs) var(--font-body);
  text-transform: uppercase;
  letter-spacing: 0.04em;
}
.status--good { background: var(--good-soft); color: var(--good); }
.status--warn { background: var(--warn-soft); color: var(--warn); }
.status--critical { background: var(--critical-soft); color: var(--critical); }
```

### Table

Hairline row dividers, no heavy grid. Numbers and identifiers right-aligned in
`--font-mono`. Wrap in `.table-scroll`.

**Always show example rows, never only counts.** A count tells someone a problem
exists; an example row tells them what it is. Two or three real rows per finding.
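
The divider and alignment rules can be sketched as follows. Cell padding and
text size are assumptions. The mono face for `.num` cells follows the Type
section.

```css
table {
  border-collapse: collapse;
  font-size: var(--text-sm); /* assumption */
}

/* Horizontal hairlines only, no vertical grid. */
th, td {
  padding: 0.5rem 0.75rem; /* assumption */
  border-bottom: 1px solid var(--line);
  text-align: left;
}
tbody tr:last-child td { border-bottom: none; }

td.num { text-align: right; }
```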

### Floor schematic

The plant's floor, redrawn: one inline SVG built in code, numbers baked in,
`viewBox` from the layout's `Aspect`, `width: 100%` inside an
`overflow-x: auto` wrapper. Rules and states are in
`../skills/daily-production-report/reference/floor-schematic.md`.

- **Zones** are `--paper-raised` rectangles (or outline polygons) with a
  `--line` stroke and the zone name in `--text-sm`, `--ink`.
- **Machines** are boxes filled with the state's soft token and stroked with
  its strong one: `--good`, `--warn`, `--critical`; *No data*, *OEE N/A* and
  *mapping not confirmed* use `--paper` with a dashed `--line` stroke.
- **Each box prints its state word** (`OK`, `WATCH`, `POOR`, `DOWN`,
  `NO DATA`, `OEE N/A`, `UNCONFIRMED`) beside its name and figures, in
  `--font-mono`, never below `--text-xs`. Color is never the only signal.
- **The caption** under it names the density mode, the active OEE cutoffs,
  *"State as of the last export, [timestamp]. Not live."* and *"Positions are
  approximate."*

```html
<figure class="floor">
  <div class="floor-scroll"><svg viewBox="0 0 1600 1000" role="img" aria-label="Fairview floor view">…</svg></div>
  <figcaption>Full view · good at or above 75%, poor below 60% (defaults, not confirmed for this plant) · State as of the last export, Aug 31, 2026 23:00. Not live. Positions are approximate.</figcaption>
</figure>
```
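
SVG text scales with the `viewBox`, so `--text-xs` set inside a 1600-unit
drawing renders well below `--text-xs` on a 900px page. One way to hold the
minimum, sketched for the `viewBox` above: the 800px minimum width, the stroke
values, and the `.zone`, `.zone-name`, `.machine` and `.machine-label` class
names are hypothetical.

```css
.floor { margin: 0; }
.floor-scroll { overflow-x: auto; }

/* Assumption: 800px / 1600 units means the drawing never scales below 0.5. */
.floor svg { display: block; width: 100%; min-width: 800px; height: auto; }

/* Hypothetical class names from here on. Stroke width 2 renders as 1px at 0.5. */
.floor .zone { fill: var(--paper-raised); stroke: var(--line); stroke-width: 2; }
.floor .machine { stroke-width: 2; }
.floor .machine--good { fill: var(--good-soft); stroke: var(--good); }
.floor .machine--warn { fill: var(--warn-soft); stroke: var(--warn); }
.floor .machine--critical { fill: var(--critical-soft); stroke: var(--critical); }

/* No data, OEE N/A, mapping not confirmed: paper fill, dashed line stroke. */
.floor .machine--unknown {
  fill: var(--paper);
  stroke: var(--line);
  stroke-dasharray: 8 6; /* assumption */
}

/* Doubled sizes cancel the 0.5 minimum scale. */
.floor .zone-name {
  fill: var(--ink);
  font-size: calc(var(--text-sm) * 2);
}
.floor .machine-label {
  fill: var(--ink);
  font-family: var(--font-mono);
  font-size: calc(var(--text-xs) * 2);
}
```

A different `viewBox` width needs the minimum width and the multiplier
recomputed together.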

### Proposal block — for anything awaiting a yes

Where a skill proposes a correction it will not apply without approval, the
proposal is visible on the page as well as in chat: what was found, what the fix
would do, how many records it affects, and what it would change them to.

```html
<div class="panel proposal">
  <span class="status status--warn">Awaiting approval</span>
  <h3>Strip revision suffix</h3>
  <p>37 records match if the <code>Rev 2</code> suffix is stripped from the
     quality export's part numbers. Revision data exists on that side only and
     would be preserved in a separate column.</p>
</div>
```
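
A sketch of one way to set the block apart from ordinary panels. The left rule
in `--warn` and the spacing are assumptions; the pill already carries the state
in words.

```css
/* Assumption: a warn-colored edge to match the "Awaiting approval" pill.
   Declared after .panel so it overrides that border's left side. */
.panel.proposal { border-left: 3px solid var(--warn); }

/* Assumption: spacing. */
.proposal h3 { margin: 0.75rem 0 0.25rem; }
.proposal p { margin: 0; }
```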

### Footer

Quiet, small, `--text-xs`:

```html
<footer class="page-footer">Generated by <strong>data-consolidate</strong> — Manufacturing</footer>
```
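
A minimal sketch; only the `--text-xs` size comes from the rule above, and the
hairline, padding and opacity are assumptions.

```css
.page-footer {
  font-size: var(--text-xs);
  border-top: 1px solid var(--line); /* assumption */
  padding-top: 0.75rem;              /* assumption */
  opacity: 0.75;                     /* assumption: quiet without a new color */
}
```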

---

## Both themes, always

Follow the token structure exactly: bare `:root` for light, the
`prefers-color-scheme` query guarded by `:not([data-theme="light"])`, and
`:root[data-theme="dark"]` repeating the values so an explicit toggle wins in
either direction.
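
The same three-rule shape, reduced to a single property. Setting `color-scheme`
is an assumption, not part of the token set; it lets browser-drawn parts such as
the table wrapper's scrollbar follow the active theme.

```css
/* 1. Default: light. Also applies when data-theme="light" is set. */
:root { color-scheme: light; } /* assumption: color-scheme is not a house token */

/* 2. The system prefers dark and the page has not been forced to light. */
@media (prefers-color-scheme: dark) {
  :root:not([data-theme="light"]) { color-scheme: dark; }
}

/* 3. Forced to dark, whatever the system prefers. */
:root[data-theme="dark"] { color-scheme: dark; }
```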

---

## What not to do

- **Do not deliver the page twice.** Publish the artifact; never also hand over
  the same content as a downloadable `.html`. A published dashboard is not
  also pasted into the conversation; the run reports its URL. The only file
  that ships next to an artifact is a genuinely different deliverable the skill
  already promises, such as the XLSX dataset or the pulse's short Operations
  page.
- **Do not house-style a controlled document.** An NCR, an 8D, a quote or a
  supplier RFQ package uses the plant's or the customer's template.
- **Do not invent a new palette per skill.**
- **Do not add a hero, an illustration, or marketing copy.**
- **Do not skip the freshness banner** on anything built from an export.
- **Do not render a count without an example row.**
- **Do not skip dark mode.**
- **Do not let this rule grow SKILL.md files.** A skill's delivery step is one
  line: "Render the report using the house artifact style," linking to
  `shared/artifact-style.md` relative to the skill's own folder, and naming the
  components it uses. All CSS and component detail stays here.
