# Computed figures — a number is printed, never retyped

**Shared across the plugin.** Every skill that reports a number follows this.

The failure this rule exists to stop has two shapes. In the first, the skill
does the work correctly, then writes the summary from memory. The summary says
"eleven maintenance records" where the data holds six, "3.1× the control limit"
where the division gives 2.36, and "five orders" where the file has six, the
missed one being the customer's own order. Each figure is stated with total
confidence, and each is the first thing a quality manager or an estimator will
check.

A second shape sits next to it: the confident absence. "The sister machine has
no bearing history." "There is no PM plan in the library." Each was said after
one search, about a record that was there.

---

## The rule

**Every count, total, ratio, percentage and "N of M" in user-facing output is
produced by code run over the data in this session, and printed from that
result. A number is never retyped, rounded from memory, or paraphrased.**
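
A minimal sketch of "printed, never retyped," assuming a hypothetical orders
export with `order_id` and `status` columns. The rows are invented for
illustration. The point is that the sentence is assembled from the computed
values, so it cannot disagree with the data.

```python
import csv
import io

# Hypothetical stand-in for an orders export; columns and rows are invented.
ORDERS_CSV = """order_id,status
A-1,late
A-2,on_time
A-3,late
A-4,on_time
A-5,on_time
A-6,on_time
"""

orders = list(csv.DictReader(io.StringIO(ORDERS_CSV)))
late = [row for row in orders if row["status"] == "late"]

# The count, the total and the percentage all come from the two lists above.
late_count = len(late)
total = len(orders)
late_pct = f"{100 * late_count / total:.1f}%"

# The sentence interpolates the results; no digit in it is typed by hand.
summary = f"{late_count} of {total} orders are late ({late_pct})."
print(summary)  # 2 of 6 orders are late (33.3%).
```

Rounding happens once, in the format specifier, so every place that quotes the
percentage quotes the same string.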

**A negative claim ("has no history," "no plan exists," "not in the file")
cites the exact query or filter that returned nothing.** Where the search tool
may be incomplete (SharePoint search under-reports), enumerate the folder
instead, or say *"not found by search"* rather than *"does not exist."* Those
are different claims, and an empty search earns only the first.
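
One way to keep the two claims apart is to let the method choose the wording.
In this sketch `Lookup`, `describe` and the file names are hypothetical, and a
strict substring match stands in for a search tool that misses a file. It is
not how SharePoint search works internally.

```python
from dataclasses import dataclass


@dataclass(frozen=True)
class Lookup:
    """Hypothetical record of one attempt to find something."""

    query: str        # the exact query or filter that was run
    hits: int         # how many items it returned
    exhaustive: bool  # True only if every item in the folder was listed


def describe(subject: str, lookup: Lookup) -> str:
    """Word the claim no more strongly than the method allows, citing the query."""
    if lookup.hits > 0:
        return f"{subject}: {lookup.hits} found ({lookup.query})"
    if lookup.exhaustive:
        return f"{subject}: not in the enumerated folder ({lookup.query})"
    return f"{subject}: not found by search ({lookup.query})"


# Invented folder contents.
folder = ["PM-Plan_VF4.docx", "Work instructions.docx"]

# Stand-in for an incomplete search: the hyphen in the file name defeats it.
searched = Lookup(
    query='search "PM plan"',
    hits=sum("pm plan" in name.lower() for name in folder),
    exhaustive=False,
)

# Listing every file and matching each word separately finds the document.
listed = Lookup(
    query='folder enumerated; name contains "pm" and "plan"',
    hits=sum("pm" in name.lower() and "plan" in name.lower() for name in folder),
    exhaustive=True,
)

print(describe("PM plan", searched))  # PM plan: not found by search (search "PM plan")
print(describe("PM plan", listed))
```

Even the exhaustive branch scopes its claim to the folder that was listed.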

---

## The figures block — a required part of the output

A rule that says "check your numbers" is a rule nobody can see being skipped.
So the check is an output, not an intention.

**Every run that reports a number emits a figures block**, produced by code,
before the prose that uses it. One row per figure:

| Figure | Value | Computed from | Filter or query |
|---|---|---|---|
| Maintenance records, HAAS-VF4-02 | 9 | maintenance export | `asset_id == "HAAS-VF4-02"` |
| Sibling records mentioning "bearing" | 2 (LMB-13781, LMB-14022, both HAAS-VF4-05) | maintenance export | same model, `notes` contains "bearing" |
| Measured ÷ upper control limit | 1.87 | inspection export | measured and limit both from the same computation |
| PM plan documents found | 0 — **not found by search** | M365 library | search "PM plan"; folder not enumerated |
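
A block in this layout could be produced as sketched here. The `asset_id` and
`notes` fields come from the table above; `record_id`, the sample rows and
every function name are assumptions for illustration.

```python
from dataclasses import dataclass


@dataclass(frozen=True)
class Figure:
    """One row of the figures block (hypothetical structure)."""

    name: str
    value: str
    source: str
    query: str


def count_equal(name, rows, source, field, wanted):
    """Count rows where field equals wanted; the query text uses the same arguments."""
    hits = [row for row in rows if row[field] == wanted]
    return Figure(name, str(len(hits)), source, f'`{field} == "{wanted}"`')


def count_containing(name, rows, source, field, word):
    """Count case-insensitive matches and list their IDs so a reader can look them up."""
    ids = [row["record_id"] for row in rows if word.lower() in row[field].lower()]
    value = f"{len(ids)} ({', '.join(ids)})" if ids else "0"
    return Figure(name, value, source, f'`{field}` contains "{word}"')


def render(figures):
    """Return the figures as a markdown table with one row per figure."""
    lines = [
        "| Figure | Value | Computed from | Filter or query |",
        "|---|---|---|---|",
    ]
    lines += [f"| {f.name} | {f.value} | {f.source} | {f.query} |" for f in figures]
    return "\n".join(lines)


# Invented rows standing in for a maintenance export.
records = [
    {"record_id": "R-1", "asset_id": "HAAS-VF4-02", "notes": "Spindle warm-up check"},
    {"record_id": "R-2", "asset_id": "HAAS-VF4-02", "notes": "Coolant top-up"},
    {"record_id": "R-3", "asset_id": "HAAS-VF4-05", "notes": "Bearing noise at startup"},
]

source = "maintenance export"
figures = [
    count_equal("Maintenance records, HAAS-VF4-02", records, source,
                "asset_id", "HAAS-VF4-02"),
    count_containing('Records mentioning "bearing"', records, source,
                     "notes", "bearing"),
]
print(render(figures))
```

The filter text is built from the same arguments that ran the filter, so the
last column cannot drift from what was actually executed.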

With the block in place, three things must hold, and a reader can check all
three without re-running anything:

1. **The prose quotes the block.** A number that appears in the narrative, a
   table or a headline appears in the block with the same value. A number in
   the prose with no row in the block is a defect.
2. **A ratio comes from the same computation as its parts.** Do not compute a
   control limit in code and then divide by it in your head.
3. **A subtotal reconciles to its total in the block itself.** If 126 records
   matched, the exact-match and normalized-match rows add to 126, and each row
   equals the sum of its classes. A block that does not add up is fixed before
   anything is written from it.
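
The three checks above can also be sketched in code. The function names, the
sample values and the split of 126 into subtotals are hypothetical. The limit
here is assumed to be the mean plus three sample standard deviations, chosen
only to show a ratio returned together with its parts, not as the method any
skill uses.

```python
import re
from statistics import mean, stdev

# A standalone integer or decimal; digits inside IDs such as HAAS-VF4-02 are skipped.
NUMBER = re.compile(r"(?<![\w.-])\d+(?:\.\d+)?(?![\w-])")


def unquoted_numbers(prose, block_values):
    """Check 1: return numbers in the prose that have no matching block value."""
    return [n for n in NUMBER.findall(prose) if n not in block_values]


def ratio_figures(baseline, measured):
    """Check 2: return the ratio and both of its parts from one computation."""
    limit = mean(baseline) + 3 * stdev(baseline)  # assumed limit definition
    return {
        "measured": f"{measured:.2f}",
        "limit": f"{limit:.2f}",
        "ratio": f"{measured / limit:.2f}",  # divides the unrounded values
    }


def reconciliation_errors(total, rows):
    """Check 3: rows maps a name to (subtotal, class counts); return any mismatches."""
    errors = []
    if sum(subtotal for subtotal, _ in rows.values()) != total:
        errors.append(f"subtotals do not add to {total}")
    for name, (subtotal, classes) in rows.items():
        if sum(classes) != subtotal:
            errors.append(f"{name}: classes do not add to {subtotal}")
    return errors


# Invented sample values.
ratio = ratio_figures([9.0, 10.0, 11.0], 19.5)
matches = {"exact": (100, [60, 40]), "normalized": (26, [20, 6])}
block_values = {"126", "100", "26", *ratio.values()}

prose = "126 records matched. HAAS-VF4-02 measured 1.50 times the limit in 11 runs."

print(ratio["ratio"])                         # 1.50
print(reconciliation_errors(126, matches))    # []
print(unquoted_numbers(prose, block_values))  # ['11']
```

The pattern sees digits only. A spelled-out count such as "eleven" or a value
with a thousands separator would still need a reader's eye or a wider pattern.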

Where the skill already emits "the structured data behind the report," the
figures block is part of it. Where the output is a controlled document going to
a customer or supplier, the block stays on the internal side.
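
A minimal sketch of that split, assuming a hypothetical `split_outputs` helper,
invented key names and a caller that already knows whether the recipient is
external. The block is always kept; only its destination changes.

```python
def split_outputs(document, structured_data, figures, external):
    """Return (what the recipient gets, what stays on the internal side)."""
    # The figures block joins the structured data behind the report.
    internal = {**structured_data, "figures": figures}
    sent = {"document": document}
    if not external:
        # Internal readers also receive the data the document was written from.
        sent["structured_data"] = internal
    return sent, internal


# Invented sample content.
figures = [{"figure": "Orders in file", "value": "6"}]
data = {"source": "orders export"}

to_customer, kept = split_outputs("Report text", data, figures, external=True)
to_team, _ = split_outputs("Report text", data, figures, external=False)

print(sorted(to_customer))  # ['document']
print(sorted(to_team))      # ['document', 'structured_data']
```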

---

## When no code can be run

Some sessions have no code execution. There, a count is made by reading, and
the output says so: **"counted by reading, not computed — verify before
relying on it,"** on the block and beside any figure that matters. Never
present a hand count as a computed one. This is `absent-is-not-zero.md` applied
to the method rather than the data: an unverified number named as unverified is
useful, and one dressed as computed is worse than none.

---

## What this does not change

- A figure that cannot be read is still reported as unreadable. The block
  carries the row with the reason, never a guess.
- Rates, whether read from an `MFG_*` variable or the plant profile, follow
  `secret-config.md`. The block names the source; the value appears only where
  the audience rule allows.
- Computing a figure is not applying a fix. Anything that changes data still
  needs an explicit yes first.
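
The first two points can be sketched as row builders. The helper names and the
wording of the placeholder values are this example's own. The audience rule
itself lives in `secret-config.md` and is reduced here to a `may_show` flag.

```python
from decimal import Decimal, InvalidOperation


def reading_row(name, raw, source):
    """Return the parsed value, or an 'unreadable' row that carries the reason."""
    try:
        value = Decimal(raw.strip())
    except InvalidOperation:
        value = None
    if value is None or not value.is_finite():
        return {"figure": name, "value": "unreadable", "source": source,
                "reason": f"cell contains {raw!r}, not a number"}
    return {"figure": name, "value": str(value), "source": source}


def rate_row(name, value, source, may_show):
    """Always name the source; show the value only when may_show is True."""
    # source names an MFG_* variable or the plant profile.
    if value is None:
        return {"figure": name, "value": "not set", "source": "none found"}
    return {"figure": name, "value": value if may_show else "withheld",
            "source": source}


# Invented inputs.
garbled = reading_row("Bore diameter", "12.5O", "inspection export")
hidden = rate_row("Shop rate", "95.00", "plant profile", may_show=False)

print(garbled["value"])                   # unreadable
print(hidden["value"], hidden["source"])  # withheld plant profile
```

The garbled cell ends in a letter O. It is reported as found rather than
corrected to a zero, because that correction would be a guess.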
