# Handoff contracts

**A chain is not its steps. It is the joins between them, and the joins are where
the wrong answers live.**

Each file here defines the shape one skill emits and another consumes. They exist
as their own artifacts, separate from either skill, because a contract owned by
its producer drifts toward whatever the producer found convenient, and the
consumer discovers the drift in production.

---

## The contracts

| Contract | Emitted by | Consumed by | Chain |
|---|---|---|---|
| [consolidated-dataset.md](consolidated-dataset.md) | `data-consolidate` | Every data-dependent skill; the mapping target for `custom-connector` | 1, 3 |
| [intake-form.md](intake-form.md) | `customer-inquiry-intake` | `quote-build` | 1 |
| [ncr.md](ncr.md) | `ncr-writeup` | `root-cause-capa` | 2, 5 |
| [supplier-caused-flag.md](supplier-caused-flag.md) | `root-cause-capa` | `supplier-quote-request` | 5 |
| [downtime-record.md](downtime-record.md) | `breakdown-diagnosis` | `daily-production-report` | 4 |
| [variant-manifest.md](variant-manifest.md) | `design-space-explore` | `trade-study-report` | — |
| [geometry-estimate.md](geometry-estimate.md) | `rfq-to-quote` (design step), or an estimator by hand | `quote-build` | 1 |
| [supplier-bid.md](supplier-bid.md) | `supplier-quote-request` (each bid at ingest; the selection record when the buyer decides) | `supplier-quote-request` (comparison); `quote-build` (the awarded bid as an outside-processing line) | 5, and quote-triggered sourcing |
| [pulse-day-record.md](pulse-day-record.md) | `morning-plant-pulse` | The Operations dashboard's trend, read by the next pulse run | 3 |
| [quality-register-record.md](quality-register-record.md) | `ncr-writeup`, `root-cause-capa` | The Quality Register dashboard, rebuilt on each run that writes a row | 2, 5 |
| [floor-layout.md](floor-layout.md) | `daily-production-report` (setup turn) | `daily-production-report` (every later run), stored in the plant profile | 3 |

All twelve skills are now built, and both sides of every contract above exist.
Each was still written first, on purpose: defining a handoff after both sides
are built means one of them is wrong. The geometry estimate (2026-10-13) is the
seventh, and the first emitted by a chain skill rather than an atomic one,
because the design step that produces it belongs to Chain 1 itself.
The supplier bid (2026-10-13, supplier RFP loop) is the eighth. It has the shape
that the mandated response format in
`../../skills/supplier-quote-request/reference/bid-comparability.md` asks for,
so an off-format bid shows exactly which fields it did not supply.

**The pulse day record and the quality register record are stored records, not
handoffs between two skills.** Their consumer is a live dashboard, rebuilt by a
later run from the rows earlier runs wrote, per `../live-dashboard.md`. The same
rules apply, and one more: every write is keyed, so a re-run overwrites its own
row and never adds a second.
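
A minimal sketch of a keyed write, using an in-memory store and the pulse day
record's `<site>_<YYYY-MM-DD>` key. The `note` field and `write_row` are
hypothetical; each stored record's own contract file says what its key is.

```python
# In-memory stand-in for the store, keyed by <site>_<YYYY-MM-DD>.
rows: dict[str, dict] = {}


def write_row(store: dict, site: str, day: str, values: dict) -> None:
    """Write one row under its key, replacing any earlier row with that key."""
    key = f"{site}_{day}"
    store[key] = {"record_key": key, "site": site, "production_day": day, **values}


write_row(rows, "plant-a", "2026-10-13", {"note": "first run"})
write_row(rows, "plant-a", "2026-10-13", {"note": "re-run"})  # same key: overwrites
print(len(rows))  # 1
```

An append-only write would leave two rows for the same day, and a trend built
from them would count that day twice.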

---

## The rules every contract follows

### 1. No transformation step in between

The producer emits exactly what the consumer reads. Where a translation layer
appears, one of the two skills has the wrong shape and the fix belongs in the
skill, not in a converter. The rule is stated explicitly for the downtime record,
and it holds for every contract here.
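
One way to picture the rule is a single type shared by both sides, with the
producer's output passed straight to the consumer. This is a sketch only: it
shows a few of the downtime record's fields, and both function names are
hypothetical.

```python
from dataclasses import dataclass


# A few of the fields: the full list lives in downtime-record.md.
@dataclass(frozen=True)
class DowntimeRecord:
    site: str
    asset_id: str
    asset_id_verbatim: str
    duration_minutes: int | None  # null while the machine is still down, never zero


def emit_downtime() -> DowntimeRecord:
    """Hypothetical producer: returns the contract type directly."""
    return DowntimeRecord(
        site="plant-a", asset_id="PRESS1", asset_id_verbatim="press-1", duration_minutes=45
    )


def summarize_downtime(record: DowntimeRecord) -> str:
    """Hypothetical consumer: reads the same type, with no renaming step."""
    if record.duration_minutes is None:
        return f"{record.site}: {record.asset_id_verbatim} still down"
    return f"{record.site}: {record.asset_id_verbatim} down {record.duration_minutes} min"


# The producer's return value is the consumer's argument; nothing sits between.
line = summarize_downtime(emit_downtime())
print(line)  # plant-a: press-1 down 45 min
```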

### 2. Every field declares its missing behavior

A contract is not a list of fields. It is a list of fields **and what the
consumer does when each one is absent.** Three permitted behaviors, and no
others:

| Behavior | Meaning |
|---|---|
| **Required** | The consumer blocks and says which field is missing and which skill should supply it |
| **Degrades** | The consumer proceeds and states the limit in its output, in words |
| **Optional** | Genuinely additive; absence needs no comment |

**"Guess" and "default silently" are not permitted behaviors.** Per
`../absent-is-not-zero.md`, an absent field is never read as a zero, an empty
list, or a clean result.
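
The three behaviors can be sketched as a check the consumer runs before it uses
a payload. The field names and their assigned behaviors are three rows of the
downtime record's table; the helper names are hypothetical.

```python
from enum import Enum


class Missing(Enum):
    REQUIRED = "required"
    DEGRADES = "degrades"
    OPTIONAL = "optional"


class Blocked(Exception):
    """Raised when a required field is absent."""


# Field table: name -> (missing behavior, skill that supplies it).
SPEC = {
    "asset_id": (Missing.REQUIRED, "breakdown-diagnosis"),
    "shift": (Missing.DEGRADES, "breakdown-diagnosis"),
    "reason_text": (Missing.OPTIONAL, "breakdown-diagnosis"),
}


def check_missing(payload: dict, spec: dict) -> list[str]:
    """Return the limits to state in the output, or raise Blocked."""
    limits = []
    for field, (behavior, supplier) in spec.items():
        # Compare against None so a reported 0 counts as present.
        if payload.get(field) is not None:
            continue
        if behavior is Missing.REQUIRED:
            raise Blocked(f"{field} is missing; {supplier} should supply it")
        if behavior is Missing.DEGRADES:
            limits.append(f"{field} was not supplied, so it is not reported")
        # OPTIONAL: absence needs no comment, and no value is filled in.
    return limits


print(check_missing({"asset_id": "P100"}, SPEC))
# ['shift was not supplied, so it is not reported']
```

No branch substitutes a value, so a reported zero and an absent field stay
distinguishable.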

### 3. Identifiers carry both forms

Any field holding one of the six join keys carries **the normalized key and the
source system's verbatim value**, never only one. The normalized form is what
joins; the verbatim form is what a plant person recognizes and searches for. The
join-key ladder is in `../../skills/data-consolidate/reference/join-keys.md`.

Production work orders and maintenance work orders are separate fields with
separate names. They are different records, even though the two systems use the
same word for both.
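
A minimal sketch of an identifier that carries both forms. The normalization
used here (uppercase, letters and digits only) is a simplified version of the
trim, case and punctuation steps; the full ladder in `join-keys.md` also covers
leading zeros and the revision suffix. The `JoinKey` type is hypothetical.

```python
import re
from dataclasses import dataclass


@dataclass(frozen=True)
class JoinKey:
    normalized: str  # used for joining
    verbatim: str    # exactly as the source system wrote it


def make_key(raw: str) -> JoinKey:
    # Simplified normalization: uppercase, then drop anything but A-Z and 0-9.
    return JoinKey(normalized=re.sub(r"[^A-Z0-9]", "", raw.upper()), verbatim=raw)


a = make_key("wo-1042")
b = make_key("WO 1042")
print(a.normalized == b.normalized)  # True

# Each kind of work order gets its own field: they are different records, and
# the two systems use the same word.
production = make_key("WO-1042")
payload = {
    "production_wo": production.normalized,
    "production_wo_verbatim": production.verbatim,
    "maintenance_wo": "WO-1042",
}
```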

### 4. Every timestamp carries its zone

No naive timestamps cross a contract boundary. A producer reading a naive source
first resolves each timestamp against the source clock declarations in the
`## Plant context` block. Where it cannot, it emits the field as unresolved
rather than assuming a zone. Time handling is defined in
`../../skills/onboarding/reference/time-config.md`.
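
A sketch of that resolution order, assuming the clock declarations have already
been read into a mapping from source name to zone. The source names, the offset
and the output keys are hypothetical.

```python
from datetime import datetime, timedelta, timezone

# Hypothetical declarations: only "mes" has a declared clock.
CLOCKS = {"mes": timezone(timedelta(hours=-5))}


def resolve_timestamp(ts: datetime, source: str, clocks: dict) -> dict:
    """Emit a zoned timestamp, or mark the field unresolved."""
    if ts.utcoffset() is not None:  # already carries its zone
        return {"status": "resolved", "value": ts.isoformat()}
    zone = clocks.get(source)
    if zone is None:  # no declaration: do not assume UTC or local time
        return {"status": "unresolved", "value": None, "naive": ts.isoformat()}
    # Attach the declared zone without shifting the wall-clock reading.
    return {"status": "resolved", "value": ts.replace(tzinfo=zone).isoformat()}


naive = datetime(2026, 10, 13, 6, 0)
print(resolve_timestamp(naive, "mes", CLOCKS)["value"])    # 2026-10-13T06:00:00-05:00
print(resolve_timestamp(naive, "cmms", CLOCKS)["status"])  # unresolved
```

The fixed offset keeps the example small. A plant that observes daylight saving
time would more likely declare a named zone, such as a `zoneinfo.ZoneInfo`.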

### 5. Every quantity carries its unit

Counts carry their unit of measure and money carries its currency code. A total
computed across two units is not a total, so a contract never holds a bare
number where a unit could vary.
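
A minimal sketch of a quantity that keeps its unit and a total that refuses to
mix units. `Quantity`, `total` and the sample amounts are assumptions for
illustration.

```python
from dataclasses import dataclass
from decimal import Decimal


# Hypothetical type: unit holds a unit of measure or a currency code.
@dataclass(frozen=True)
class Quantity:
    value: Decimal
    unit: str


def total(items: list[Quantity]) -> Quantity:
    """Sum quantities that share one unit; raise otherwise."""
    units = {item.unit for item in items}
    if len(units) != 1:  # also rejects an empty list, which has no unit
        raise ValueError(f"no single unit to total: {sorted(units)}")
    return Quantity(sum((item.value for item in items), Decimal("0")), units.pop())


result = total([Quantity(Decimal("10.50"), "USD"), Quantity(Decimal("4.25"), "USD")])
print(result.value, result.unit)  # 14.75 USD
```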

### 6. Every derived field carries its provenance

Anything the producer worked out rather than read carries where it came from:
which file, which page, which record, which prior job. This is required
independently for extracted RFQ fields, quote cost lines, cited work orders,
recurrence findings and trade study scores, which makes it a contract rule rather
than six separate skill rules.

A consumer is entitled to know which of its inputs were read and which were
inferred, because it has to say so in its own output.
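
One possible shape, sketched under the assumption that each field is wrapped
with a flag and a free-text provenance note. The wrapper, the field names and
the sample values are hypothetical.

```python
from dataclasses import dataclass
from typing import Optional


# Hypothetical wrapper around one field's value.
@dataclass(frozen=True)
class Sourced:
    value: object
    derived: bool = False
    provenance: Optional[str] = None

    def __post_init__(self) -> None:
        # A derived value cannot be built without saying where it came from.
        if self.derived and not self.provenance:
            raise ValueError("derived field needs provenance")


def inferred_inputs(payload: dict) -> list[str]:
    """List the inferred fields so the consumer can state them in its output."""
    return [f"{name}: {f.provenance}" for name, f in payload.items() if f.derived]


payload = {
    "part_number": Sourced("P-100"),
    "material": Sourced("aluminum", derived=True, provenance="rfq.pdf, page 2"),
}
print(inferred_inputs(payload))  # ['material: rfq.pdf, page 2']
```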

### 7. Site scope travels with the payload

Every payload carries the site it belongs to. Shift boundaries, vocabulary and
capability are site-scoped, and a payload that loses its site can be read against
another plant's configuration. That is the exact failure
`../../skills/onboarding/reference/config-profile.md` is structured to prevent.
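
A sketch of the consumer side, assuming profiles are held in a mapping keyed by
site. The site names, the `first_shift_start` setting and `profile_for` are
hypothetical, not the profile's real layout.

```python
# Hypothetical per-site settings.
PROFILES = {
    "plant-a": {"first_shift_start": "06:00"},
    "plant-b": {"first_shift_start": "07:00"},
}


def profile_for(payload: dict, profiles: dict) -> dict:
    """Select configuration by the payload's own site, with no fallback."""
    site = payload.get("site")
    if site is None:
        raise ValueError("payload carries no site")
    if site not in profiles:
        raise ValueError(f"no profile for site {site!r}")
    return profiles[site]


print(profile_for({"site": "plant-b"}, PROFILES)["first_shift_start"])  # 07:00
```

The sketch has no fallback for a missing or unknown site: picking another site's
settings would read the payload against a plant it may not belong to.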

### 8. Approval state is part of the payload, not an assumption

Where a chain gates before a handoff, the contract carries who approved it and
when. A consumer must be able to tell an approved determination from a draft one
without inferring it from context. This matters most for the supplier-caused
flag, where the determination is commercially significant.
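
A minimal sketch of reading approval state from the payload alone. The
`determination`, `approval_state`, `approved_by` and `approved_at` names are the
supplier-caused flag's fields; the approver and timestamp are sample values.

```python
def approval_state(payload: dict) -> str:
    """Return the state the payload declares, never an inferred one."""
    # approval_state gates the whole payload.
    return payload["approval_state"]


draft = {"determination": "supplier_caused", "approval_state": "draft"}
signed = {
    "determination": "supplier_caused",
    "approval_state": "approved",
    "approved_by": "quality-manager",
    "approved_at": "2026-10-13T09:30:00-05:00",  # zoned, like any timestamp
}
print(approval_state(draft), approval_state(signed))  # draft approved
```

Both payloads hold the same determination. Only the approval fields tell them
apart, not the fact that the payload arrived.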

---

## Versioning

Each contract carries a `contract_version` integer. It increments when the shape
changes, not when values change. A consumer handed a payload at an older version
reads the fields it knows and treats any field the payload does not carry as
absent, following that field's declared missing behavior (rule 2).
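
A sketch of that read, assuming a version 2 consumer and a version 1 payload
written before one field existed. Every field name other than
`contract_version` and `site` is hypothetical.

```python
# Hypothetical version 2 field list; "root_cause" is assumed new in version 2.
KNOWN_FIELDS = ("contract_version", "site", "machine_id", "root_cause")


def read_payload(payload: dict) -> tuple[dict, list[str]]:
    """Split the known fields into present values and absent names."""
    present = {f: payload[f] for f in KNOWN_FIELDS if payload.get(f) is not None}
    # Absent names go on to the missing-behavior check; nothing is defaulted.
    absent = [f for f in KNOWN_FIELDS if f not in present]
    return present, absent


old = {"contract_version": 1, "site": "plant-a", "machine_id": "press-1"}
present, absent = read_payload(old)
print(absent)  # ['root_cause']
```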

## Adding a contract

A new contract is needed whenever a skill's structured output becomes another
skill's declared input. Write it before building either side. Give every field a
type, a source and a missing behavior, and include a worked example. The example
makes a shape mismatch obvious to a reader in a way a field table alone does not.
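
As a sketch of how a worked example exposes a mismatch, the field table and the
example can be compared directly. The fields, types and missing behaviors are
three rows of the downtime record's table; the source labels and `mismatches`
are hypothetical.

```python
# Field table: each field has a type, a source and a missing behavior.
FIELDS = {
    "contract_version": {"type": int, "source": "producer", "missing": "required"},
    "site": {"type": str, "source": "plant profile", "missing": "required"},
    "duration_minutes": {"type": int, "nullable": True, "source": "producer", "missing": "degrades"},
}


def mismatches(example: dict, fields: dict) -> list[str]:
    """List every place the worked example disagrees with the field table."""
    problems = [f"{name}: not in the field table" for name in example if name not in fields]
    for name, spec in fields.items():
        if name not in example:
            if spec["missing"] == "required":
                problems.append(f"{name}: required but absent")
        elif example[name] is None and spec.get("nullable"):
            continue
        elif not isinstance(example[name], spec["type"]):
            problems.append(f"{name}: expected {spec['type'].__name__}")
    return problems


# The example holds a string where the table promises an integer.
example = {"contract_version": 1, "site": "plant-a", "duration_minutes": "45"}
print(mismatches(example, FIELDS))  # ['duration_minutes: expected int']
```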
