# Contract: the consolidated dataset

**Emitted by** `data-consolidate`
**Consumed by** every data-dependent skill, as the default source but not the
only one (see *What this dataset is authoritative for* below). It is also the
mapping target for `custom-connector`
**Chain** 1, RFQ to quote (step 2), and 3, Morning plant pulse (step 1)
**Contract version** 6

Rules that govern every contract are in [README.md](README.md).

This file names the tabs and columns so a consumer and a producer cannot invent
two different shapes.

---

## Form

One queryable working file. **Excel workbook, one tab per entity, is the v1
format. The writer is swappable.** The shape below is the contract.

If `data-consolidate` pulled a record type, that type has a tab. A pulled input
with no tab is how inventory went missing the first time this file was written.

---

## Entity tabs

The join hangs off five anchors: part, production work order,
sales order, lot, asset. Every other input is an entity too. It gets its
own tab. It is not folded onto an anchor.

### The five anchors

| Tab | Grain | Key | Fields |
|---|---|---|---|
| `parts` | One row per part | Part number | Description, standard cost, UOM |
| `production_work_orders` | One row per production work order | Production work order number | Part, qty ordered, due date, status, and from version 5 the sales order it is built for (`sales_order` / `sales_order_verbatim`, null where the source holds no link). From version 6, closed-job cost where the ERP holds it: `actual_material_cost`, `actual_labor_cost`, `actual_burden_cost`, `actual_subcontract_cost` (each with `currency`), `qty_completed`, `closed_date`, `revision`, all nullable |
| `sales_orders` | One row per sales order line | Sales order number | Customer, part, qty, promised date, price |
| `lots` | One row per lot or batch | Lot number | The identity stamped on a quantity of material |
| `assets` | One row per machine | Asset ID | Location |

### The other inputs

| Tab | Grain | Joins on | Fields |
|---|---|---|---|
| `inventory` | One row per part per location | Part | On-hand qty, location |
| `purchase_orders` | One row per PO line | Part, supplier ID | Supplier, part, qty, cost, delivery date |
| `production_output` | One row per work order per shift per production day | Production work order, part | Qty good, qty scrap, shift, production day. **Two rows at the same grain are a duplicate key (class 8); the same work order on another shift is not** |
| `downtime_events` | One row per stoppage | Asset | Start, end, reason code |
| `inspection_results` | One row per measurement | Lot or production work order | Measurement vs spec |
| `maintenance_work_orders` | One row per maintenance ticket | Asset | Maintenance work order, dates, close-out notes |
| `plan` | One row per part per date | Part | Planned qty, date |
| `ncrs` | One row per NCR | Production work order, part, lot | NCR ID, found at, description verbatim, status, customer |

`inventory` is on-hand **by part and location**. A single on-hand total on
`parts` is not this tab. Containment needs the location.

Supplier is a join key, not an anchor. It lives on `purchase_orders`.
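
The `production_output` grain decides what counts as a duplicate, so here is a
minimal sketch of that test. It assumes rows are plain dictionaries and that
the production day sits in a column called `production_day`, a hypothetical
name: the contract names the grain but not that column. The rows are
illustrative.

```python
from collections import defaultdict

# Assumption: `production_day` is a hypothetical column name.
GRAIN = ("production_wo", "shift", "production_day")


def mark_duplicates(rows):
    """Flag every row that shares its full grain with another row (class 8)."""
    groups = defaultdict(list)
    for row in rows:
        groups[tuple(row[col] for col in GRAIN)].append(row)
    for group in groups.values():
        if len(group) > 1:
            # Flag all rows in the group; none is picked as the "real" one.
            for row in group:
                row["join_status"] = "duplicate"
                row["mismatch_class"] = 8
    return rows


# Illustrative rows: two on shift 2, one on shift 3, same work order and day.
rows = mark_duplicates([
    {"production_wo": "WO-88201", "shift": shift, "production_day": "2026-09-07",
     "join_status": "matched", "mismatch_class": None}
    for shift in (2, 2, 3)
])
print([row["join_status"] for row in rows])
# ['duplicate', 'duplicate', 'matched']
```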

**`ncrs` is where an NCR export lands, and the NCR-to-work-order check runs on
it.** The check compares the NCR's part against the part the ERP holds for the
work order it cites, and the NCR's date against that work order's first
recorded output. `ncr-writeup` and `root-cause-capa` still read the NCR export
raw for the record as written; they read this tab to learn whether its part
label can be trusted.
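
A minimal sketch of that check, assuming two lookups keyed by work order and
reading the NCR's date from `found_at`. The lookups and the sample
values are hypothetical; the flag names are the contract's own.

```python
from datetime import date, datetime


def check_ncr(ncr, erp_part_by_wo, first_output_by_wo):
    """Return (integrity_flags, checks that could not run) for one NCR row."""
    flags, unchecked = [], []
    wo = ncr["production_wo"]

    erp_part = erp_part_by_wo.get(wo)
    if erp_part is None:
        unchecked.append("part")  # nothing to compare against, not a pass
    elif erp_part != ncr["part_number"]:
        flags.append("ncr_part_differs")

    first_output = first_output_by_wo.get(wo)
    if first_output is None:
        unchecked.append("date")
    elif ncr["found_at"].date() < first_output:
        flags.append("ncr_dated_before_wo")

    return flags or None, unchecked  # null when no flag is set


# Illustrative values only.
ncr = {"production_wo": "WO-88201", "part_number": "PN-4402-A",
       "found_at": datetime.fromisoformat("2026-09-05T13:40:00-04:00")}
result = check_ncr(ncr, {"WO-88201": "PN-4471-B"}, {"WO-88201": date(2026, 9, 7)})
print(result)
# (['ncr_part_differs', 'ncr_dated_before_wo'], [])
```

The second return value keeps a check that could not run apart from a check
that ran and found nothing.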

### Routings and operation actuals

Two more inputs, for quoting. They are what `quote-build` derives
machine hours from before it ever opens a model, and the order matters: a
current-revision routing or a trustworthy set of actuals makes the design step
a cross-check rather than the basis.

| Tab | Grain | Joins on | Fields |
|---|---|---|---|
| `routings` | One row per part, revision and operation | Part | `part_revision`, `op_seq`, `work_center` / `work_center_verbatim`, `cell`, `setup_hours`, `run_time_per_unit`, `run_time_unit`, `time_unit_flag`, `routing_mismatch` |
| `operation_actuals` | One row per production work order and operation | Production work order, part | `op_seq`, `work_center` / `work_center_verbatim`, `cell`, `actual_setup_hours`, `actual_run_hours`, `qty_completed`, `uom`, `closed_date`, `time_unit_flag`, `actuals_confidence`, `confidence_reason` |

Column behavior on both tabs:

| Column | Type | Behavior | Notes |
|---|---|---|---|
| `part_revision` | string or null | Degrades on `routings` | The revision the routing was written for. **Null is not "current"**: a routing with no revision is reported as revision-unknown, never assumed to match the drawing |
| `op_seq` | integer | Required | As the source numbers it |
| `work_center` / `work_center_verbatim` | string | Required | A pair, like a join key, though it is not one of the six |
| `cell` | string or null | Degrades | From the machine class to work center map in the Plant context. Null when there is no map, and the report says so |
| `setup_hours`, `run_time_per_unit` | number | Required | As the source states them. **Never converted** |
| `run_time_unit` | enum | Required | `min`, `h`, or `undeclared`. Read from the header or a unit column, never inferred from the size of the number |
| `time_unit_flag` | string or null | Degrades | Set when a unit is undeclared, or when this tab's unit differs from the other tab's for the same part and operation. Names both units. No conversion is computed |
| `routing_mismatch` | enum or null | Degrades | `no_matching_part` (the routing's part is not in the item master: mismatch class 1) or `revision_mismatch` (the routing is for a revision other than the one being quoted or held as current: class 4, with no automatic fix). Null when neither |
| `actual_setup_hours`, `actual_run_hours` | number or null | Degrades | Null where the source lumps setup and run into one figure; then `confidence_reason` says the split is unknown |
| `qty_completed` | number | Required | With `uom` |
| `closed_date` | date | Required | The work order's close. Rule 4 applies to `as_of`; a date-only close is fine here |
| `actuals_confidence` | enum | Required | `recorded` or `probable_standard`. See below |
| `confidence_reason` | string or null | Required when `probable_standard` | The arithmetic that set it: which work orders, which figures, how far apart |
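
Two of those columns are derived, and one possible derivation is sketched here.
The function names are hypothetical, the item master is assumed to be a set of
normalized part numbers, and the flag wording follows the worked example in
this file.

```python
def time_unit_flag(routing_unit, actuals_unit):
    """Name both units when one is undeclared or they differ. Convert nothing."""
    if "undeclared" in (routing_unit, actuals_unit) or routing_unit != actuals_unit:
        return f"routing in {routing_unit}, actuals in {actuals_unit} - not converted"
    return None


def check_routing(routing, item_master, quoted_revision):
    """Return (routing_mismatch, revision_known) for one routing row."""
    revision = routing["part_revision"]
    # A null revision is unknown, so it is reported and never treated as current.
    known = revision is not None
    # Assumption: item_master is a set of normalized part numbers.
    if routing["part_number"] not in item_master:
        return "no_matching_part", known
    if known and revision != quoted_revision:
        return "revision_mismatch", known
    return None, known


print(time_unit_flag("min", "h"))
# routing in min, actuals in h - not converted
print(check_routing({"part_number": "PN-4471-B", "part_revision": None},
                    {"PN-4471-B"}, "2"))
# (None, False)
```

A null `routing_mismatch` alone does not say the routing fits the drawing, which
is why the sketch returns `revision_known` beside it.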

**`probable_standard` is the backflush check.** Many ERPs close an operation by
posting its standard rather than the time it took. There are two tests. Both
run in code, and either one sets the flag:

1. Actual run hours ÷ quantity matches the routing's run standard for that part
   and operation within 1%, after both are in the same unit. That unit
   conversion is done for this comparison only, is shown, and is never written
   back to either tab.
2. Two or more work orders for the same part and operation agree on run hours
   per unit within about 1%. Real shop time is not that tidy.

Actuals flagged `probable_standard` stay on the tab and are shown. They are
**never ranked above a geometry-derived estimate** by `quote-build`, because
they may be the routing wearing a work order number.
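
The two tests can be sketched as follows. Two things are assumptions: the gap
is measured relative to the figure being compared against, and the hours and
quantity for WO-87655 are invented to give the 0.1173 h/pc this file quotes for
it. A lumped figure with no setup and run split stays `recorded`, and
`confidence_reason` says the split is unknown.

```python
TOLERANCE = 0.01
TO_HOURS = {"h": 1.0, "min": 1 / 60}  # `undeclared` has no entry on purpose


def hours_per_unit(actual):
    """Run hours per unit, or None when it cannot be computed."""
    hours, qty = actual["actual_run_hours"], actual["qty_completed"]
    return hours / qty if hours is not None and qty else None


def classify(actual, routing, siblings):
    """Return (actuals_confidence, confidence_reason). Mutates nothing."""
    mine = hours_per_unit(actual)
    if mine is None:
        # Null run hours mean a lumped figure: it stays `recorded`, and says why.
        lumped = actual["actual_run_hours"] is None
        return "recorded", ("setup and run split unknown" if lumped else None)

    # Collect every (label, hours per unit) figure to compare against.
    references = []
    if routing is not None and routing["run_time_unit"] in TO_HOURS:
        value, unit = routing["run_time_per_unit"], routing["run_time_unit"]
        # Test 1: the conversion lives in this local value and in the label.
        references.append((f"{value:.2f} {unit} routing standard",
                           value * TO_HOURS[unit]))
    for other in siblings:  # Test 2: same part and operation, other work orders
        references.append((other["production_wo"], hours_per_unit(other)))

    reasons = []
    for label, reference in references:
        if not reference:
            continue  # skip null or zero figures
        gap = abs(mine - reference) / reference  # assumption: relative to reference
        if gap <= TOLERANCE:
            reasons.append(f"{mine:.4f} h/pc vs {reference:.4f} h/pc on {label} "
                           f"({gap:.1%} apart)")
    if reasons:
        return "probable_standard", "; ".join(reasons)
    return "recorded", None


actual = {"production_wo": "WO-87412", "actual_run_hours": 23.33, "qty_completed": 200}
routing = {"run_time_per_unit": 7.00, "run_time_unit": "min"}
# Hypothetical hours and quantity.
sibling = {"production_wo": "WO-87655", "actual_run_hours": 11.73, "qty_completed": 100}
confidence, reason = classify(actual, routing, [sibling])
print(confidence, reason, sep="\n")
```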

**No routing data is a named gap.** Where no routing source exists, the
`routings` tab is absent and the report names it missing. An empty `routings`
tab would read as "this part has no operations," which is false.
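
A small sketch of how a reader might keep absent and empty apart. It stands in
a dictionary of tab name to rows for the workbook, and the helper names are
hypothetical.

```python
def read_tab(workbook, name, gaps):
    """Return the tab's rows, or None after recording the tab as a named gap."""
    # Assumption: `workbook` is a dict of tab name to a list of row dicts.
    if name not in workbook:
        gaps.append(f"{name}: tab missing")
        return None
    return workbook[name]


def operations_for(part, workbook, gaps):
    """None means "no routing data"; a list means the tab was searched."""
    routings = read_tab(workbook, "routings", gaps)
    if routings is None:
        return None
    return [row for row in routings if row["part_number"] == part]


gaps = []
print(operations_for("PN-4471-B", {"parts": []}, gaps), gaps)
# None ['routings: tab missing']
```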

---

## What this dataset is authoritative for

Every data-dependent skill reads this dataset rather than the raw sources, and
three skills also read a raw export. Both halves are deliberate. Here is how
they fit together.

**This dataset is authoritative for the join.** It is the only place the sources
are matched on the six keys, normalized through the documented ladder, and their
failures classified into the eight mismatch classes. Any question shaped *which
records go together* (which parts came off which work order, where the suspect
quantity physically sits, what a lot traces to) is answered here and nowhere
else. Going back to a raw export for that reproduces the join by hand, which is
precisely the manual work `data-consolidate` exists to end.

**It is not authoritative for two things:**

| What | Why not | Who reads raw |
|---|---|---|
| **A high-frequency sensor trace** | There is no sensor tab, and there should not be. A spindle-load curve at sub-second resolution is not an entity keyed on an anchor; folding it in would produce a workbook nobody can open | `root-cause-capa` (historian export) |
| **A value as recorded, rather than as normalized** | The ladder rewrites keys, and a joined view may have moved a row into a mismatch class. A computed control chart needs the measurement the way the gage wrote it | `root-cause-capa`, `ncr-writeup` (quality export) |

`daily-production-report` is the third skill that reads raw, and it is a
different case: it reads the dataset as its **primary** input, and the plan,
output and downtime exports alongside it. That is not a second opinion. The
dataset gives it the freshness picture and the classified mismatches, and the
exports give it rows at their native grain.

## When a skill reads both, the dataset wins on identity

This is the rule that matters operationally, because reading two sources is how
one report ends up carrying two different numbers for the same thing.

**On identity (which part, which work order, which lot, which asset) the
dataset wins.** Its keys are normalized and its mismatches are classified. A raw
export's key is unnormalized by definition, so preferring it silently
reintroduces the drift `data-consolidate` just resolved.

**On the measured value (the sensor reading, the inspection measurement) the
raw export wins**, because that is the value as recorded and it is why the skill
went there.

**Where the two disagree on a count, say so rather than choosing.** A discrepancy
between the joined view and the raw rows is a finding about the export, not a
number to pick between. Report both, name which is which, and let the plant tell
you which system is right. Per `../absent-is-not-zero.md`, quietly resolving it
is the failure mode: a supervisor reading one number never learns there were
two.

**Always name which source a number came from.** Every tab already carries
`source_system` and `source_ref` for exactly this. A figure read from a raw
export carries the file and row the same way.
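
The four rules above can be sketched together. The sketch assumes a raw row and
its dataset row share the same `source_ref` (file and row), and that the
measurement sits in a column called `value`. That pairing, the column name, the
file name and the sample rows are all hypothetical.

```python
IDENTITY = ("part_number", "production_wo", "lot_number", "asset_id")


def combine(dataset_rows, raw_rows):
    """Take identity from the dataset and the measured value from the export."""
    # Assumption: `source_ref` pairs a raw row with its dataset row.
    by_ref = {row["source_ref"]: row for row in dataset_rows}
    combined = []
    for raw in raw_rows:
        joined = by_ref.get(raw["source_ref"])
        identity = None  # never fall back to the raw, unnormalized key
        if joined is not None:
            identity = {key: joined[key] for key in IDENTITY if key in joined}
        combined.append({"identity": identity,
                         "value": raw["value"],  # hypothetical column name
                         "source_ref": raw["source_ref"]})
    return combined


def count_finding(dataset_rows, raw_rows):
    """Return both counts, labeled, when they differ. Pick neither."""
    if len(dataset_rows) == len(raw_rows):
        return None
    return {"dataset": len(dataset_rows), "raw_export": len(raw_rows)}


# Illustrative rows only.
dataset = [{"source_ref": "qms.csv:2", "part_number": "PN-4471-B", "value": 12.0}]
raw = [{"source_ref": "qms.csv:2", "part_number": "4471B", "value": 12.004},
       {"source_ref": "qms.csv:3", "part_number": "4471B", "value": 11.998}]
combined = combine(dataset, raw)
print(count_finding(dataset, raw))
# {'dataset': 1, 'raw_export': 2}
```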

---

## Columns every row carries

These appear on every entity tab.

| Column | Type | Behavior | Notes |
|---|---|---|---|
| `site` | string | Required | Rule 7 |
| `source_system` | string | Required | `netsuite`, `infor_m3`, `cmms` (any CMMS connector; `limble` accepted from earlier versions), `mes_export`, `historian_export`, `qms_export`, `planning_export`, `manual` |
| `source_ref` | string | Required | File and row, or connector record ID. Rule 6 |
| `as_of` | timestamp with zone | Required | When the source recorded it, not when we read it. Rule 4 |
| `join_status` | enum | Required | `matched`, `unmatched`, `normalized`, `duplicate`, `proposed_normalization`. The last is a row that matches only once a proposed fix (classes 2 to 5) is approved. It becomes `normalized` on a yes and is **not joined until then** |
| `mismatch_class` | integer or null | Degrades | 1–8 per `../../skills/data-consolidate/reference/mismatch-classes.md`, null when matched |
| `contradicted_by` | string or null | Degrades | On a class 6 row only: the source and record that show the missing activity happened (`quality_ncrs.csv NCR-2026-0141`). Null otherwise |
| `integrity_flags` | list or null | Degrades | Named failures of the integrity checks in `../../skills/data-consolidate/reference/join-keys.md`: `sign_convention`, `mixed_sign`, `end_before_start`, `duration_mismatch`, `ncr_part_differs`, `ncr_dated_before_wo`, `future_timestamp`, `units_conflict`. Null when none |
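
A producer could check these columns before writing a row. This is a partial
sketch, assuming `as_of` arrives as an ISO 8601 string with a numeric offset,
as it does in the worked example. The function name and messages are
hypothetical.

```python
from datetime import datetime

REQUIRED = ("site", "source_system", "source_ref", "as_of", "join_status")
JOIN_STATUSES = {"matched", "unmatched", "normalized", "duplicate",
                 "proposed_normalization"}


def common_column_problems(row):
    """List what is wrong with the columns every row carries."""
    problems = [f"{col} is missing" for col in REQUIRED if not row.get(col)]

    status = row.get("join_status")
    if status and status not in JOIN_STATUSES:
        problems.append("join_status is not a known value")

    if row.get("as_of"):
        try:
            # Assumption: ISO 8601 text such as 2026-09-08T06:10:00-04:00.
            if datetime.fromisoformat(row["as_of"]).tzinfo is None:
                problems.append("as_of has no zone")
        except ValueError:
            problems.append("as_of is not a timestamp")

    mismatch = row.get("mismatch_class")
    if mismatch is not None and mismatch not in range(1, 9):
        problems.append("mismatch_class is outside 1-8")
    if row.get("contradicted_by") and mismatch != 6:
        problems.append("contradicted_by is set on a row that is not class 6")
    return problems


row = {"site": "Fairview", "source_system": "netsuite",
       "source_ref": "inventory/FG-A12", "as_of": "2026-09-08T06:10:00",
       "join_status": "matched"}
print(common_column_problems(row))
# ['as_of has no zone']
```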

## Join-key columns

Every join key is a pair, per rule 3.

| Column | Type | Behavior |
|---|---|---|
| `part_number` / `part_number_verbatim` | string | Required on any tab keyed by part, including `inventory` |
| `part_revision` | string or null | Degrades. Preserved when ladder rung 5 strips it |
| `production_wo` / `production_wo_verbatim` | string | Required on production tabs |
| `sales_order` / `sales_order_verbatim` | string | Required on sales tabs |
| `lot_number` / `lot_number_verbatim` | string | Required on lot and inspection tabs |
| `asset_id` / `asset_id_verbatim` | string | Required on asset, downtime and maintenance tabs |
| `supplier_id` / `supplier_id_verbatim` | string | Required on `purchase_orders` |
| `maintenance_wo` | string | Required on `maintenance_work_orders`. Never named `work_order` |

## Quantity columns

Per rule 5: flag differing UOMs, do not silently sum.

| Column | Type | Behavior |
|---|---|---|
| `qty` | number | Required where a quantity is reported. Positive on `sales_orders` and fulfilment rows: where a source signs those lines negative, `qty` holds the absolute value and the row is flagged `sign_convention` |
| `qty_verbatim` | number or null | Degrades. The quantity as the source signed it, where `sign_convention` changed it |
| `uom` | string | Required alongside any `qty`. Never inferred |
| `amount` | number | Degrades. Standard cost, PO cost, sales price |
| `currency` | ISO 4217 code | Required alongside any `amount` |

On `production_output` the quantities are `qty_good` and `qty_scrap`, each
paired with `uom`. On `inventory` the quantity is on-hand at that location.
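
A minimal sketch of the sign rule and of rule 5. It assumes `mixed_sign` means
one record type holds both positive and negative quantities; the integrity
checks in `join-keys.md` are the authority on that. Helper names and rows are
hypothetical.

```python
from collections import defaultdict


def add_flag(row, flag):
    """Append to `integrity_flags`, which starts out null."""
    row["integrity_flags"] = (row.get("integrity_flags") or []) + [flag]


def apply_sign_convention(rows):
    """Read negative sales lines as positive, keeping the signed original."""
    negative = [row for row in rows if row["qty"] < 0]
    if negative and any(row["qty"] > 0 for row in rows):
        # Assumption: both signs present is `mixed_sign`. Change no quantity.
        for row in rows:
            add_flag(row, "mixed_sign")
        return rows
    for row in negative:
        row["qty_verbatim"] = row["qty"]
        row["qty"] = abs(row["qty"])
        add_flag(row, "sign_convention")
    return rows


def totals_by_uom(rows):
    """Return one total per unit, plus the rows held out for having no unit."""
    totals, held_out = defaultdict(int), []
    for row in rows:
        if row.get("uom"):
            totals[row["uom"]] += row["qty"]
        else:
            held_out.append(row)  # reported, never aggregated
    return dict(totals), held_out


lines = apply_sign_convention([
    {"qty": -40, "uom": "each"},
    {"qty": -10, "uom": "each"},
    {"qty": -3, "uom": "box"},
    {"qty": -5, "uom": None},
])
totals, held_out = totals_by_uom(lines)
print(totals, len(held_out))
# {'each': 50, 'box': 3} 1
```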

---

## Worked example

Two `inventory` rows and three `production_output` rows, each wrapped across
lines for reading. The inventory rows are the ones this version exists to make
explicit.

```
# inventory
site,source_system,source_ref,as_of,join_status,mismatch_class,
part_number,part_number_verbatim,location,qty,uom

Fairview,netsuite,inventory/FG-A12,2026-09-08T06:10:00-04:00,matched,,
PN-4471-B,PN-4471-B,FG-A12,240,each

Fairview,netsuite,inventory/WIP-CELL-B,2026-09-08T06:10:00-04:00,matched,,
PN-4471-B,PN-4471-B,WIP-CELL-B,60,each

# production_output
site,source_system,source_ref,as_of,join_status,mismatch_class,
production_wo,production_wo_verbatim,part_number,part_number_verbatim,
part_revision,qty_good,qty_scrap,uom,shift

Fairview,mes_export,prod-output-20260907.csv:412,2026-09-07T14:22:00-04:00,
matched,,WO-88201,WO-88201,PN-4471-B,PN-4471-B,,486,14,each,2

Fairview,mes_export,prod-output-20260907.csv:413,2026-09-07T15:03:00-04:00,
normalized,2,WO-88202,wo 88202,PN-4471-B,4471B,,240,0,each,2

Fairview,mes_export,prod-output-20260901.csv:88,2026-09-01T09:10:00-04:00,
unmatched,7,WO-88231,WO-88231,PN-4402-A,PN-4402-A,,120,3,each,1
```

Reading those:

- 240 of PN-4471-B sit in finished goods. 60 are still at cell B. Same part,
  two locations, two rows. That is what containment reads.
- Production row 1 matched cleanly.
- Production row 2 matched after ladder rungs 1–3. The verbatim columns keep
  what the MES wrote.
- Production row 3 is class 7, a date-window mismatch. **Not an orphan.**
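
To show what containment reads, here is a sketch that loads the two inventory
rows, unwrapped onto single lines, and places a part by location. It assumes a
CSV writer in place of the v1 workbook and whole-number quantities; `placement`
is a hypothetical name.

```python
import csv
import io

# Assumption: CSV stands in for the workbook tab.
INVENTORY = (
    "site,source_system,source_ref,as_of,join_status,mismatch_class,"
    "part_number,part_number_verbatim,location,qty,uom\n"
    "Fairview,netsuite,inventory/FG-A12,2026-09-08T06:10:00-04:00,matched,,"
    "PN-4471-B,PN-4471-B,FG-A12,240,each\n"
    "Fairview,netsuite,inventory/WIP-CELL-B,2026-09-08T06:10:00-04:00,matched,,"
    "PN-4471-B,PN-4471-B,WIP-CELL-B,60,each\n"
)


def placement(rows, part):
    """Map each location to its (qty, uom), matching on the normalized key."""
    return {row["location"]: (int(row["qty"]), row["uom"])
            for row in rows if row["part_number"] == part}


inventory = list(csv.DictReader(io.StringIO(INVENTORY)))
print(placement(inventory, "PN-4471-B"))
# {'FG-A12': (240, 'each'), 'WIP-CELL-B': (60, 'each')}
```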

### Version 4: a routing and two actuals

```
# routings
site,source_system,source_ref,as_of,join_status,mismatch_class,
part_number,part_number_verbatim,part_revision,op_seq,work_center,
work_center_verbatim,cell,setup_hours,run_time_per_unit,run_time_unit,
time_unit_flag,routing_mismatch

Fairview,manual,erp_routings.csv:3,2025-11-12T00:00:00-05:00,matched,4,
PN-4471-B,PN-4471-B,1,20,HAAS-VF4-02,HAAS-VF4-02,CELL-B,1.25,7.00,min,
"routing in min, actuals in h - not converted",revision_mismatch

# operation_actuals
site,source_system,source_ref,as_of,join_status,mismatch_class,
production_wo,production_wo_verbatim,part_number,part_number_verbatim,
op_seq,work_center,work_center_verbatim,cell,actual_setup_hours,
actual_run_hours,qty_completed,uom,closed_date,time_unit_flag,
actuals_confidence,confidence_reason

Fairview,manual,erp_operation_actuals.csv:2,2026-03-18T00:00:00-04:00,matched,,
WO-87412,WO-87412,PN-4471-B,PN-4471-B,20,HAAS-VF4-02,HAAS-VF4-02,CELL-B,
1.30,23.33,200,each,2026-03-18,"routing in min, actuals in h - not converted",
probable_standard,"0.1167 h/pc here vs 0.1173 h/pc on WO-87655 (0.6% apart); 7.00 min routing standard = 0.1167 h/pc (0.0% apart)"
```

- The routing is for revision 1. Quoted against revision 2, it is
  `revision_mismatch`: shown as superseded, never priced from.
- The two units are named on both rows and neither is rewritten. The backflush
  check converted them for its own comparison and printed that it did.
- Both tests fired on WO-87412, so it is `probable_standard`. It is still on
  the tab, and still shown.
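
The percentages in `confidence_reason` can be reproduced from the figures on
the rows. The symbols are labels for this check only: $a$ is WO-87412's run
hours per piece, $s$ the routing standard in hours, and $b$ the figure quoted
for WO-87655. Dividing by the figure compared against is an assumption; the
other choice of denominator rounds to the same percentages here.

$$
a = \frac{23.33}{200} = 0.11665, \qquad
s = \frac{7.00}{60} \approx 0.11667, \qquad
b = 0.1173 \quad \text{(h/pc)}
$$

$$
\text{Test 1: } \frac{|a - s|}{s} \approx 0.014\% \le 1\%, \qquad
\text{Test 2: } \frac{|a - b|}{b} \approx 0.55\% \le 1\%
$$

Rounded to one decimal place, those are the 0.0% and 0.6% on the row.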

---

## Missing behavior for the consumer

| Situation | What the consumer does |
|---|---|
| A tab is absent entirely | Degrades. Report on what exists, name the missing entity, never treat it as empty |
| `inventory` is absent | Degrades. `ncr-writeup` cannot place parts from the dataset. Ask location by location, or read the ERP (NetSuite or Infor M3) or an inventory export, and record each answer as unverified until confirmed. Never treat absence as zero on hand |
| A row's `uom` is absent | Degrades. Report the quantity, refuse to aggregate it, say why |
| `join_status` is `duplicate` | Blocks for any total including that key. Surface both rows |
| `join_status` is `proposed_normalization` | Degrades. **Not joined.** No total treats the row as matched; any figure that would use it is shown provisional, with both spellings and the fix awaiting a yes |
| `contradicted_by` is set | Degrades. The record is an exception, *one-sided, contradicted by* the named record. Never "Checked, nothing wrong" |
| `integrity_flags` holds `end_before_start` or `duration_mismatch` | Degrades. The row's minutes are held out of every minutes total and the minutes ranking; it still counts as an event. The exclusion is stated with the row |
| `integrity_flags` holds `mixed_sign` | Blocks any total of that record type's quantities |
| `integrity_flags` holds `ncr_part_differs` or `ncr_dated_before_wo` | Degrades. The NCR's part label or date is not used for same-part history or to date a defect. Show both values |
| `integrity_flags` holds `future_timestamp` | Degrades. The source's `as_of` is untrusted; no age or "data as of" is stated from it |
| A `production_work_orders` actual-cost column is null | Degrades. That cost is not on file for that work order. `quote-build` uses the next rung for that line and says so; a null is never read as zero cost |
| `production_work_orders.sales_order` is null | Degrades. Commitment impact for that work order is "not traceable: the source holds no work order to sales order link", never guessed from part and customer |
| `join_status` is `unmatched` and `mismatch_class` is 1 | Degrades, and the orphan is named in the consumer's output |
| `as_of` cannot be resolved to a zone | Degrades. The row is usable for counting and not for correlating |
| `routings` is absent | Degrades. `quote-build` starts its hours ladder at closed-job actuals, or below. Name the tab missing, never treat it as no operations |
| `operation_actuals` is absent | Degrades. The hours ladder has no rung 2. Name the tab missing |
| `run_time_unit` is `undeclared`, or `time_unit_flag` is set | Degrades. The value is reported in its source unit and not used for any comparison or hours figure until the plant says what the unit is |
| `routing_mismatch` is `revision_mismatch` | Degrades. The routing is not a basis for the revision being quoted. It may be shown as superseded, never priced from |
| `actuals_confidence` is `probable_standard` | Degrades. Shown, never ranked above a geometry-derived estimate |
| `actual_setup_hours` is null | Degrades. The setup and run split is unknown for that work order; it is never re-amortized as if it were known |
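
The difference between *Blocks* and *Degrades* shows most clearly in a total.
This sketch covers a few rows of the table, not all of them, and it does not
cover `unmatched` rows. It assumes the quantity rows share one `uom`, and it
takes each event's downtime length from a `minutes_of` function the caller
passes in. `Blocked` and the function names are hypothetical.

```python
class Blocked(Exception):
    """Hypothetical: raised when the contract says a total must not be shown."""


def flags(row):
    """Return `integrity_flags` as a set, treating null as empty."""
    return set(row.get("integrity_flags") or [])


def total_qty(rows):
    """Total one record type. Assumption: every row shares one `uom`."""
    if any("mixed_sign" in flags(row) for row in rows):
        raise Blocked("mixed_sign")
    duplicates = [r["source_ref"] for r in rows if r["join_status"] == "duplicate"]
    if duplicates:
        raise Blocked(f"duplicate rows: {duplicates}")  # surface every one

    firm, pending, named = 0, 0, []
    for row in rows:
        if row["join_status"] in ("matched", "normalized"):
            firm += row["qty"]
        elif row["join_status"] == "proposed_normalization":
            named.append(row["source_ref"])
            pending += row["qty"]  # counts toward the provisional figure only
    return {"firm": firm, "provisional": firm + pending, "named": named}


def downtime_summary(events, minutes_of):
    """Hold bad durations out of the minutes, but still count the events."""
    bad = {"end_before_start", "duration_mismatch"}
    return {
        "events": len(events),
        "minutes": sum(minutes_of(e) for e in events if not bad & flags(e)),
        "excluded": [e["source_ref"] for e in events if bad & flags(e)],
    }


# Illustrative rows only.
summary = total_qty([
    {"source_ref": "a:1", "join_status": "matched", "qty": 100},
    {"source_ref": "a:2", "join_status": "proposed_normalization", "qty": 20},
])
print(summary)
# {'firm': 100, 'provisional': 120, 'named': ['a:2']}
```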

---

## When a new system is mapped in

`custom-connector` maps onto this schema. Three requirements:

1. **Every mapped row carries the columns every row carries**, including
   `source_system` and `source_ref`.
2. **Keys map to the pair, not the single.** The new system's own identifier
   goes in the verbatim column; the normalized form comes from the ladder.
3. **A field with no home here does not go in.** Either the schema gains the
   field with a version bump, or the field stays out.
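
The three requirements can be sketched as one mapping step. This is not
`custom-connector` itself: the function, the source field names and the record
ID are hypothetical, and the trim-and-uppercase normalizer is a placeholder for
the real ladder.

```python
REQUIRED = ("site", "source_system", "source_ref", "as_of", "join_status")
NULLABLE = ("mismatch_class", "contradicted_by", "integrity_flags")


def map_record(record, common, keys, fields, tab_columns, normalize):
    """Return (row, source fields left out) for one record. Hypothetical API."""
    # 1. Every mapped row carries the columns every row carries.
    missing = [col for col in REQUIRED if not common.get(col)]
    if missing:
        raise ValueError(f"missing required columns: {missing}")
    row = {**dict.fromkeys(NULLABLE), **common}

    # 2. Keys map to the pair: verbatim as written, normalized from the ladder.
    for source_field, column in keys.items():
        row[f"{column}_verbatim"] = record[source_field]
        row[column] = normalize(record[source_field])

    # 3. A field with no home in the schema does not go in.
    for source_field, column in fields.items():
        if column not in tab_columns:
            raise ValueError(f"{column} needs a contract version bump")
        row[column] = record[source_field]
    left_out = sorted(set(record) - set(keys) - set(fields))
    return row, left_out


row, left_out = map_record(
    record={"AssetNo": " haas-vf4-02", "Area": "CELL-B", "Color": "gray"},
    common={"site": "Fairview", "source_system": "cmms", "source_ref": "asset/17",
            "as_of": "2026-09-08T06:10:00-04:00", "join_status": "normalized"},
    keys={"AssetNo": "asset_id"},
    fields={"Area": "location"},
    tab_columns={"location"},
    normalize=lambda key: key.strip().upper(),  # placeholder, not the ladder
)
print(row["asset_id"], left_out)
# HAAS-VF4-02 ['Color']
```

Returning `left_out` lets the report name what stayed out, which is the list a
version bump would start from.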
