# Contract: the downtime record

**Emitted by** `breakdown-diagnosis`
**Consumed by** `daily-production-report`, into its downtime log and exceptions
**Chain** 4, breakdown to next report
**Contract version** 3

Rules that govern every contract are in [README.md](README.md).

---

## The requirement this exists to satisfy

Chain 4's build note is unusually direct: `breakdown-diagnosis` must emit a
downtime record **in exactly the shape `daily-production-report` consumes, with
no transformation step in between**, and the schema is to be defined before
either skill is built.

There is a specific reason it has to be exact. `daily-production-report` already
reads downtime events from the MES or historian export. A record arriving from a
diagnosis is a **row in that same log**, not a separate feed. If the two shapes
differ, the report has to reconcile them, and a reconciliation step between two
sources of downtime is precisely how a stoppage gets counted twice or dropped.

**So this contract is the MES downtime export's shape, plus diagnosis fields.**
It is deliberately not a richer object.
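
A minimal sketch of what "no transformation step" could look like, assuming rows
are plain dictionaries. The field names and `downtime_events` come from this
contract; `append_row` and `REQUIRED_STOPPAGE_FIELDS` are hypothetical names.

```python
# Hypothetical constant: the stoppage fields this contract marks Required.
REQUIRED_STOPPAGE_FIELDS = frozenset({
    "contract_version", "site", "asset_id", "asset_id_verbatim",
    "started_at", "production_day", "source_system", "source_ref",
})


def append_row(downtime_events, row):
    """Hypothetical helper: one path for export rows and diagnosis records."""
    missing = REQUIRED_STOPPAGE_FIELDS.difference(row)
    if missing:
        raise ValueError(f"row is missing required fields: {sorted(missing)}")
    if row["source_system"] == "breakdown_diagnosis" and row.get("safety_flagged") is None:
        raise ValueError("safety_flagged is absent: unknown, not false")
    # The row goes in unchanged: nothing is renamed, remapped, or merged.
    downtime_events.append(row)
```

The only branch on `source_system` blocks a diagnosis record whose `safety_flagged`
is absent. Diagnosis fields ride along as extra keys,
so this path has nothing to reconcile.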

---

## Fields

### The stoppage itself — identical to an export row

| Field | Type | Behavior | Notes |
|---|---|---|---|
| `contract_version` | integer | Required | |
| `site` | string | Required | Rule 7 |
| `asset_id` | string, normalized | Required | Paired with verbatim, rule 3 |
| `asset_id_verbatim` | string | Required | As the source wrote it |
| `started_at` | timestamp with zone | Required | Rule 4. No naive timestamps |
| `ended_at` | timestamp with zone or null | Degrades | Null means still down. Not zero duration |
| `duration_minutes` | integer or null | Degrades | Null while `ended_at` is null. Never computed as zero |
| `reason_code` | string | Degrades | The plant's own code. Not remapped to a canonical set |
| `reason_text` | string | Optional | Free text as recorded |
| `production_wo` | string, normalized, or null | Optional | The production work order interrupted, when known. Paired with verbatim, rule 3 |
| `production_wo_verbatim` | string or null | Optional | As the source wrote it. Null whenever `production_wo` is null |
| `shift` | string | Degrades | Resolved against the site's shift pattern and day boundary |
| `production_day` | date | Required | Which day this belongs to, per the cross-midnight rule |
| `source_system` | string | Required | `breakdown_diagnosis` here; `mes_export` or `historian_export` for export rows |
| `source_ref` | string | Required | Rule 6 |
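
The two derived time fields can be sketched as follows. The 06:00 day boundary,
rounding partial minutes up, and attributing a stoppage to the day it started in
are all assumptions for illustration; the site's shift pattern and the
cross-midnight rule are the real authority. Both function names are hypothetical.

```python
import math
from datetime import date, datetime, time, timedelta, timezone
from typing import Optional

DAY_BOUNDARY = time(6, 0)  # Assumption: the site's production day starts at 06:00.


def compute_duration(started_at: datetime, ended_at: Optional[datetime]) -> Optional[int]:
    """Hypothetical helper: minutes down, or None while still down."""
    for stamp in (started_at, ended_at):
        if stamp is not None and stamp.utcoffset() is None:
            raise ValueError("naive timestamp")
    if ended_at is None:
        return None
    # Compare in UTC so a daylight-saving change does not skew the result.
    elapsed = ended_at.astimezone(timezone.utc) - started_at.astimezone(timezone.utc)
    if elapsed <= timedelta(0):
        raise ValueError("ended_at must be after started_at")
    # Assumption: round up, so a short stoppage never comes out as zero.
    return math.ceil(elapsed.total_seconds() / 60)


def resolve_production_day(started_at: datetime) -> date:
    """Hypothetical helper: expects started_at in the site's local zone."""
    if started_at.time() < DAY_BOUNDARY:
        # Assumption: before the boundary still counts as the previous day.
        return started_at.date() - timedelta(days=1)
    return started_at.date()
```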

### The diagnosis fields — additive only

| Field | Type | Behavior | Notes |
|---|---|---|---|
| `diagnosis_ref` | string or null | Optional | Pointer to the ranked diagnosis this came from |
| `leading_cause` | string or null | Optional | The top-ranked candidate, as text |
| `leading_cause_confidence` | enum or null | Optional | `high`, `medium`, `low`. Never a bare percentage |
| `cited_work_orders` | list of strings | Optional | Maintenance work orders supporting the leading cause |
| `safety_flagged` | boolean | **Required** | See below |
| `safety_reason` | string or null | Required when `safety_flagged` is set, true or false | When true, which trigger from `../../skills/breakdown-diagnosis/SKILL.md` (*What counts as a safety implication*) applies, with its evidence. When false, *"none of the safety triggers shown"* |
| `pm_adjustment_proposed` | boolean | Optional | Whether a PM plan change was drafted |
| `maintenance_wo` | string or null | Optional | The maintenance ticket, if one exists. Never named `work_order` |
| `diagnosis_state` | enum | Required | `advisory`, `technician_confirmed`, `superseded` |
| `technician_step` | enum | Required | Chain 4's pause for the technician: `confirmed` (they came back and confirmed or corrected the cause), `pending` (the chain paused and is waiting), `skipped` (no technician step happened: a test, a demo, or a record folded in straight away) |
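
A minimal sketch of a producer-side check on these fields before a version 3
record is emitted. It assumes the record is a dictionary and reads "set" as
either true or false, so `safety_reason` is expected in both cases. The name
`diagnosis_problems` and the message wording are hypothetical.

```python
# Enum values as listed in the contract; None stands for null or absent.
CONFIDENCE_LEVELS = ("high", "medium", "low", None)
DIAGNOSIS_STATES = ("advisory", "technician_confirmed", "superseded")
TECHNICIAN_STEPS = ("confirmed", "pending", "skipped")


def diagnosis_problems(record):
    """Hypothetical helper: list every way the diagnosis fields break the contract."""
    problems = []
    if not isinstance(record.get("safety_flagged"), bool):
        problems.append("safety_flagged must be true or false")
    elif not record.get("safety_reason"):
        # Assumption: a reason is needed whether the flag is true or false.
        problems.append("safety_reason is required")
    if record.get("leading_cause_confidence") not in CONFIDENCE_LEVELS:
        # Rejects a bare percentage such as 0.8 or "80%".
        problems.append("leading_cause_confidence must be high, medium, or low")
    if record.get("diagnosis_state") not in DIAGNOSIS_STATES:
        problems.append("diagnosis_state is missing or unknown")
    if record.get("technician_step") not in TECHNICIAN_STEPS:
        problems.append("technician_step is missing or unknown")
    if "work_order" in record:
        problems.append("use maintenance_wo, not work_order")
    return problems
```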

---

## Three fields that carry real weight

**`safety_flagged` is required and has no default.** `breakdown-diagnosis`
must surface a safety implication before any diagnosis, and that ordering has to
survive the handoff: a safety-critical stoppage cannot arrive in a production
report as an ordinary line ranked by minutes. The consumer leads with it.
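
One way a consumer might keep true, false, and absent as three distinct cases.
This sketch assumes export rows never carry the flag, since it is a diagnosis
field, so only a diagnosis record can be "unknown". `split_by_safety` is a
hypothetical name.

```python
def split_by_safety(rows):
    """Hypothetical helper: return (flagged, unknown, ordinary) lists."""
    flagged, unknown, ordinary = [], [], []
    for row in rows:
        flag = row.get("safety_flagged")  # No default value: absent stays None.
        if flag is True:
            flagged.append(row)
        elif flag is None and row["source_system"] == "breakdown_diagnosis":
            unknown.append(row)
        else:
            # Assumption: export rows carry no flag and are treated as ordinary.
            ordinary.append(row)
    return flagged, unknown, ordinary
```

Writing `row.get("safety_flagged", False)` instead would silently file every
unknown as safe.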

**`duration_minutes` is null while a machine is still down, never zero.** A zero
would rank an ongoing outage last in a log sorted by minutes, which is exactly
backwards. This is `../absent-is-not-zero.md` applied to one field.
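
A short sketch of the difference, using made-up asset names and durations. The
function name `rank_by_minutes` is hypothetical.

```python
def rank_by_minutes(rows):
    """Hypothetical helper: rank closed stoppages, set ongoing ones aside."""
    ongoing = [row for row in rows if row["duration_minutes"] is None]
    closed = [row for row in rows if row["duration_minutes"] is not None]
    closed.sort(key=lambda row: row["duration_minutes"], reverse=True)
    return closed, ongoing


# Illustrative rows only.
rows = [
    {"asset_id": "A", "duration_minutes": 12},
    {"asset_id": "B", "duration_minutes": None},  # Still down.
    {"asset_id": "C", "duration_minutes": 45},
]

# Coercing null to zero buries the live outage at the bottom: C, A, B.
buried = sorted(rows, key=lambda row: row["duration_minutes"] or 0, reverse=True)

# Keeping null distinct ranks C then A, and reports B separately as ongoing.
ranked, ongoing = rank_by_minutes(rows)
```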

**`diagnosis_state` keeps advice labelled as advice.** Chain 4 pauses at a human
working a physical machine and the diagnosis is advisory throughout. A report
that presents an unconfirmed leading cause as the reason for the stoppage is
asserting something no one verified. **`technician_step` says why it is still
advice**: a record folded in with the pause skipped is not the same as one
waiting on a technician, and the report and the dashboard say which.
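
A minimal sketch of how the two fields might combine into the wording beside a
cause. The labels, the handling of `superseded`, and the name `describe_cause`
are assumptions, not prescribed report text.

```python
# Assumed wording for the two steps that leave a diagnosis unconfirmed.
STEP_NOTES = {
    "pending": "waiting on a technician",
    "skipped": "no technician step happened",
}


def describe_cause(record):
    """Hypothetical helper: label the cause by how far it has been verified."""
    cause = record.get("leading_cause")
    if cause is None:
        return "No cause recorded"
    state = record["diagnosis_state"]
    if state == "technician_confirmed":
        return f"Confirmed cause: {cause}"
    # Assumption: a superseded cause is shown, but labelled as superseded.
    label = "Superseded cause" if state == "superseded" else "Proposed cause"
    note = STEP_NOTES.get(record["technician_step"])
    return f"{label}: {cause} ({note})" if note else f"{label}: {cause}"
```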

---

## Reason codes are passed through, not normalized

`reason_code` carries the plant's own code verbatim. Do not remap it to a
canonical vocabulary on the way across.

The consumer has its own job here: when reason codes are inconsistent or heavily
weighted to "Other", **that coverage problem is a finding it reports**, not
something the producer should quietly clean up. Normalizing on emit would destroy
the signal.
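
A minimal sketch of the consumer's side, covering only missing and "Other" codes,
not inconsistent ones. The 25% threshold, the case-insensitive match on "Other",
and the name `reason_code_finding` are assumptions; the contract sets no number.

```python
OTHER_HEAVY_SHARE = 0.25  # Assumption: illustrative threshold, not from the contract.


def reason_code_finding(rows):
    """Hypothetical helper: return a coverage finding, or None if coverage is fine."""
    if not rows:
        return None
    # The comparison is read-only; each row keeps the plant's code verbatim.
    uncoded = sum(
        1 for row in rows
        if (row.get("reason_code") or "").strip().lower() in ("", "other")
    )
    if uncoded / len(rows) < OTHER_HEAVY_SHARE:
        return None
    return f'{uncoded} of {len(rows)} stoppages are uncoded or coded "Other"'
```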

---

## Worked example

A spindle failure, four hours in and still down, diagnosed, technician not yet finished:

```yaml
contract_version: 3
site: Fairview
asset_id: HAAS-VF4-02
asset_id_verbatim: "Haas VF4 #2"
started_at: 2026-09-08T09:12:00-04:00
ended_at: null
duration_minutes: null
reason_code: MECH-04
reason_text: "Spindle noise then fault code SV-2"
production_wo: WO-88240
production_wo_verbatim: "88240"
shift: "1"
production_day: 2026-09-08
source_system: breakdown_diagnosis
source_ref: "diagnosis/2026-09-08/HAAS-VF4-02"

diagnosis_ref: "diagnosis/2026-09-08/HAAS-VF4-02"
leading_cause: "Spindle bearing failure, accelerated by coupling misalignment"
leading_cause_confidence: medium
cited_work_orders: ["LMB-14022", "LMB-13781"]
safety_flagged: false
safety_reason: "none of the safety triggers shown"
pm_adjustment_proposed: true
maintenance_wo: LMB-14103
diagnosis_state: advisory
technician_step: pending
```

How `daily-production-report` must read it: append it as a `downtime_events` row,
lead the exceptions section with it because `ended_at` is null and the machine is
still down, show it as **unpriced so far** rather than as zero minutes, and
attribute the leading cause with its confidence and its `advisory` state stated,
not as the established reason.
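
That reading can be sketched against a subset of the example's fields. The line
format and both function names are assumptions.

```python
def order_exceptions(rows):
    """Hypothetical helper: safety-flagged first, then still-down rows."""
    if any(row.get("safety_flagged") is None for row in rows):
        raise ValueError("safety_flagged is absent: unknown, not false")
    # False sorts before True, so rows matching each condition move to the front.
    return sorted(rows, key=lambda row: (
        row["safety_flagged"] is not True,
        row["ended_at"] is not None,
    ))


def exception_line(record):
    """Hypothetical helper: render one diagnosis record in an assumed format."""
    if record["ended_at"] is None:
        status = "still down, unpriced so far"
    else:
        status = f"{record['duration_minutes']} min"
    qualifier = (
        f"{record['leading_cause_confidence']} confidence, {record['diagnosis_state']}, "
        f"technician step {record['technician_step']}"
    )
    return f"{record['asset_id']}: {status}. {record['leading_cause']} ({qualifier})"


record = {
    "asset_id": "HAAS-VF4-02",
    "ended_at": None,
    "duration_minutes": None,
    "leading_cause": "Spindle bearing failure, accelerated by coupling misalignment",
    "leading_cause_confidence": "medium",
    "safety_flagged": False,
    "diagnosis_state": "advisory",
    "technician_step": "pending",
}
print(exception_line(record))
```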

---

## Missing behavior for the consumer

| Situation | What `daily-production-report` does |
|---|---|
| No downtime records at all | Degrades. Say downtime data was not available. **Never render an empty section**, which reads as no downtime |
| `ended_at` and `duration_minutes` both null | Degrades. List under exceptions as ongoing; exclude from the minutes ranking and say it was excluded |
| `reason_code` absent, or heavily weighted to "Other" | Degrades. Report the coverage problem as a finding |
| `production_day` absent | Blocks for that row. Without it the row cannot be attributed to a day, and guessing moves output between days |
| `started_at` naive or unresolved | Blocks for that row, per rule 4 |
| `safety_flagged` absent | Blocks. Treat a missing safety flag as unknown and say so, never as false |
| `diagnosis_state` is `advisory` | Degrades. Attribute the cause as proposed, never as established |
| `technician_step` is `skipped` or `pending` | Degrades. Say which beside the cause, in the report and on the dashboard |
| `safety_reason` absent on a version 2 record | Degrades. Show the flag; say no reason was recorded |
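
The per-row cases in this table can be sketched as one triage pass. The two
log-wide cases (no records at all, codes weighted to "Other") need the whole log
and are left out. It assumes `started_at` is already parsed to a `datetime` and
that only diagnosis records carry diagnosis fields; `triage` and the message
wording are hypothetical.

```python
from datetime import datetime


def triage(row):
    """Hypothetical helper: return (blocks, degrades) for one downtime row."""
    blocks, degrades = [], []
    if row.get("production_day") is None:
        blocks.append("production_day absent")
    started_at = row.get("started_at")
    # Assumption: an unresolved timestamp arrives as anything but a datetime.
    if not isinstance(started_at, datetime) or started_at.utcoffset() is None:
        blocks.append("started_at naive or unresolved")
    if row.get("ended_at") is None and row.get("duration_minutes") is None:
        degrades.append("ongoing, excluded from the minutes ranking")
    if not row.get("reason_code"):
        degrades.append("reason_code absent")
    # Assumption: export rows carry no diagnosis fields, so they stop here.
    if row.get("source_system") != "breakdown_diagnosis":
        return blocks, degrades
    if row.get("safety_flagged") is None:
        blocks.append("safety flag unknown")
    elif row.get("contract_version") == 2 and not row.get("safety_reason"):
        degrades.append("no safety reason recorded")
    if row.get("diagnosis_state") == "advisory":
        degrades.append("cause is proposed, not established")
    if row.get("technician_step") in ("skipped", "pending"):
        degrades.append(f"technician step {row['technician_step']}")
    return blocks, degrades
```

Collecting every reason, rather than stopping at the first, lets the report say
all of what was wrong with a row.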

## If no CMMS connector is live

Limble, the CMMS in the worked example, is not one of the four supported
connectors. It is added through `custom-connector`, so having no live CMMS
connector is the default case.

The contract does not change. `maintenance_wo` and `cited_work_orders` are
populated from exported maintenance history rather than live tickets, and
`pm_adjustment_proposed` may be false because the current PM interval was not
readable.

The one thing that must change is disclosure: the record is export-sourced, and
the consumer's freshness banner must name it as such, so nobody reads a nightly
export as this morning's tickets.
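
A minimal sketch of such a banner. Neither `connector_live` nor `exported_at` is
a field of this contract; both are assumed to be known to the consumer from
elsewhere, and the wording and function name are hypothetical.

```python
from datetime import datetime
from typing import Optional


def freshness_banner(connector_live: bool, exported_at: Optional[datetime] = None) -> str:
    """Hypothetical helper: name where the maintenance history came from."""
    if connector_live:
        return "Maintenance history: live CMMS tickets"
    if exported_at is None:
        # An unknown export time is stated, not guessed.
        return "Maintenance history: export of unknown age, not live tickets"
    stamp = exported_at.strftime("%Y-%m-%d %H:%M %z")
    return f"Maintenance history: export taken {stamp}, not live tickets"
```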
