# Contract: the floor layout

**Emitted by** `daily-production-report`, step 9a, in an attended setup turn only
**Consumed by** `daily-production-report`, step 9a, on every later run, to draw the floor view
**Chains** 3 (the morning report inside the pulse reads the same profile)
**Contract version** 2

Rules that govern every contract are in [README.md](README.md). Where the
profile is stored and how it is saved are described in `../replies.md`, under
*The plant setup and the rates: two private pages*.

---

## Why it exists

A plant manager gives Claude their floor plan once. Every later report, in any
new task, draws each machine's figures where that machine sits, with no
re-upload. To make that possible, the layout is stored **inside the plant
profile**, as one section per site, and travels with the profile on the plant
setup page that every skill brings in with `plant_setup.py find`. The drawing
itself is never stored, only what was read from it.

**Only the setup turn writes it**, and only after the person has confirmed the
matches and typed a name or role. Every other run only reads it.
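
The write rule can be sketched as one gate that either refuses the save or
returns the `Layout version` to write. It also folds in two rules from *Header
lines*: a `poor` read is never saved, and no `Confirmed by` value means no
save. The function name, its parameters and the exception types are
hypothetical, not part of any skill.

```python
from typing import Optional


# Hypothetical helper: the name, parameters and exceptions are illustrative.
def next_layout_version(
    is_setup_turn: bool,
    matches_confirmed: bool,
    confirmed_by: str,
    read: str,
    saved_version: Optional[int],
) -> int:
    """Return the Layout version to write, or raise if the save is refused."""
    if not is_setup_turn:
        raise PermissionError("only the setup turn writes the layout")
    if not matches_confirmed:
        raise ValueError("the person has not confirmed the matches")
    if not confirmed_by.strip():
        raise ValueError("no typed name or role, so no save")
    if read not in ("clean", "partial"):
        raise ValueError("only a clean or partial read is saved")
    # Assumption: None means no section exists yet. A stored section with no
    # version line is passed in as 1.
    return 1 if saved_version is None else saved_version + 1


print(next_layout_version(True, True, "plant manager", "clean", None))  # 1
```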

---

## Where it lives

The layout is a `### Floor layout - <site>` section of the `## Plant context`
block, one per site, placed after the profile's other sections. It holds no
rate value and no email address, so the plant setup page accepts it.
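
A consumer might locate one site's section along these lines. This is a
minimal sketch, assuming the profile is plain Markdown text and a section runs
until the next heading of level 1 to 3. `find_layout` and the sample profile
are hypothetical.

```python
from typing import Optional


# Hypothetical helper: assumes the profile is one Markdown string.
def find_layout(profile: str, site: str) -> Optional[str]:
    """Return the site's floor layout section, or None when it is absent."""
    heading = f"### Floor layout - {site}"
    lines = profile.splitlines()
    in_context = False
    for start, line in enumerate(lines):
        text = line.rstrip()
        if text.startswith("## "):
            # Only headings inside the Plant context block count.
            in_context = text == "## Plant context"
        elif in_context and text == heading:
            end = start + 1
            # The section stops at the next heading of level 1 to 3.
            while end < len(lines) and not lines[end].startswith(("# ", "## ", "### ")):
                end += 1
            return "\n".join(lines[start:end]).rstrip()
    return None


# Hypothetical, shortened profile.
profile = "## Plant context\n\n### Floor layout - Fairview\n\n- **Aspect:** 1.60\n"
print(find_layout(profile, "Fairview"))
```

A `None` result is the *whole section* case under *Missing behavior*.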

## Header lines

| Field | Type | Behavior | Notes |
|---|---|---|---|
| `Layout version` | integer | Required | Starts at 1 and goes up by 1 on every save. A section with no version line is version 1 |
| `Contract version` | integer | Required | Currently 2. When absent, read as 1, with the defaults under *Missing behavior* |
| `Drawing` | string | Required | File name, sha256 (first 12 characters), date received, machines read, unlabeled shapes, legend used yes or no. Provenance only |
| `Aspect` | number | Required | The drawing's width divided by its height. The schematic keeps it at any width |
| `Read` | `clean`, `partial` or `poor` | Required | A `poor` read is never saved |
| `Zones` | list | Required | `Name (x,y,w,h)` per area, separated by `;`. Optional outline points after the box for an irregular zone: `Name (x,y,w,h) [x1,y1 x2,y2 ...]` |
| `Confirmed by` | string | Required | The name or role the person typed, and the date. Never taken from the account. No value, no save |
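
`Zones` is a header line with an inner grammar, so here is one way it
could be parsed. The sketch assumes zone names contain no `;` and that outline
points are separated by spaces, as in the notation above. `Zone` and
`parse_zones` are hypothetical names.

```python
import re
from dataclasses import dataclass, field

# Name, then (x,y,w,h), then an optional [x1,y1 x2,y2 ...] outline.
ZONE = re.compile(r"(?P<name>.+?) \((?P<box>[^()]+)\)(?: \[(?P<outline>[^\]]+)\])?")


# Hypothetical type: not defined by the contract.
@dataclass
class Zone:
    name: str
    box: tuple
    outline: list = field(default_factory=list)  # empty: draw the box


def parse_zones(value: str) -> list:
    """Parse the Zones header value into Zone objects, in order."""
    zones = []
    for part in value.split(";"):  # assumes no ';' inside a zone name
        match = ZONE.fullmatch(part.strip())
        if match is None:
            raise ValueError(f"unreadable zone: {part.strip()!r}")
        box = tuple(float(n) for n in match["box"].split(","))
        if len(box) != 4:
            raise ValueError(f"zone box needs x,y,w,h: {part.strip()!r}")
        points = (match["outline"] or "").split()
        outline = [tuple(float(n) for n in p.split(",")) for p in points]
        zones.append(Zone(match["name"], box, outline))
    return zones


zones = parse_zones("Cell A (0.03,0.06,0.44,0.40); Cell B (0.53,0.06,0.44,0.40)")
print([zone.name for zone in zones])  # ['Cell A', 'Cell B']
```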

## Machine rows

One pipe table, with one row per labeled shape on the drawing. Positions are
normalized from 0 to 1 on the drawing, with the origin at the top left.

| Column | Type | Behavior | Notes |
|---|---|---|---|
| `Label` | string | Required | Verbatim from the drawing, `?` appended when the read mark is `unsure` |
| `Asset` | string or `-` | Required | The asset key, verbatim from the data. `-` when unmapped |
| `Asset name` | string or `-` | Required | The asset's own spelling in the data, so both spellings stay visible |
| `Box` | `x,y,w,h` | Required | Normalized 0 to 1 |
| `Zone` | string | Required | A zone named in `Zones` |
| `Read` | `clear` or `unsure` | Required | An `unsure` label is never `confirmed` |
| `Status` | `confirmed`, `proposed` or `unmapped` | Required | Only `confirmed` draws figures |
| `Confirmed at` | date or `-` | Required | The date the person confirmed the match, for `confirmed` rows. `-` otherwise |

An unlabeled shape that the person said is not a machine gets no row.
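
The column rules can be checked row by row, and a normalized `Box` can be
placed at any width using `Aspect`. This sketch assumes each row has already
been split into a dict keyed by column name, and that positions are rounded to
whole pixels. `check_row` and `to_pixels` are hypothetical names.

```python
# Hypothetical helpers: a row is assumed to be a dict keyed by column name.
def check_row(row: dict, zone_names: set) -> list:
    """Return the column rules this row breaks (empty when it is valid)."""
    problems = []
    box = [float(n) for n in row["Box"].split(",")]
    if len(box) != 4 or not all(0 <= n <= 1 for n in box):
        problems.append("Box must be x,y,w,h, each from 0 to 1")
    if row["Zone"] not in zone_names:
        problems.append("Zone is not named in Zones")
    if row["Read"] not in ("clear", "unsure"):
        problems.append("Read must be clear or unsure")
    if row["Status"] not in ("confirmed", "proposed", "unmapped"):
        problems.append("unknown Status")
    if row["Read"] == "unsure" and not row["Label"].endswith("?"):
        problems.append("an unsure Label ends with ?")
    if row["Read"] == "unsure" and row["Status"] == "confirmed":
        problems.append("an unsure label is never confirmed")
    if row["Status"] == "unmapped" and row["Asset"] != "-":
        problems.append("an unmapped row has Asset -")
    if row["Status"] == "confirmed" and row["Confirmed at"] == "-":
        problems.append("a confirmed row needs a date")
    return problems


def to_pixels(box: str, aspect: float, width: int) -> tuple:
    """Scale a normalized box; height follows from Aspect = width / height."""
    height = width / aspect
    x, y, w, h = (float(n) for n in box.split(","))
    return round(x * width), round(y * height), round(w * width), round(h * height)


print(to_pixels("0.07,0.16,0.16,0.22", 1.60, 800))  # (56, 80, 128, 110)
```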

---

## Worked example

```
### Floor layout - Fairview

- **Layout version:** 1
- **Contract version:** 2
- **Drawing:** fairview-floor-plan.png, sha256 18c963f688f7, received 2026-11-10, 7 machines read, 1 unlabeled shape, legend used no
- **Aspect:** 1.60
- **Read:** clean
- **Zones:** Cell A (0.03,0.06,0.44,0.40); Cell B (0.53,0.06,0.44,0.40); Cell C (0.03,0.54,0.44,0.40); Cell D (0.53,0.54,0.44,0.40)
- **Confirmed by:** plant manager, 2026-11-10

| Label | Asset | Asset name | Box | Zone | Read | Status | Confirmed at |
|---|---|---|---|---|---|---|---|
| Mazak QT250 | MAZAK-QT-01 | Mazak QT250 | 0.07,0.16,0.16,0.22 | Cell A | clear | confirmed | 2026-11-10 |
| Mazak QT250 #4 | MAZAK-QT-04 | Mazak QT250 #4 | 0.27,0.16,0.16,0.22 | Cell A | clear | confirmed | 2026-11-10 |
| Haas VF4 #2 | HAAS-VF4-02 | Haas VF4 #2 | 0.57,0.16,0.16,0.22 | Cell B | clear | confirmed | 2026-11-10 |
| Haas VF4 #5 | HAAS-VF4-05 | Haas VF4 #5 | 0.77,0.16,0.16,0.22 | Cell B | clear | confirmed | 2026-11-10 |
| Puma 3 | DOOSAN-PUMA-03 | Doosan Puma 3 | 0.07,0.64,0.16,0.22 | Cell C | clear | confirmed | 2026-11-10 |
| Puma 7 | DOOSAN-PUMA-07 | Doosan Puma 7 | 0.27,0.64,0.16,0.22 | Cell C | clear | confirmed | 2026-11-10 |
| Okuma Genos M560 | OKUMA-GENOS-02 | Okuma Genos M560 | 0.57,0.64,0.16,0.22 | Cell D | clear | confirmed | 2026-11-10 |
| Bar saw | - | - | 0.77,0.64,0.16,0.22 | Cell D | clear | unmapped | - |
```

`HAAS-UMC-01` is in the data but has no row, so every report lists it under
*Not on the floor plan* with its figures. `Bar saw` is on the drawing but not
in the data, so it is drawn as a neutral outline and listed under *On the
plan, not in the data*.
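
Those two lists come from comparing the rows with the asset keys in the data.
A minimal sketch on three of the example's rows, assuming an asset named on
any row counts as being on the plan, whatever its status, and that a row with
`Asset` set to `-` is the one missing from the data. `reconcile` is a
hypothetical name.

```python
# Hypothetical helper: rows are dicts keyed by column name.
def reconcile(rows: list, data_assets: list) -> dict:
    """Split out the machines that appear on only one side."""
    # Assumption: any named asset counts as on the plan, whatever its Status.
    on_plan = {row["Asset"] for row in rows if row["Asset"] != "-"}
    return {
        "Not on the floor plan": [a for a in data_assets if a not in on_plan],
        "On the plan, not in the data": [
            row["Label"] for row in rows if row["Asset"] == "-"
        ],
    }


rows = [
    {"Label": "Puma 7", "Asset": "DOOSAN-PUMA-07"},
    {"Label": "Okuma Genos M560", "Asset": "OKUMA-GENOS-02"},
    {"Label": "Bar saw", "Asset": "-"},
]
lists = reconcile(rows, ["DOOSAN-PUMA-07", "OKUMA-GENOS-02", "HAAS-UMC-01"])
print(lists["Not on the floor plan"])         # ['HAAS-UMC-01']
print(lists["On the plan, not in the data"])  # ['Bar saw']
```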

---

## Missing behavior

| Absent | What the consumer does |
|---|---|
| The whole section | Skip the floor view with one line: *"No floor layout is on file. Attach a floor plan (PDF or image) to set one up."* Nothing else in the report changes |
| `Layout version` or `Contract version` | Read as version 1. Rows with no `Read` column are `clear`; rows with no `Status` column are `proposed`, so they draw no figures until confirmed again |
| `Confirmed by` | Every row is treated as `proposed`. The view draws outlines only and says the layout needs confirming |
| `Aspect` | Use the width divided by the height of the bounding box of all zones |
| A zone's outline points | Draw its box |
| A machine's figures-block row | *No data*, grey, out of every average. Never 0% |
| A machine's OEE, with the row present | *OEE N/A*, grey, availability shown, the reason listed |
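
The header and row defaults can be applied once, before anything is drawn.
This is a sketch under three assumptions: the header and rows are dicts, each
missing version line is set to 1 on its own, and the `Aspect` fallback is the
zones' bounding-box width divided by its height. `apply_defaults`,
`tile_state` and the `oee` key are hypothetical.

```python
from typing import Optional


# Hypothetical helper: zone_boxes is a list of (x, y, w, h) tuples.
def apply_defaults(header: dict, rows: list, zone_boxes: list) -> tuple:
    """Return copies of the header and rows with missing values filled in."""
    header = {"Layout version": 1, "Contract version": 1, **header}
    if "Aspect" not in header:
        # Assumption: width / height of the box that encloses every zone.
        left = min(x for x, _, _, _ in zone_boxes)
        top = min(y for _, y, _, _ in zone_boxes)
        right = max(x + w for x, _, w, _ in zone_boxes)
        bottom = max(y + h for _, y, _, h in zone_boxes)
        header["Aspect"] = (right - left) / (bottom - top)
    filled = []
    for row in rows:
        row = {"Read": "clear", "Status": "proposed", **row}
        if not header.get("Confirmed by"):
            row["Status"] = "proposed"  # no confirmer: outlines only
        filled.append(row)
    return header, filled


def tile_state(row: dict, figures: Optional[dict]) -> str:
    """Say what one machine's tile shows. The 'oee' key is an assumption."""
    if row["Status"] != "confirmed":
        return "outline"  # only confirmed rows draw figures
    if figures is None:
        return "No data"  # never 0%
    if figures.get("oee") is None:
        return "OEE N/A"
    return "figures"


boxes = [(0.03, 0.06, 0.44, 0.40), (0.53, 0.54, 0.44, 0.40)]
header, rows = apply_defaults({}, [{"Label": "Puma 3", "Status": "confirmed"}], boxes)
print(round(header["Aspect"], 2), rows[0]["Status"])  # 1.07 proposed
```

Because zone boxes are normalized, this fallback only approximates the
drawing's shape: the Fairview zones give about 1.07, against a stored `Aspect`
of 1.60.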
