# Contract: the geometry estimate

**Emitted by** `rfq-to-quote`, at the design step (step 7), or typed by an
estimator by hand
**Consumed by** `quote-build`, at the hours step
**Chain** 1, RFQ to quote (steps 7 to 9)
**Contract version** 1

Rules that govern every contract are in [README.md](README.md).

---

## What this carries, and what it never carries

**The part as the plant would make it, read from the customer's drawing:** the
stock, the datums, every feature with the tolerance that drives it, the setups
and the operation list. It is what `quote-build` derives hours from when no
routing for this part and revision exists, and what it cross-checks a routing
against when one does.

**It carries no hours, no rates and no prices.** Hours are derived from it by
`quote-build` after Gate 3, because hours derived from a model nobody has
confirmed are a guess with a decimal point. A geometry estimate that grew an
hours column would let an unconfirmed model price a job.

**It is an internal estimating aid and never goes to a customer.** The model
it describes was generated by the plant to estimate from. It is not the
customer's design, it is not a proposal, and nothing in it is sent. That
includes `cost_down_proposals`: a cheaper way to make the part is an idea for
the estimator, not a change offered to the customer.

**It must be hand-authorable.** Where Fusion is not connected, an estimator
can type the feature list from the drawing into this shape, and the hours step
runs on it exactly as it would on a generated one. So every model-only field
may be null, and the required core is what a person reading a print can fill
in.
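
The rule that an estimate carries no hours, rates or prices can be checked on
the field names alone. A minimal sketch, assuming the estimate has been parsed
from YAML into plain dicts and lists. The helper `pricing_keys`, its word list
and the `run_hours` key are hypothetical; the contract names no validator.

```python
# Assumed word list: the contract does not define one.
FORBIDDEN_WORDS = {"hour", "hours", "hrs", "rate", "rates", "price", "prices"}


def pricing_keys(node, path=""):
    """Hypothetical helper: the path of every key naming hours, a rate or a price."""
    found = []
    if isinstance(node, dict):
        for key, value in node.items():
            here = f"{path}.{key}" if path else str(key)
            # Whole words only, so `generated_at` and
            # `drawing_revision_priced_to` are not caught by accident.
            if FORBIDDEN_WORDS & set(str(key).lower().split("_")):
                found.append(here)
            found.extend(pricing_keys(value, here))
    elif isinstance(node, list):
        for index, item in enumerate(node):
            found.extend(pricing_keys(item, f"{path}[{index}]"))
    return found


# `run_hours` is a made-up key standing in for an hours column.
print(pricing_keys({"operations": [{"op_seq": 10, "run_hours": 0.4}]}))
# ['operations[0].run_hours']
```

A check on keys does not see hours typed into a free-text value, so it backs up
the estimator's reading at Gate 3 and does not replace it.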

---

## Header

| Field | Type | Behavior | Notes |
|---|---|---|---|
| `contract_version` | integer | Required | |
| `site` | string | Required | Rule 7 |
| `inquiry_ref` | string | Required | The intake form's `rfq_reference`, or the inquiry's own reference where the customer gave none |
| `line_no` | integer | Required | The intake form line this estimates. One estimate per line |
| `part_number` / `part_number_verbatim` | string or null | Degrades | Rule 3. Null on a new part with no number yet |
| `geometry_path` | enum | Required | `C2`, `C1`, `B`, `A`, `none`. Carried from the intake form's `geometry_path`, after any reclassification at `rfq-to-quote` step 7. See the path table below |
| `drawing_revision_priced_to` | string or null | Required | The revision every feature below was read from. Null only where there is no drawing: path A, where the estimate then supports a ROM (rough order of magnitude) only, and path C1, where each feature's `source_ref` names the STEP file |

### The paths

| Path | What it means | `origin` |
|---|---|---|
| `C2` | A drawing (PDF, image or text extract). The model is generated from the drawing's dimensions, tolerances and notes | `built_from_drawing`, or `hand_entered` |
| `C1` | A STEP or other 3D file, and no drawing. The file is imported and read; nothing is generated. **STEP import through the connector is unverified**, and so is reading the STEP as text without CAD. A C1 line with a drawing is C2 | `customer_step`, or `hand_entered` |
| `B` | A drawing plus a different prior part whose model on file is named as the starting point. The prior model is opened, the drawing's changes applied, and the result saved as a new document; **the prior model is never overwritten**. A new revision of the same part is C2. Where the prior model is unavailable the line falls back to C2 and the estimate says so | `adapted_from_prior` |
| `A` | Text specifications, no drawing. Built with the same calls as C2, every dimension and tolerance `from_text`. **The estimate supports a ROM only, never a firm quote** | `built_from_text`, or `hand_entered` |
| `none` | No geometry in the package — a repeat part named by number only | No estimate. Priced from its routing or actuals after Gate 3, or a question back to the customer |
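
The path table and the null rule on `drawing_revision_priced_to` reduce to a
lookup. A minimal sketch, assuming the estimate is parsed into dicts with the
nesting of the worked example; `check_path` and the message wording are
hypothetical.

```python
# The `origin` column of the path table. Path `none` has no estimate at all.
ALLOWED_ORIGINS = {
    "C2": {"built_from_drawing", "hand_entered"},
    "C1": {"customer_step", "hand_entered"},
    "B": {"adapted_from_prior"},
    "A": {"built_from_text", "hand_entered"},
}
NO_DRAWING_PATHS = {"A", "C1"}


def check_path(estimate):
    """Hypothetical helper: list where path, origin and revision disagree."""
    path = estimate["geometry_path"]
    if path == "none":
        return ["path none carries no estimate"]
    problems = []
    origin = estimate["model"]["origin"]
    if origin not in ALLOWED_ORIGINS[path]:
        problems.append(f"origin {origin} is not allowed on path {path}")
    # The revision may be null only where there is no drawing.
    if estimate["drawing_revision_priced_to"] is None and path not in NO_DRAWING_PATHS:
        problems.append(f"path {path} needs drawing_revision_priced_to")
    return problems


# A path B line that fell back but kept its B label is caught.
print(check_path({
    "geometry_path": "B",
    "drawing_revision_priced_to": "1",
    "model": {"origin": "built_from_drawing"},
}))
# ['origin built_from_drawing is not allowed on path B']
```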

## Model

| Field | Type | Behavior | Notes |
|---|---|---|---|
| `origin` | enum | Required | `built_from_drawing`, `adapted_from_prior`, `customer_step`, `built_from_text`, `hand_entered`. Per the path table above. `geometry_path` is the path that actually ran: a path B line that fell back is `C2` and `built_from_drawing` |
| `document_ref` | string or null | Degrades | The new Fusion document the model lives in. Null on `hand_entered` |
| `base_model_ref` | string or null | Optional | The prior part's model and the version it was opened at, path B only. **Never overwritten** — the producer reads its version again after the run and stops if it moved. Null on every other path, including a path B line that fell back to C2 |
| `cad_backend` | enum | Required | `fusion` or `none`. `none` on `hand_entered`, and on `customer_step` when the STEP was read as text without CAD |
| `generated_at` | timestamp with zone or null | Degrades | Rule 4. Null on `hand_entered` |
| `document_integrity` | object | Required | See below |
| `model_checks` | object or null | Degrades | Bounding box and volume read back from the model, and the hand calculation they were checked against, each with its unit |
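
Several of these fields must be null or `none` depending on the origin and the
path. One way to sketch those rules, assuming a parsed estimate in which a
missing key reads as null; `check_model` is a hypothetical name.

```python
def check_model(estimate):
    """Hypothetical helper: list model fields set where the table says null."""
    model = estimate["model"]
    problems = []
    if model["origin"] == "hand_entered":
        # A typed estimate has no Fusion document and was never generated.
        for field in ("document_ref", "generated_at"):
            if model.get(field) is not None:  # assumed: missing means null
                problems.append(f"{field} must be null on hand_entered")
        if model["cad_backend"] != "none":
            problems.append("cad_backend must be none on hand_entered")
    # Only path B names a prior model; a fallback to C2 clears the reference.
    if estimate["geometry_path"] != "B" and model.get("base_model_ref") is not None:
        problems.append("base_model_ref is for path B only")
    return problems


print(check_model({
    "geometry_path": "C2",
    "model": {"origin": "hand_entered", "cad_backend": "none"},
}))
# []
```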

### `document_integrity`

The Fusion connector can replay an earlier script into every later call until
Fusion restarts, which puts geometry nobody asked for into the document. So
the bodies and sketches are listed before and after every design step, and the
result travels with the estimate.

| Field | Type | Behavior | Notes |
|---|---|---|---|
| `result` | enum | Required | `clean`, `foreign_geometry`, `not_checked`, `not_applicable`. `not_applicable` only where no CAD document was opened: `hand_entered`, or a STEP read as text |
| `bodies_before` / `bodies_after` | list of strings or null | Degrades | Names as Fusion listed them |
| `sketches_before` / `sketches_after` | list of strings or null | Degrades | |
| `checked_at` | timestamp with zone or null | Degrades | Rule 4 |
| `detail` | string or null | Required when `result` is not `clean` | What was found, or why it could not be checked |

**An estimate with `foreign_geometry` is not emitted as a usable estimate.**
The step failed; the estimate exists only to say so.
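
The contract fixes the shape of the result. A minimal sketch of the
comparison: every new body and sketch must be one the step created, by name,
so foreign means listed after the step but neither there before nor expected
from it. The `expected` argument, the function name and the name `Stray_Body`
are hypothetical, and no Fusion call is shown.

```python
from datetime import datetime, timezone


def document_integrity(before, after, expected):
    """Hypothetical helper. Each argument maps "bodies" and "sketches" to name
    lists; `before` or `after` is None when the listing could not be read."""
    if before is None or after is None:
        return {"result": "not_checked", "checked_at": None,
                "detail": "bodies and sketches could not be listed"}
    foreign = []
    for kind in ("bodies", "sketches"):
        # Every new body and sketch must be one this step created, by name.
        extra = [name for name in after[kind]
                 if name not in before[kind] and name not in expected[kind]]
        foreign.extend(f"{kind}: {name}" for name in extra)
    return {
        "result": "foreign_geometry" if foreign else "clean",
        "bodies_before": before["bodies"], "bodies_after": after["bodies"],
        "sketches_before": before["sketches"], "sketches_after": after["sketches"],
        "checked_at": datetime.now(timezone.utc).isoformat(),
        "detail": "; ".join(foreign) or None,  # null only when clean
    }


empty = {"bodies": [], "sketches": []}
planned = {"bodies": ["Bracket_Upper"], "sketches": ["Profile_Top", "Bore_Sketch"]}
seen = {"bodies": ["Bracket_Upper", "Stray_Body"], "sketches": planned["sketches"]}
print(document_integrity(empty, seen, planned)["detail"])
# bodies: Stray_Body
```

Geometry replayed ahead of the first listing would pass this comparison, so
the `before` lists need checking too: a fresh document should list none.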

## Stock

| Field | Type | Behavior | Notes |
|---|---|---|---|
| `material` | string | Required | As the drawing states it, with `source_ref` |
| `form` | string or null | Degrades | Bar, plate, round, casting. As the drawing or the material spec states it |
| `size` | string or null | Degrades | With units |
| `fit_check` | object or null | Degrades | `part_envelope`, `cleanup_allowance` (with unit and where it came from), `fits` (boolean), `flag` (string or null — what does not fit, or what fits only without cleanup) |
| `source_ref` | string | Required | |
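
For a rectangular section cut from round bar, the fit comes down to the
diagonal of the section with cleanup added. A minimal sketch using the worked
example's numbers, in inches. `round_bar_fit` is hypothetical, and so is the
choice to report `fits` as false when the part fits only without cleanup.

```python
import math


def round_bar_fit(width, height, allowance, bar_dia):
    """Hypothetical helper: does a width x height section clean up in round bar?"""
    # The allowance is per side, so it is added twice to each dimension.
    diagonal = math.hypot(width + 2 * allowance, height + 2 * allowance)
    margin = bar_dia - diagonal
    if margin >= 0:
        flag = None
    elif math.hypot(width, height) <= bar_dia:
        flag = "fits only without cleanup"  # assumed: still reported as not fitting
    else:
        flag = "section is larger than the bar"
    return {"diagonal": diagonal, "margin": margin, "fits": margin >= 0, "flag": flag}


fit = round_bar_fit(2.000, 1.250, 0.050, 2.5)
print(f"{fit['diagonal']:.3f} {fit['margin']:.3f} {fit['fits']}")
# 2.496 0.004 True
```

The sketch treats the corners as sharp, which is the cautious reading for a
part with corner fillets. It also uses the nominal bar size, so a thin margin
like this one still deserves a written `flag`.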

## Datums

| Field | Type | Behavior | Notes |
|---|---|---|---|
| `datums` | list of objects | Degrades | Each: `label` (A, B, C), `feature`, `basis`, `source_ref` |
| `datums[].basis` | enum | Required | `stated` — the drawing identifies the datum feature. `inferred` — assigned from the dimension scheme because the drawing references the datum without identifying its feature. **Every `inferred` datum is shown at Gate 3** |

## Features

One row per feature or patterned feature set.

| Field | Type | Behavior | Notes |
|---|---|---|---|
| `type` | string | Required | Face, pocket, through-bore, hole pattern, fillet, chamfer, slot, thread |
| `count` | integer | Required | |
| `dimension` | string | Required | With units, as read |
| `tolerance` | string or null | Degrades | As read. Null only where the drawing gives none and no general note applies, and then the missing tolerance is listed on `unreadables` |
| `tolerance_driver` | boolean | Required | True where this tolerance, not the geometry, decides the process — a reamed bore, a KC, a flatness callout |
| `surface_finish` | string or null | Degrades | As read |
| `reading_basis` | enum | Required | `printed_callout`, `general_note`, `from_text`, `unreadable_flagged`: the same vocabulary as the intake form. **A general-note tolerance applied to a feature counts as reading, and cites the note**; a value that comes from no callout, note or text is not a tolerance at all. Path A rows are all `from_text`. A path C1 row read from a STEP file has no tolerance to read: `tolerance` null, `unreadable_flagged`, and on `unreadables` |
| `source_ref` | string | Required | View and zone, or the note number. A feature with no `source_ref` is not permitted |
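
The row rules above can be sketched as one check. It rests on two assumptions
the contract does not state: a feature is matched to its `unreadables` entry by
`source_ref` equal to `where`, as in the path A example, and a note is cited
when the word "note" appears in `source_ref`. `check_feature` is hypothetical.

```python
READING_BASES = {"printed_callout", "general_note", "from_text", "unreadable_flagged"}


def check_feature(feature, geometry_path, unreadables):
    """Hypothetical helper: list the rules one feature row breaks."""
    source = feature.get("source_ref")
    if not source:
        return ["no source_ref"]  # not permitted, nothing else is worth checking
    problems = []
    basis = feature["reading_basis"]
    if basis not in READING_BASES:
        problems.append(f"unknown reading_basis {basis}")
    if geometry_path == "A" and basis != "from_text":
        problems.append("path A rows are all from_text")
    # Assumed test for "cites the note".
    if basis == "general_note" and "note" not in source.lower():
        problems.append("general_note row does not cite the note")
    # Assumed match: source_ref equals the unreadable's `where`.
    listed = {entry["where"] for entry in unreadables}
    if feature.get("tolerance") is None and source not in listed:
        problems.append("null tolerance is not on unreadables")
    return problems


bore = {"type": "through-bore", "tolerance": None,
        "reading_basis": "from_text", "source_ref": "rfq email, para 3"}
print(check_feature(bore, "A", []))
# ['null tolerance is not on unreadables']
```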

## Setups and operations

| Field | Type | Behavior | Notes |
|---|---|---|---|
| `setups` | list of objects | Degrades | Each: `setup_seq`, `faces` (which faces are reached), `fixture_note`, `machine_class` (a class from `### Machining data` in the Plant context, or the class as named when that section is absent) |
| `operations` | list of objects | Required | Each: `op_seq`, `description`, `machine_class`, `setup_seq` (null for an operation off the machine), `features` (which feature rows it cuts), `outside_process` (boolean), `assumptions` (list of strings), `source_ref` |

The operation list is the plant's proposed way to make the part. **It is
confirmed at Gate 3 and only then derived into hours.**
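
Operations point at setups and at feature rows, so both references can dangle.
A minimal sketch of the cross-check, where an operation names a feature row
by its `type`, as the worked example does. `check_operations` is hypothetical.

```python
def check_operations(estimate):
    """Hypothetical helper: list broken references in the operation list."""
    problems = []
    setups = estimate.get("setups")  # degrades, so it may be absent
    known_setups = {setup["setup_seq"] for setup in setups or []}
    known_features = {row["type"] for row in estimate["features"]}  # as in the worked example
    for op in estimate["operations"]:
        seq = op["setup_seq"]
        # A null setup_seq is an operation off the machine.
        if setups and seq is not None and seq not in known_setups:
            problems.append(f"op {op['op_seq']}: no setup {seq}")
        for name in op["features"]:
            if name not in known_features:
                problems.append(f"op {op['op_seq']}: no feature {name}")
    return problems


print(check_operations({
    "features": [{"type": "face"}, {"type": "fillet"}],
    "setups": [{"setup_seq": 1}],
    "operations": [{"op_seq": 30, "setup_seq": 2, "features": ["face"]}],
}))
# ['op 30: no setup 2']
```

Matching on `type` stops working once two rows share a type, such as two
different hole patterns. Those rows would need a more specific label.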

## Tolerances, unreadables and questions

| Field | Type | Behavior | Notes |
|---|---|---|---|
| `tolerances` | list of objects | Required | Every tolerance read: `characteristic`, `value`, `reading_basis`, `source_ref`, `key_characteristic` (the drawing's KC label or null) |
| `unreadables` | list of objects | Required, may be empty | Each: `what` could not be read, `where`, and `why` it matters. An empty list states that everything was read |
| `questions_for_estimator` | list of strings | Required, may be empty | Inferred datums, assumptions in the operation list, anything the estimator must rule on at Gate 3 |
| `cost_down_proposals` | list of objects | Optional | Each: `idea`, `why`, `what_it_would_change`. **Internal only.** Never on the customer quote and never offered to the customer: proposing a design change back is a different workflow with its own gate, and it is not built |
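
Two sources of questions are already in the estimate: inferred datums and the
assumptions on each operation. A minimal sketch that seeds
`questions_for_estimator` from them, so no inferred datum misses Gate 3.
`draft_questions` and the wording of each question are hypothetical.

```python
def draft_questions(estimate):
    """Hypothetical helper: a first list of Gate 3 questions."""
    # Every inferred datum is shown; stated datums need no ruling.
    questions = [
        f"Datum {datum['label']} inferred as {datum['feature']}. Confirm."
        for datum in estimate.get("datums") or []
        if datum["basis"] == "inferred"
    ]
    for op in estimate["operations"]:
        questions.extend(
            f"Op {op['op_seq']} assumes: {assumption}. Confirm."
            for assumption in op["assumptions"]
        )
    return questions


sample = {
    "datums": [
        {"label": "A", "feature": "bottom face", "basis": "stated"},
        {"label": "B", "feature": "long side face", "basis": "inferred"},
    ],
    "operations": [{"op_seq": 20, "assumptions": ["bore reamed to hold KC-1"]}],
}
for question in draft_questions(sample):
    print(question)
# Datum B inferred as long side face. Confirm.
# Op 20 assumes: bore reamed to hold KC-1. Confirm.
```

Anything else the estimator must rule on still has to be added by whoever read
the drawing.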

## Approval

| Field | Type | Behavior | Notes |
|---|---|---|---|
| `approval.status` | enum | Required | `draft`, `confirmed`, `declined`. **The skill emits `draft`, always.** Only the estimator moves it, at Gate 3 |
| `approval.by` | string or null | Required when not `draft` | The estimator who ruled |
| `approval.at` | timestamp with zone or null | Required when not `draft` | Rule 4 |
| `approval.note` | string or null | Optional | What the estimator changed or ruled on — a corrected datum, a removed operation |

Per rule 8, a consumer reads this state rather than inferring approval from
context. The skill that built the model never marks it confirmed.
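
One way to keep the two roles apart is to give them separate constructors: the
skill's can only produce `draft`, and the estimator's refuses a ruling with no
name or no zone. A minimal sketch; the function names, the name `estimator-1`
and the ruling time are hypothetical.

```python
from datetime import datetime, timedelta, timezone


def emitted_approval():
    """Hypothetical helper: what the skill emits, always."""
    return {"status": "draft", "by": None, "at": None, "note": None}


def gate3_ruling(status, by, at, note=None):
    """Hypothetical helper: the block recorded when the estimator rules."""
    if status not in ("confirmed", "declined"):
        raise ValueError("a ruling is confirmed or declined")
    if not by:
        raise ValueError("approval.by is required when not draft")
    if at.utcoffset() is None:
        raise ValueError("approval.at needs a time zone")
    return {"status": status, "by": by, "at": at.isoformat(), "note": note}


def is_confirmed(estimate):
    """The consumer reads the state and infers nothing from context."""
    return estimate["approval"]["status"] == "confirmed"


# Made-up estimator and time.
ruled_at = datetime(2026, 10, 13, 14, 0, tzinfo=timezone(timedelta(hours=-4)))
print(gate3_ruling("confirmed", "estimator-1", ruled_at)["at"])
# 2026-10-13T14:00:00-04:00
```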

---

## Worked example

PN-4471-B Rev 2, path C2, built in Fusion from the drawing. Integrity clean.
Datum A is identified on the drawing; B and C are referenced in the KC-2
feature control frame but their features are not identified, so they are
inferred and go to Gate 3.

```yaml
contract_version: 1
site: Fairview
inquiry_ref: "EH-RFQ-0912"
line_no: 1
part_number: PN-4471-B
part_number_verbatim: "4471-B"
geometry_path: C2
drawing_revision_priced_to: "2"

model:
  origin: built_from_drawing
  document_ref: "fusion://Fairview/estimates/EH-RFQ-0912_L1_PN-4471-B_R2"
  base_model_ref: null
  cad_backend: fusion
  generated_at: 2026-10-13T10:41:00-04:00
  document_integrity:
    result: clean
    bodies_before: []
    bodies_after: ["Bracket_Upper"]
    sketches_before: []
    sketches_after: ["Profile_Top", "Bore_Sketch"]
    checked_at: 2026-10-13T10:44:00-04:00
    detail: null
  model_checks:
    bounding_box: "2.000 x 1.250 x 0.750 in (model) vs 2.000 x 1.250 x 0.750 in (drawing)"
    volume: "1.687 in3 (model) vs 1.688 in3 (hand calc: block 1.875, less bore 0.147, less four corner fillets 0.040)"

stock:
  material: "4140 alloy steel bar, 2.5 in dia, MS-4140-BAR"
  form: round bar
  size: "2.5 in dia x 0.90 in cut length"
  fit_check:
    part_envelope: "2.000 x 1.250 in section"
    cleanup_allowance: "0.050 in per side, plant standard (Plant context)"
    fits: true
    flag: "Section with cleanup is 2.100 x 1.350 in, diagonal 2.496 in, against 2.5 in bar: fits with 0.004 in on the diameter. Any bar at the low end of its size tolerance will not clean up."
  source_ref: "drawing p1, MATERIAL"

datums:
  - { label: A, feature: "bottom face", basis: stated, source_ref: "drawing p1, view A, zone C3" }
  - { label: B, feature: "long side face", basis: inferred, source_ref: "drawing p1, KC-2 frame; feature not identified" }
  - { label: C, feature: "short end face", basis: inferred, source_ref: "drawing p1, KC-2 frame; feature not identified" }

features:
  - { type: face, count: 2, dimension: "0.750 in thick", tolerance: "±0.005 in", tolerance_driver: false, surface_finish: null, reading_basis: general_note, source_ref: "drawing p1, view B, zone B2; general note 1" }
  - { type: through-bore, count: 1, dimension: "Ø0.500 in", tolerance: "+0.001/-0.000 in", tolerance_driver: true, surface_finish: null, reading_basis: printed_callout, source_ref: "drawing p1, view A, zone B3; KC-1" }
  - { type: fillet, count: 4, dimension: "R0.250 in", tolerance: "±0.005 in", tolerance_driver: false, surface_finish: null, reading_basis: general_note, source_ref: "drawing p1, view A, zones A1-A4; general note 1" }
  - { type: chamfer, count: 1, dimension: "0.010-0.020 in break, all edges", tolerance: "0.010-0.020 in", tolerance_driver: false, surface_finish: null, reading_basis: general_note, source_ref: "drawing p1, general note 2" }

setups:
  - { setup_seq: 1, faces: ["top", "bore", "perimeter"], fixture_note: "vise on sawn blank, datum A down", machine_class: VMC-3AX }
  - { setup_seq: 2, faces: ["bottom"], fixture_note: "flip on soft jaws, face to thickness", machine_class: VMC-3AX }

operations:
  - { op_seq: 10, description: "Saw blank from 2.5 in bar", machine_class: SAW, setup_seq: null, features: [], outside_process: false, assumptions: ["0.90 in cut length"], source_ref: "stock" }
  - { op_seq: 20, description: "Mill profile, fillets, bore, chamfers - setup 1", machine_class: VMC-3AX, setup_seq: 1, features: ["through-bore", "fillet", "chamfer"], outside_process: false, assumptions: ["bore reamed to hold KC-1"], source_ref: "features" }
  - { op_seq: 30, description: "Face to thickness, chamfer bottom edges - setup 2", machine_class: VMC-3AX, setup_seq: 2, features: ["face", "chamfer"], outside_process: false, assumptions: [], source_ref: "features" }
  - { op_seq: 40, description: "Deburr", machine_class: DEBURR, setup_seq: null, features: ["chamfer"], outside_process: false, assumptions: [], source_ref: "general note 2" }
  - { op_seq: 50, description: "Black oxide", machine_class: OUTSIDE-FINISH, setup_seq: null, features: [], outside_process: true, assumptions: [], source_ref: "drawing p1, GENERAL, finish" }

tolerances:
  - { characteristic: "mounting bore diameter", value: "0.500 +0.001/-0.000 in", reading_basis: printed_callout, source_ref: "drawing p1, KC-1", key_characteristic: KC-1 }
  - { characteristic: "true position, mounting bore", value: "0.002 in dia at MMC, A|B|C", reading_basis: printed_callout, source_ref: "drawing p1, KC-2", key_characteristic: KC-2 }
  - { characteristic: "flatness, datum A", value: "0.001 in", reading_basis: printed_callout, source_ref: "drawing p1, KC-3", key_characteristic: KC-3 }
  - { characteristic: "all unspecified dimensions", value: "±0.005 in", reading_basis: general_note, source_ref: "drawing p1, general note 1", key_characteristic: null }

unreadables: []

questions_for_estimator:
  - "Datums B and C are referenced by KC-2 but their features are not identified. Assigned from the dimension scheme: B long side, C short end. Confirm."
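  - "Op 10 assumes a 0.90 in cut length. Confirm."
  - "Op 20 assumes the bore is reamed to hold KC-1. Confirm."
  - "KC-3 flatness 0.001 in on datum A: op 30 assumes it is held by facing on the VMC, no grind. Confirm against demonstrated capability."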

cost_down_proposals:
  - { idea: "Rectangular bar 1.375 x 2.125 in instead of 2.5 in round", why: "Removes most of the profile roughing in op 20", what_it_would_change: "Material line and op 20 run time. Internal only — the drawing calls for MS-4140-BAR round" }

approval:
  status: draft
  by: null
  at: null
  note: null
```
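
The hand calculation in `model_checks.volume` can be reproduced from the
feature rows. A minimal sketch, assuming the bore and the four corner fillets
run the full 0.750 in thickness and the edge breaks are left out; the variable
names are illustrative.

```python
import math

length, width, thickness = 2.000, 1.250, 0.750  # in, from the bounding box
bore_dia, fillet_r = 0.500, 0.250               # in, from the feature rows

block = length * width * thickness
# Assumed: the bore is a plain cylinder through the full thickness.
bore = math.pi * (bore_dia / 2) ** 2 * thickness
# Each fillet removes an r x r square less a quarter circle, four times over.
fillets = 4 * (1 - math.pi / 4) * fillet_r ** 2 * thickness
hand_calc = block - bore - fillets

print(f"{block:.3f} {bore:.3f} {fillets:.3f}")  # 1.875 0.147 0.040
print(f"{hand_calc:.4f}")                       # 1.6875
```

Under these assumptions the unrounded volume is 1.6875 in3, which sits on the
rounding boundary between the 1.687 and the 1.688 in the example.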

### What changes on the other paths

Only the fields that differ from the example above.

```yaml
# Path B: a different prior part's model, adapted and saved as new
geometry_path: B
model:
  origin: adapted_from_prior
  base_model_ref: "fusion://Fairview/parts/PN-4402-A v7 (version read again after the run: v7)"
  document_ref: "fusion://Fairview/estimates/EH-RFQ-0930_L1_PN-4402-C_R1"
questions_for_estimator:
  - "Adapted from PN-4402-A v7: flange_length 2.000 -> 2.394 in (drawing p1, view A, zone B2). Prior model untouched. Confirm."

# Path A: text specs, no drawing. ROM only
geometry_path: A
drawing_revision_priced_to: null
model: { origin: built_from_text }
features:
  - { type: through-bore, count: 1, dimension: "Ø0.500 in", tolerance: null, tolerance_driver: false, surface_finish: null, reading_basis: from_text, source_ref: "rfq email, para 3" }
unreadables:
  - { what: "bore tolerance", where: "rfq email, para 3", why: "no tolerance stated and no drawing; a firm price depends on it" }

# Path C1: a STEP file read without CAD
geometry_path: C1
drawing_revision_priced_to: null
model: { origin: customer_step, cad_backend: none, document_integrity: { result: not_applicable, detail: "STEP read as text without CAD (unverified)" } }
```

---

## Missing behavior for the consumer

| Situation | What `quote-build` does |
|---|---|
| No geometry estimate for a line with no current-revision routing | Degrades. After Gate 3 in Chain 1, the ladder starts at closed-job actuals if they exist, else first principles (rung 4), labelled. The internal sheet says the design step did not run and why |
| `approval.status` is `draft` | **Blocks rung 3 for that line.** Hours derived from an unconfirmed model do not reach a quote unless the estimator overrides the block in the run; then the internal sheet records who overrode it and that the model was unconfirmed |
| `approval.status` is `declined` | Blocks rung 3 for that line. The ladder runs without it |
| `document_integrity.result` is `foreign_geometry` | **Blocks.** The design step failed. No hours are derived from this model |
| `document_integrity.result` is `not_checked` | Degrades. Hours may be derived after Gate 3, and the internal sheet says the integrity check did not run |
| `drawing_revision_priced_to` differs from the intake form line's `revision` | **Blocks.** The estimate was built to another revision. Return to `rfq-to-quote` step 7 |
| `geometry_path` is `A`, or `origin` is `built_from_text` | Degrades. **A ROM, never a firm quote**, labelled ROM on the internal sheet and called a budgetary estimate on the customer document, which says nothing about how it was estimated. A Gate 3 yes or an override does not make it firm |
| `origin` is `customer_step` | Proceeds after Gate 3. The internal sheet says the STEP import, or the text read of it, is unverified |
| `origin` is `adapted_from_prior` with `base_model_ref` null | **Blocks rung 3 for that line.** An adapted model that does not say what it was adapted from cannot be checked |
| A `datums[].basis` is `inferred` and `approval.status` is `confirmed` | Proceeds. The estimator ruled on it at Gate 3 |
| A feature has no `source_ref` | Blocks that feature. An unsourced feature is an inference |
| `cost_down_proposals` is present | Internal sheet only. **Never inside the customer quote**, in any wording |
| `model_checks` is null | Degrades. Say the model was not checked against a hand calculation |
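
The rows that apply to an estimate in hand can be sketched as one decision,
blocks first and degrades after. The order of the checks is this sketch's own.
The table lets the estimator's override lift the `draft` block and names no
other block that it lifts. `hours_gate`, `override_by` and the verdict strings
are hypothetical.

```python
def hours_gate(estimate, intake_revision, override_by=None):
    """Hypothetical helper: (verdict, rom_only, notes)."""
    model = estimate["model"]
    integrity = model["document_integrity"]["result"]
    status = estimate["approval"]["status"]
    revision = estimate["drawing_revision_priced_to"]
    # Neither a Gate 3 yes nor an override changes this flag.
    rom_only = estimate["geometry_path"] == "A" or model["origin"] == "built_from_text"

    if integrity == "foreign_geometry":
        return "blocks", rom_only, ["design step failed"]
    if revision != intake_revision:
        return "blocks", rom_only, ["return to rfq-to-quote step 7"]
    if model["origin"] == "adapted_from_prior" and model.get("base_model_ref") is None:
        return "blocks_rung_3", rom_only, ["prior model not named"]
    if status == "declined":
        return "blocks_rung_3", rom_only, ["estimate declined"]

    notes = []
    if status == "draft":
        if override_by is None:
            return "blocks_rung_3", rom_only, ["model unconfirmed"]
        notes.append(f"model unconfirmed, allowed by {override_by}")
    if integrity == "not_checked":
        notes.append("integrity check did not run")
    if model["origin"] == "customer_step":
        notes.append("STEP import or text read is unverified")
    if model.get("model_checks") is None:
        notes.append("not checked against a hand calculation")
    # An unsourced feature is blocked alone; the rest of the line goes on.
    notes.extend(
        f"feature {row['type']} blocked: no source_ref"
        for row in estimate["features"]
        if not row.get("source_ref")
    )
    return "proceeds", rom_only, notes


# The worked example as emitted, cut down to the fields the gate reads.
emitted = {
    "geometry_path": "C2",
    "drawing_revision_priced_to": "2",
    "model": {"origin": "built_from_drawing", "model_checks": {"volume": "1.687 in3"},
              "document_integrity": {"result": "clean"}},
    "features": [{"type": "face", "source_ref": "drawing p1, view B, zone B2"}],
    "approval": {"status": "draft"},
}
print(hours_gate(emitted, "2"))
# ('blocks_rung_3', False, ['model unconfirmed'])
```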
