# Contract: the intake form

**Emitted by** `customer-inquiry-intake`
**Consumed by** `quote-build`
**Chain** 1, RFQ to quote
**Contract version** 7

Rules that govern every contract are in [README.md](README.md).

---

## What this has to survive

An RFQ arrives in no standard format: a PDF drawing package with "can you do
this?" in the email body, a spreadsheet of 40 line items and no drawings, a
portal export with unfamiliar field order, a phone photo of a marked-up print, or
a forwarded thread where the real requirement is in the fourth message down.

The intake form is the single consistent shape all of that collapses into. Two
properties matter most:

**Every field carries where it came from**, down to the file and the page, so
the estimator can verify it without re-reading the package. This is rule 6, and
it is the difference between a useful extraction and one that has to be checked
from scratch.

**Missing and ambiguous are separate registers.** A field that was never stated
is a different problem from one stated contradictorily in two places. The first
needs a question to the customer; the second needs a decision. Collapsing them
loses that distinction.

---

## Header fields

| Field | Type | Behavior | Notes |
|---|---|---|---|
| `contract_version` | integer | Required | |
| `site` | string | Required | Which plant would build it, rule 7 |
| `customer` | string | Required | |
| `contact` | object or null | Degrades | Name, email, phone as given |
| `rfq_reference` | string or null | Degrades | The customer's own reference |
| `received_at` | timestamp with zone | Required | Rule 4. Drives quote turnaround, the metric this chain ships against |
| `response_deadline` | date or null | Degrades | |
| `supersedes_rfq` | string or null | Optional | Set when this revises an earlier RFQ. See below |
| `source_documents` | list of objects | Required | Every file in the package: name, type, page count |
| `field_sources` | object | Required | Field name to source_ref, rule 6. Covers every header field in this table and every commercial term below; line items carry their own |

## Commercial terms

Commercial terms belong on the intake form, and they are inquiry-level, not per
line. A stated term that never lands here disappears between intake and the
quote. Each term is sourced through the same inquiry-level `field_sources`
object as the header fields above, never nested inside a line item's own
`field_sources`, which is line-scoped.

| Field | Type | Behavior | Notes |
|---|---|---|---|
| `payment` | string or null | Degrades | As stated. Null if never stated |
| `freight` | string or null | Degrades | As stated |
| `packaging` | string or null | Degrades | As stated |
| `liability` | string or null | Degrades | As stated |

A null term is not an empty string. Null goes in the missing register. A
customer term that clashes with the plant's standard is flagged; it is not
silently accepted.
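
A minimal sketch of the null and sourcing rules for terms, assuming the form is
loaded as a plain dict. `check_commercial_terms` is a hypothetical name. The
clash with the plant's standard is not checked here.

```python
COMMERCIAL_TERMS = ("payment", "freight", "packaging", "liability")


def check_commercial_terms(form):
    """Hypothetical check: list what is wrong with the inquiry-level terms."""
    missing = {row["field"] for row in form["missing_register"]}
    problems = []
    for term in COMMERCIAL_TERMS:
        value = form.get(term)
        if value == "":
            problems.append(f"{term}: empty string, should be null")
        elif value is None and term not in missing:
            problems.append(f"{term}: null with no missing_register row")
        elif value is not None and term not in form["field_sources"]:
            problems.append(f"{term}: stated with no inquiry-level source")
        # A term must never be sourced from a line-scoped field_sources.
        for line in form["line_items"]:
            if term in line["field_sources"]:
                problems.append(f"{term}: sourced on line {line['line_no']}")
    return problems
```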

## Line items

One row per part. **A multi-attachment RFQ is one inquiry with several line
items, never several inquiries.**

| Field | Type | Behavior | Notes |
|---|---|---|---|
| `line_no` | integer | Required | |
| `part_number` / `part_number_verbatim` | string or null | Degrades | Rule 3. Often absent on a new part |
| `description` | string | Required | |
| `revision` | string or null | Degrades | |
| `quantities` | list of objects | **Required** | A structure, not a scalar. See below |
| `material` | string or null | Required | Null if never stated, and `quote-build` blocks that line. Quote the other lines and list this one as blocked |
| `specs` | list of objects | Degrades | Each: characteristic, nominal, tolerance, `reading_basis`, source_ref. See below |
| `finish` | string or null | Degrades | |
| `certifications_required` | list of strings | Degrades | |
| `required_delivery` | date or null | Degrades | Per line; lines can differ |
| `eau` | number or null | Optional | Estimated annual usage, for a repeat part |
| `geometry_inputs` | list of objects | Required, may be empty | Every file or statement the part's shape could be read from. Each: `name`, `type` (`drawing_pdf`, `drawing_image`, `drawing_text`, `step`, `other_3d`, `text_spec`, `prior_part_ref`), `revision` (string or null), `source_ref`. Empty means the package carries no geometry at all, and says so |
| `geometry_path` | enum | Required | `C2`, `C1`, `B`, `A` or `none`, classified from `geometry_inputs`. See below |
| `field_sources` | object | Required | Field name to source_ref, rule 6 |
| `line_recommendation` | enum or null | Degrades | `bid` or `no_bid` for this line alone. Lines in one RFQ often deserve different answers. |
| `line_bid_decision` | enum | Required | `draft`, `confirmed` or `declined`, for this line. Only an estimator moves it. `quote-build` quotes a line only when it is not `declined`. |

### `geometry_path` — how the shape of the part reaches the estimate

Classified per line from what the package actually holds, because it decides
what `rfq-to-quote` can do at its design step. Classifying is reading the
package; it never builds anything.

| Value | When | At the design step |
|---|---|---|
| `C2` | A drawing — PDF, image, or text extract of one | Built from the drawing. The normal case |
| `C1` | A STEP or other 3D file, and no drawing | Imported and read, nothing generated. STEP import is unverified |
| `B` | A drawing, plus a **different** prior part whose CAD model is named as the starting point ("like PN-4402-A but 10 mm longer") | The prior model is opened, the changes applied, and the result saved as a new document; the prior model is never overwritten. Without that model, `rfq-to-quote` runs the line as `C2` and says so |
| `A` | Written specifications only, no drawing | Built from the text, every dimension `from_text`. Any price on it is a ROM, never a firm quote |
| `none` | No geometry at all — a repeat part named by number only | Not applicable. Priced from its routing after Gate 3, or a question to the customer |

A line is classified by what the package holds, **never relabelled** to a path
it is not.

**A new revision of a part the plant has made before is `C2`, not `B`.** The
drawing is the geometry. The earlier revision is history — its routing and its
actuals are step 6's business, and a superseded routing is not a model to
adapt. `B` is only for a package that names another part's model as the
starting point. Intake cannot see the CAD vault, so where a prior model turns
up later `rfq-to-quote` reclassifies at step 7 and says so.
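
The classification can be sketched as a precedence order over the input types.
`classify_geometry` and `other_model_named` are hypothetical names; the flag
stands for the reader's judgment that the package names a different part's
model as the starting point.

```python
DRAWINGS = {"drawing_pdf", "drawing_image", "drawing_text"}
MODELS = {"step", "other_3d"}


def classify_geometry(geometry_inputs, other_model_named=False):
    """Hypothetical classifier: pick a geometry_path from the package contents."""
    types = {item["type"] for item in geometry_inputs}
    if types & DRAWINGS:
        # An earlier revision of the same part leaves the flag False, so C2.
        if other_model_named and "prior_part_ref" in types:
            return "B"
        return "C2"
    if types & MODELS:
        return "C1"
    if "text_spec" in types:
        return "A"
    # No drawing, 3D file or written specification in the package.
    return "none"


print(classify_geometry([{"type": "drawing_pdf"}, {"type": "step"}]))  # C2
```

A drawing is tested first because `C1` and `A` are both defined by its absence.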

### `reading_basis` — how each tolerance was read

Every `specs` entry says how its value got onto the form:

| Value | Meaning |
|---|---|
| `printed_callout` | Printed against the feature on the drawing |
| `general_note` | The drawing's general tolerance note, applied to this feature. **That is reading, not inferring**: the `source_ref` cites the note as well as the feature |
| `from_text` | Stated in the RFQ text or a written spec, not on a drawing |
| `unreadable_flagged` | Present but not legible. `nominal` and `tolerance` stay null and the line goes for human review |

There is no value for a tolerance worked out from the feature type or from what
is typical, because that is not permitted at all.
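
A minimal sketch of what a valid `specs` entry has to satisfy. `check_spec` is a
hypothetical name, and looking for the word "note" in `source_ref` is an assumed
stand-in for confirming that the general note is cited.

```python
READING_BASES = {"printed_callout", "general_note", "from_text", "unreadable_flagged"}


def check_spec(spec):
    """Hypothetical check: list what is wrong with one specs entry."""
    problems = []
    ref = spec.get("source_ref") or ""
    basis = spec.get("reading_basis")
    if not ref:
        problems.append("no source_ref")
    if basis not in READING_BASES:
        # "typical" or "inferred" lands here: no such value exists.
        problems.append("no valid reading_basis")
    if basis == "unreadable_flagged" and (
        spec.get("nominal") is not None or spec.get("tolerance") is not None
    ):
        problems.append("unreadable callout must keep nominal and tolerance null")
    # Assumption: a cited general note mentions "note" in the source_ref text.
    if basis == "general_note" and "note" not in ref.lower():
        problems.append("general note not cited")
    return problems
```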

### `quantities` is a structure

A quantity given as a range or with price breaks keeps that structure and **is
never averaged**. Setup cost amortizes across quantity, which is why unit price
drops with volume. Averaging the breaks destroys the thing `quote-build` exists
to compute.

```yaml
quantities:
  - qty: 100
    uom: each
  - qty: 500
    uom: each
  - qty: 1000
    uom: each
```
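
A small sketch of what averaging loses on those three breaks, assuming the
simplest cost model (setup spread over the lot, plus a flat run cost). The
figures and the name `unit_cost` are made up for illustration and are not
`quote-build`'s pricing method.

```python
SETUP_COST = 1200.0  # assumption: illustrative cost per lot
RUN_COST = 10.0      # assumption: illustrative cost per piece


def unit_cost(qty):
    """Hypothetical model: setup amortized over the lot, plus run cost."""
    return SETUP_COST / qty + RUN_COST


breaks = [100, 500, 1000]
for qty in breaks:
    print(qty, f"{unit_cost(qty):.2f}")  # 22.00, 12.40, 11.20

average_qty = sum(breaks) / len(breaks)
print(f"{unit_cost(average_qty):.2f}")   # 12.25
```

Under these assumed figures the single averaged cost is 9.75 too low for the
100-piece lot and 1.05 too high for the 1000-piece lot.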

## The two registers

### `missing_register` — never stated

| Field | Type | Behavior |
|---|---|---|
| `line_no` | integer or null | Required |
| `field` | string | Required |
| `why_it_matters` | string | Required |
| `should_have_come_from` | string | Required |

### `ambiguous_register` — stated more than once, differently

| Field | Type | Behavior |
|---|---|---|
| `line_no` | integer or null | Required |
| `field` | string | Required |
| `values_found` | list of objects | Required. Each value with its `source_ref` |
| `why_it_matters` | string | Required |
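
Which register a field lands in can be sketched as a count of the distinct
values found for it. `route_field` and `sightings` are hypothetical names, and
plain equality is an assumed simplification: the same date written two ways
would need normalizing first.

```python
def route_field(line_no, field, sightings, why_it_matters, expected_source):
    """Hypothetical router: return (register name, row), or (None, None)."""
    # Assumption: values are already normalized, so equality means agreement.
    distinct = {s["value"] for s in sightings}
    row = {"line_no": line_no, "field": field, "why_it_matters": why_it_matters}
    if not distinct:
        # Never stated.
        return "missing_register", {**row, "should_have_come_from": expected_source}
    if len(distinct) > 1:
        # Stated differently: keep every value with its source_ref.
        return "ambiguous_register", {**row, "values_found": list(sightings)}
    # Stated once, or repeated consistently: no register row.
    return None, None
```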

## Open questions and the recommendation

| Field | Type | Behavior | Notes |
|---|---|---|---|
| `open_questions` | string | Degrades | Drafted as sendable email text, not a bullet list of field names |
| `recommendation` | enum or null | Degrades | `bid`, `no_bid`, or (from version 7) `partial`: some lines bid, some not. The roll-up of the lines' `line_recommendation`. **Never a decision** |
| `recommendation_reasoning` | list of strings | Required when `recommendation` is set | |
| `constraint_violations` | list of objects | Required when `recommendation` is set | Each: constraint, requested value, plant capability, source, and `is_hard_disqualifier` |
| `recommendation_provisional` | boolean | Required | True while any question is open. The recommendation still exists — it never waits |
| `would_change_recommendation` | list of objects | Required when provisional | Each: the open question, the line it affects (or `all`), and what that line's recommendation becomes under which answer |
| `questions_sent_at` / `questions_sent_by` | timestamp with zone / string, or null | Required once Gate 1 is passed | When, and by whom, the open questions went to the customer. **The stale clock starts here.** Set when the estimator says they sent them. |
| `hard_disqualifier_stopped` | boolean | Required | True when the constraint check ended the sequence before questions were drafted |
| `inquiry_state` | enum | Required | `open`, `stale`, or `superseded`. **Never `closed` or `declined` by this skill** |
| `stale_since` | timestamp with zone or null | Required when `inquiry_state` is `stale` | Rule 4 |
| `answers_received` | list of objects | Optional | Each answer with its date and `source_ref`, rule 6. Answers revise this inquiry; they never open a new one |
| `bid_decision_state` | enum | Required | `draft`, `confirmed` or `declined`. Rule 8 — Chain 1 gates here before the handoff |
| `bid_decision_by` | string or null | Required when state is not `draft` | Which estimator confirmed or declined it |
| `bid_decision_at` | timestamp with zone or null | Required when state is not `draft` | Rule 4 |
| `bid_decision_basis` | object or null | Required when state is not `draft` | The recommendation the estimator ruled on, inquiry and per line, as it stood at `bid_decision_at`. |
| `bid_decision_reset` | string or null | Degrades | Set when a confirmation lapsed because re-scoring changed the recommendation: what changed, and when. |
| `paused_at_step` | integer or null | Required | The Chain 1 step the inquiry is waiting at, or null while it runs. |
| `waiting_on` | string or null | Required when `paused_at_step` is set | Who or what: *"Example Valve: answers to questions 2 and 5"*, *"estimator: Gate 2"* |
| `gates_passed` | list of objects | Required, may be empty | Each Chain 1 gate passed: `gate` (1 to 4), `by`, `at`. A Gate 3 entry also names the `lines` and `revision` it covered, and covers nothing else. |
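
A minimal sketch of how `recommendation` could roll up from the lines, for a
form where every line carries `bid` or `no_bid`. `roll_up` is a hypothetical
name.

```python
def roll_up(line_recommendations):
    """Hypothetical roll-up of line_recommendation values to the inquiry."""
    scored = set(line_recommendations)
    if len(scored) == 1:
        return scored.pop()  # all bid, or all no_bid
    return "partial"         # some lines bid, some not


print(roll_up(["bid", "no_bid", "bid"]))  # partial
```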

The skill always leaves `bid_decision_state` at `draft`. Only an estimator moves
it to `confirmed` or `declined`. `quote-build` reads this state rather than
inferring approval from context: a form still in `draft` is quoted only if the
estimator says so in the run, and the quote records that it proceeded on an
unconfirmed recommendation.

### `inquiry_state` and `bid_decision_state` are different axes

Confusing them is how a quiet customer silently becomes a no-bid.

`inquiry_state` is **where the inquiry is in its own life** — open, gone stale
waiting on the customer, or superseded by a revision. `bid_decision_state` is
**whether a human has ruled on it.** A stale inquiry is still `open` for
decision purposes and its `bid_decision_state` is still `draft`.

**Nothing in this contract lets a timeout become a decline.** `inquiry_state`
has no `closed` or `declined` value, and `customer-inquiry-intake` never writes
`bid_decision_state: declined` — only an estimator does.

**And a decision is never made stale.** An inquiry whose `bid_decision_state`
is `declined` is skipped by every stale check: it has been ruled on, and
surfacing it as *waiting on the customer* would put decided work back in the
unbid book.
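
A sketch of a stale check that keeps the two axes apart. `mark_stale` is a
hypothetical name.

```python
from datetime import date, datetime, timezone


def mark_stale(form, stale_after, now):
    """Hypothetical check: may change inquiry_state, never bid_decision_state."""
    # A declined inquiry is skipped by every stale check.
    if form["bid_decision_state"] == "declined":
        return form
    # The stale clock only starts once the questions have been sent.
    if form["inquiry_state"] != "open" or form["questions_sent_at"] is None:
        return form
    # Not stale until after stale_after.
    if now.date() <= stale_after:
        return form
    return {**form, "inquiry_state": "stale", "stale_since": now.isoformat()}


form = {
    "inquiry_state": "open",
    "bid_decision_state": "draft",
    "questions_sent_at": "2026-11-10T09:00:00+00:00",  # illustrative value
}
now = datetime(2026, 11, 18, 9, 0, tzinfo=timezone.utc)
result = mark_stale(form, date(2026, 11, 17), now)
print(result["inquiry_state"], result["bid_decision_state"])  # stale draft
```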

### A confirmation covers what was shown

`bid_decision_basis` records the recommendation the estimator ruled on. If
answers arrive later and re-scoring changes it, for the inquiry or for any
line, the confirmation no longer covers it: `bid_decision_state` (and the
changed line's `line_bid_decision`) **returns to `draft`**, `bid_decision_reset`
says what changed, and Gate 2 is asked again naming the change. A stale yes
never quotes a line that has since flipped. A decline is not reset this way;
reopening it is a new decision.
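
The reset can be sketched as a comparison of the re-scored recommendation
against the recorded basis. `lapse_confirmation` is a hypothetical name, and
`ruled_inquiry` and `ruled_lines` stand for the inquiry and per-line
recommendations read from `bid_decision_basis`.

```python
import copy


def lapse_confirmation(form, ruled_inquiry, ruled_lines, when):
    """Hypothetical reset, run after re-scoring has updated the form."""
    form = copy.deepcopy(form)
    if form["bid_decision_state"] != "confirmed":
        return form  # a decline is not reset; a draft has nothing to lapse
    changes = []
    if form["recommendation"] != ruled_inquiry:
        changes.append(f"inquiry {ruled_inquiry} to {form['recommendation']}")
    for line in form["line_items"]:
        old, new = ruled_lines[line["line_no"]], line["line_recommendation"]
        if new != old:
            changes.append(f"line {line['line_no']} {old} to {new}")
            # Only a confirmed line returns to draft; a declined one stays put.
            if line["line_bid_decision"] == "confirmed":
                line["line_bid_decision"] = "draft"
    if changes:
        form["bid_decision_state"] = "draft"
        form["bid_decision_reset"] = f"{when}: " + "; ".join(changes)
    return form
```

Lines whose recommendation did not move keep their decision in this sketch.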

### Where a paused inquiry lives between sessions

Chain 1 waits days for a customer. The intake form itself is the state. It is
saved on the private Open work page (`../replies.md`, *The open work*) as
`inquiries/<customer-slug>-<rfq_reference>.intake.txt`, never in the workspace
or the export folder, and one line per open inquiry goes in that page's
`## Open inquiries` block, pipe-separated, in this order:

```
- EH-RFQ-0912 | Example Hydraulics | file: inquiries/example-hydraulics-EH-RFQ-0912.intake.txt | paused_at_step: 5 | waiting_on: customer answers to Q1-Q3 | stale_after: 2026-11-17 | bid_decision_state: draft
```

The saved form keeps `open_questions` word for word, numbered as sent, so a new
session matches answers to questions without guessing. The line holds the
reference, the customer, the file on the page, `paused_at_step`,
`waiting_on`, `stale_after` (ISO date) and `bid_decision_state`, so a stale
check never resurfaces a declined inquiry. To resume, a new session brings in
the page, reads the line for that reference, opens the form from the page's
copy and continues at `paused_at_step`, rather than starting the inquiry
again. On quote, decline or withdrawal the line moves to `## Closed` with the
date.
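
A minimal sketch of reading one `## Open inquiries` line back on resume.
`parse_open_inquiry` is a hypothetical name. It assumes no value contains a pipe.

```python
from datetime import date


def parse_open_inquiry(line):
    """Hypothetical parser for one pipe-separated open-inquiry line."""
    # Assumption: no value contains a pipe character.
    parts = [part.strip() for part in line.strip().removeprefix("- ").split("|")]
    reference, customer, *labelled = parts
    # Split once, so "waiting_on: estimator: Gate 2" keeps its inner colon.
    fields = dict(part.split(": ", 1) for part in labelled)
    fields["paused_at_step"] = int(fields["paused_at_step"])
    fields["stale_after"] = date.fromisoformat(fields["stale_after"])
    return {"reference": reference, "customer": customer, **fields}


entry = parse_open_inquiry(
    "- EH-RFQ-0912 | Example Hydraulics"
    " | file: inquiries/example-hydraulics-EH-RFQ-0912.intake.txt"
    " | paused_at_step: 5 | waiting_on: customer answers to Q1-Q3"
    " | stale_after: 2026-11-17 | bid_decision_state: draft"
)
print(entry["reference"], entry["paused_at_step"])  # EH-RFQ-0912 5
```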

### The recommendation exists even when incomplete

`recommendation` is never withheld because questions are open. It is scored on
what is known and marked `recommendation_provisional: true`, with
`would_change_recommendation` naming the specific answers that would move it.
A null recommendation means the skill could not score at all, not that it is
waiting.

When there is no capability profile, the recommendation is constraint-free and
**says so** in `recommendation_reasoning`. When there is no cost history, it
scores on capability and dates alone and **says so** there. Those two caveats
are prose on the recommendation, not flags.
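
A sketch of how those rules could come together on the form. The function, its
parameters and the caveat wording are all hypothetical; the scoring itself is
taken as given.

```python
def package_recommendation(scored, reasoning, questions_open, pivots,
                           has_capability_profile, has_cost_history):
    """Hypothetical assembly of the recommendation fields."""
    reasoning = list(reasoning)
    # Both caveats are prose in the reasoning. Wording is illustrative.
    if not has_capability_profile:
        reasoning.append("No capability profile: this is constraint-free.")
    if not has_cost_history:
        reasoning.append("No cost history: scored on capability and dates alone.")
    fields = {
        "recommendation": scored,  # passed through even with questions open
        "recommendation_reasoning": reasoning,
        "recommendation_provisional": questions_open > 0,
    }
    if fields["recommendation_provisional"]:
        fields["would_change_recommendation"] = list(pivots)
    return fields
```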

## Drawings are never inferred from

Where a drawing is an image with no dimensions in text, extract what is visible
and mark the line for human review. **Never infer a tolerance from a drawing.** A
`specs` entry with no `source_ref` is not permitted, and neither is one with no
`reading_basis`.

**Two drawing facts go on the missing register when they are absent or in
doubt.** The first is a drawing with no revision: the quote has to say which
revision it is priced to, and nobody can. The second is a change the customer
mentions as pending ("engineering may open up the bore in the next rev"). It is
recorded as a risk to the revision being quoted, with the customer's words as
its source, because a quote priced to a revision about to be replaced is priced
to the wrong part.

## Revisions of an earlier RFQ

`supersedes_rfq` links rather than duplicating. A revised RFQ that creates a
second inquiry is how a plant ends up quoting the same job twice against
different requirements.

---

## Worked example

One line, quotable, with a real constraint violation:

```yaml
contract_version: 7
site: Fairview
customer: "Example Aerospace"
contact: { name: "Dale Corwin", email: "dcorwin@example-aerospace.example" }
rfq_reference: "EA-RFQ-2291"
received_at: 2026-09-08T08:14:00-04:00
response_deadline: 2026-09-15
supersedes_rfq: null
payment: "Net 30"
freight: "FOB Fairview"
packaging: null
liability: "Customer's standard flow-down, including consequential damages"
source_documents:
  - { name: "EA-RFQ-2291.pdf", type: pdf, pages: 1 }
  - { name: "4471-B-drawing.pdf", type: pdf, pages: 3 }
field_sources:
  customer: "EA-RFQ-2291.pdf:p1"
  contact: "EA-RFQ-2291.pdf:p1"
  rfq_reference: "EA-RFQ-2291.pdf:p1"
  received_at: "EA-RFQ-2291.pdf:p1"
  response_deadline: "EA-RFQ-2291.pdf:p1"
  payment: "EA-RFQ-2291.pdf:p1"
  freight: "EA-RFQ-2291.pdf:p1"
  liability: "EA-RFQ-2291.pdf:p1"

line_items:
  - line_no: 1
    part_number: PN-4471-B
    part_number_verbatim: "4471-B"
    description: "Upper bracket, machined aluminium"
    revision: "B"
    quantities:
      - { qty: 250, uom: each }
      - { qty: 1000, uom: each }
    material: "6061-T6 aluminium"
    specs:
      - { characteristic: "true position, 4x mounting holes", nominal: "0.0005 in", tolerance: "max", reading_basis: printed_callout, source_ref: "4471-B-drawing.pdf:p2, view A, zone C4" }
      - { characteristic: "flange thickness", nominal: "0.250 in", tolerance: "±0.005 in", reading_basis: general_note, source_ref: "4471-B-drawing.pdf:p2, view B, zone B2; general note 1" }
    geometry_inputs:
      - { name: "4471-B-drawing.pdf", type: drawing_pdf, revision: "B", source_ref: "4471-B-drawing.pdf:p1, title block" }
    geometry_path: C2
    finish: "clear anodize"
    certifications_required: ["AS9100", "material cert"]
    required_delivery: 2026-11-03
    eau: 4000
    line_recommendation: bid
    line_bid_decision: draft
    field_sources:
      material: "4471-B-drawing.pdf:p1"
      quantities: "EA-RFQ-2291.pdf:p1"
      required_delivery: "EA-RFQ-2291.pdf:p1"

missing_register:
  - line_no: 1
    field: packaging
    why_it_matters: "Anodized parts ship with interleaving; unpriced if unstated."
    should_have_come_from: "customer terms page"

ambiguous_register:
  - line_no: 1
    field: required_delivery
    values_found:
      - { value: "2026-11-03", source_ref: "EA-RFQ-2291.pdf:p1" }
      - { value: "week of Nov 10", source_ref: "EA-RFQ-2291.pdf:p2" }
    why_it_matters: "A week's difference decides whether current shop load can absorb it."

open_questions: |
  Dale — two things before we can firm this up.
  1. The RFQ lists 3 November on page 1 and the week of 10 November on page 2.
     Which is the commitment?
  2. Is there a packaging spec for the anodized parts, or should we quote our
     standard interleaved cartons?

recommendation: bid
recommendation_provisional: true
would_change_recommendation:
  - question: "Is the material 4130 or 4140?"
    line: 1
    becomes: "no_bid if 4140 — that tolerance has never been held in 4140 on this process"
hard_disqualifier_stopped: false
inquiry_state: open
stale_since: null
answers_received: []
bid_decision_state: draft
bid_decision_by: null
bid_decision_at: null
bid_decision_basis: null
bid_decision_reset: null
questions_sent_at: null
questions_sent_by: null
paused_at_step: 4
waiting_on: "estimator: Gate 1, send the open questions"
gates_passed: []
recommendation_reasoning:
  - "Material, process and size envelope are all within demonstrated capability."
  - "One tolerance is below demonstrated capability on this process; see constraint_violations."
  - "Comparable closed work order WO-71160 on PN-4402-A returned 22% gross margin at similar volume."
constraint_violations:
  - constraint: "true position on 3-axis milling"
    requested: "0.0005 in"
    plant_capability: "0.002 in demonstrated"
    source: "## Plant context, site Fairview capability"
    is_hard_disqualifier: false
```

The manufacturability check runs **before** the recommendation, deliberately, so
a job that cannot be built as specified is caught at intake rather than after
someone has priced it. That ordering is the point, and the contract preserves it
by carrying `constraint_violations` alongside the recommendation it informed.

---

## Missing behavior for the consumer

| Situation | What `quote-build` does |
|---|---|
| A line has no quantity, or `material` is null | **Blocks that line.** Quote the others, list what is blocked and why |
| `quantities` has one entry where breaks were requested | Degrades. Quote what is there and state that breaks were not captured |
| `specs` entry has no `source_ref` | Blocks that spec. An unsourced tolerance is an inference, not a requirement |
| `ambiguous_register` has an entry on a field the quote depends on | Degrades. Quote against one value, name which, and state the other explicitly |
| `recommendation` is `no_bid` | Degrades. It is a recommendation, not a decision. Proceed if the estimator says to |
| `bid_decision_state` is `draft` | Degrades. Chain 1's **second** gate (the estimator confirming bid/no-bid at step 5) has not been passed. Chain 1 has four: Gate 1, sending the open questions at step 4; Gate 2, bid/no-bid at step 5; Gate 3, confirming the design, tolerance reading and operation list at step 8; Gate 4, releasing the quote at step 11. Quote only if the estimator says to in the run, and record on the quote that it proceeded on an unconfirmed recommendation |
| `bid_decision_state` is `declined` | **Blocks.** The estimator has declined this inquiry. Reopening it is a new decision, not a quote |
| A line's `line_bid_decision` is `declined` | **Blocks that line.** Quote the others, and list the declined line as not quoted, by the estimator's decision |
| `recommendation` is `partial` | Degrades. Read `line_recommendation` per line; quote the lines whose decision is not `declined` |
| `bid_decision_reset` is set | Degrades. The earlier confirmation lapsed. Treat the form as `draft` and name what changed |
| `recommendation_provisional` is true | Degrades. Quote if the estimator says to, and record on the quote which answers were still outstanding — they are the assumptions the price rests on |
| `hard_disqualifier_stopped` is true | Degrades. The plant cannot build this as specified. Quote only on an explicit override, and carry the disqualifying constraint onto the exclusions list |
| `inquiry_state` is `stale` | Degrades. Quote with exclusions naming the unanswered questions, or do not quote. **Never read stale as declined** |
| `inquiry_state` is `superseded` | **Blocks.** A later revision of this inquiry exists. Quote that one |
| `field_sources` absent | Blocks. Without provenance the estimator cannot verify anything |
| `geometry_path` is absent (a version 5 form) | Degrades. `rfq-to-quote` classifies the line itself from `source_documents` before the design step, and says it did |
| `geometry_path` is `A` | Degrades. No design step runs. Any price on the line is a ROM, never a firm quote, and the customer quote says so |
| A `specs` entry has no `reading_basis` | Degrades. Treat the tolerance as unverified and list it for the estimator at Gate 3 |
| `revision` is null on a line with a drawing | Degrades. Quote only with the revision named as unknown in the assumptions, and the missing-register row kept |
| A commercial term is null | Degrades. Quote against the plant's standard for that term, name the assumption on the exclusions list, and keep the missing-register row |
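
The inquiry-level and line-level blocking rows can be sketched as one pass.
`plan_quote` and its return keys are hypothetical. The sketch folds the rows
that wait on the estimator into a single assumed `needs_go_ahead` flag, and it
leaves out the per-spec block and the notes each degraded row puts on the quote.

```python
def plan_quote(form):
    """Hypothetical triage: which lines could be quoted, which are blocked."""
    if "field_sources" not in form:
        return {"blocked": "field_sources absent"}
    if form["bid_decision_state"] == "declined":
        return {"blocked": "declined by the estimator"}
    if form["inquiry_state"] == "superseded":
        return {"blocked": "superseded by a later revision"}

    quote, held = [], {}
    for line in form["line_items"]:
        if line["line_bid_decision"] == "declined":
            held[line["line_no"]] = "declined by the estimator"
        elif not line.get("quantities") or line.get("material") is None:
            held[line["line_no"]] = "no quantity or no material"
        else:
            quote.append(line["line_no"])

    # Assumption: one flag stands in for every row that waits on the estimator.
    needs_go_ahead = (
        form["bid_decision_state"] == "draft"
        or form.get("bid_decision_reset") is not None
        or form.get("recommendation") == "no_bid"
        or form["recommendation_provisional"]
        or form["hard_disqualifier_stopped"]
    )
    return {"blocked": None, "quote": quote, "held": held,
            "needs_go_ahead": needs_go_ahead}
```

`stale` is absent from the blocking checks on purpose: it degrades, and is never
read as declined.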
