# Contract: the NCR

**Emitted by** `ncr-writeup`
**Consumed by** `root-cause-capa`
**Chains** 2 (inspection to CAPA) and 5 (supplier escape to alternate source)
**Contract version** 4

Rules that govern every contract are in [README.md](README.md).

---

## The four questions an NCR must answer

A nonconformance report is the formal record that something did not meet its
requirement, and it exists to answer four questions:

1. **What was found** — the observed condition, measured where possible.
   "Hole diameter 0.512 in," not "hole too big."
2. **Against which requirement** — the specific dimension, spec, standard clause
   or customer requirement violated. **An NCR without a cited requirement is not
   an NCR.**
3. **How many parts** — rarely just the one somebody found. If the cause could
   have affected the whole run, the whole run is suspect until proven otherwise.
4. **Where they physically are** — containment. Five different places, five
   different actions, five different urgencies.

The contract enforces the second question structurally: `root-cause-capa` blocks when
the cited requirement is missing, with a pointer back to `ncr-writeup`.

---

## Identification

| Field | Type | Behavior | Notes |
|---|---|---|---|
| `contract_version` | integer | Required | |
| `ncr_ref` | string | Required | |
| `site` | string | Required | Rule 7 |
| `part_number` / `part_number_verbatim` | string | Required | Rule 3 |
| `part_revision` | string or null | Degrades | Which revision the part was found against |
| `production_wo` / `production_wo_verbatim` | string or null | Degrades | Rule 3. Never named `work_order` — a maintenance work order is a different record |
| `lot_number` / `lot_number_verbatim` | string or null | Degrades | Drives traceability scope |
| `operation` | string or null | Degrades | Which routing step it was found at |
| `found_by` | string | Required | |
| `found_at` | timestamp with zone | Required | Rule 4 |
| `disposition_pending` | boolean | Required | True until a disposition is decided elsewhere |
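
A minimal sketch of how a consumer might sort absent identification fields by
the Behavior column, assuming the NCR has been loaded into a dict. The helper
`split_missing` is hypothetical; the field names come from the table.

```python
REQUIRED = (
    "contract_version", "ncr_ref", "site", "part_number",
    "part_number_verbatim", "found_by", "found_at", "disposition_pending",
)
DEGRADES = (
    "part_revision", "production_wo", "production_wo_verbatim",
    "lot_number", "lot_number_verbatim", "operation",
)


def split_missing(ncr: dict) -> tuple[list[str], list[str]]:
    """Hypothetical helper: return (missing required, missing degradable) fields."""
    # Compare with None, not truthiness: `disposition_pending: false` is present.
    missing_required = [name for name in REQUIRED if ncr.get(name) is None]
    degraded = [name for name in DEGRADES if ncr.get(name) is None]
    return missing_required, degraded
```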

## The finding

| Field | Type | Behavior | Notes |
|---|---|---|---|
| `condition_found` | string | Required | The observed condition |
| `measurements` | list of objects | Degrades | Each: characteristic, measured, nominal, tolerance, uom, gage, source_ref |
| `is_subjective` | boolean | Required | See "Two fields worth explaining" below |
| `qty_found` | number or null | Required | Paired with `uom`, rule 5. **Null when the source does not record how many were found**, never a number filled in |
| `qty_found_reason` | string or null | Required when `qty_found` is null | What the source holds instead: *"NCR-2026-0141 records no count; its only figure is one measurement in free text"*. |
| `uom` | string | Required | |
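
The pairing of `qty_found` with `qty_found_reason` can be checked mechanically.
A minimal sketch, assuming a dict record; `check_qty_found` and its messages are
hypothetical.

```python
def check_qty_found(ncr: dict) -> list[str]:
    """Hypothetical helper: list violations of the found-quantity rules."""
    problems = []
    if "qty_found" not in ncr:
        # Required means the key is present, even when its value is null.
        problems.append("qty_found is missing")
    elif ncr["qty_found"] is None and not ncr.get("qty_found_reason"):
        # A null count is valid only with a statement of what the source holds.
        problems.append("qty_found is null without qty_found_reason")
    if not ncr.get("uom"):
        problems.append("uom is missing")
    return problems
```

The check never supplies a default count: a null with a reason passes as it is.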

## The requirement — the field that gates the chain

| Field | Type | Behavior | Notes |
|---|---|---|---|
| `requirement_cited` | object or null | **Required to proceed** | Null only with the flag below |
| `requirement_not_locatable` | boolean | Required | True when the requirement could not be found |

`requirement_cited` carries:

```yaml
requirement_cited:
  source: "customer drawing"
  document: "4471-B-drawing.pdf"
  locator: "p2, datum B, 4x mounting holes"
  characteristic: "true position"
  stated_value: "0.002 in max"
```

**Never invent a requirement.** When it genuinely cannot be located, set
`requirement_not_locatable: true`, leave `requirement_cited` null, and flag the
NCR as blocking. That is a complete and honest outcome; an asserted requirement
is not.
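
The two fields combine into a small gate. A sketch: `requirement_status` and
its return strings are hypothetical, and it checks the four parts a citation
needs: the document, the locator, the characteristic and the stated value.

```python
REQUIREMENT_KEYS = ("document", "locator", "characteristic", "stated_value")


def requirement_status(ncr: dict) -> str:
    """Hypothetical helper: decide whether the chain may proceed."""
    cited = ncr.get("requirement_cited")
    not_locatable = ncr.get("requirement_not_locatable") is True
    if cited is None:
        # Both cases block; only the first is an honest outcome for the producer.
        return "blocked_not_locatable" if not_locatable else "blocked_producer_error"
    # A citation gives the document, locator, characteristic and stated value.
    if any(not cited.get(key) for key in REQUIREMENT_KEYS):
        return "invalid_incomplete"
    return "proceed"
```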

## Affected quantity — with its reasoning

| Field | Type | Behavior | Notes |
|---|---|---|---|
| `qty_suspect` | number | Required | The scope, not just what was found |
| `qty_suspect_is_minimum` | boolean | Required | True when `qty_suspect` is a floor and the honest scope has no known upper bound: traceability is incomplete and more work orders, lots or shipments may be involved. |
| `scope_basis` | enum | Required | `single_part`, `lot`, `production_run`, `production_window`, `widened_incomplete_traceability` |
| `scope_reasoning` | string | **Required** | Why this scope and not a narrower one |
| `traceability_complete` | boolean | Required | See below |

**The reasoning is shown, never just the number.** Whether a cause is a one-off
or run-wide is an explicit judgment with a stated assumption, and the consumer
needs it because a run-wide cause and a single-part cause point at different
root causes.

**Where traceability is incomplete, scope widens and says why it widened.**
Narrowing scope to make the number look better is the failure mode
`traceability_complete`
exists to prevent. **And where the widened number is still only what can be
counted**, `qty_suspect_is_minimum` is true and every place the number is
printed says *at least*: "at least 660 (3 work orders x 220 ordered); other
work orders on heat H-4140-2291 not yet ruled out".
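
One way to keep *at least* from being dropped is to print the scope through a
single function. A minimal sketch; `format_scope` and its output layout are
hypothetical.

```python
def format_scope(ncr: dict) -> str:
    """Hypothetical helper: render the suspect quantity with its reasoning."""
    if not ncr.get("scope_reasoning"):
        # The number is never shown on its own.
        raise ValueError("scope_reasoning is required")
    prefix = "at least " if ncr["qty_suspect_is_minimum"] else ""
    return f"{prefix}{ncr['qty_suspect']} ({ncr['scope_reasoning']})"


print(format_scope({
    "qty_suspect": 3 * 220,
    "qty_suspect_is_minimum": True,
    "scope_reasoning": "3 work orders x 220 ordered",
}))  # at least 660 (3 work orders x 220 ordered)
```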

## Containment — all five locations

`containment` is a list ordered by urgency, with one entry per location and, at
customer locations, one entry per customer. **All five location types are
addressed**, even when the quantity is zero, because an omitted location reads
as "no parts there" rather than "not checked."

| Field | Type | Behavior |
|---|---|---|
| `location` | enum | Required. `wip_at_machine`, `finished_goods`, `in_transit`, `at_customer`, `installed_at_customer` |
| `qty` | number | Required |
| `uom` | string | Required |
| `checked` | boolean | Required. False means not verified, which is different from zero |
| `action` | string | Required |
| `urgency` | enum | Required. `immediate`, `same_day`, `routine` |
| `owner` | string or null | Required. The field is present with a null value, left blank for assignment |
| `customer` | string or null | Required for customer locations. One entry per customer |
| `source_ref` | string | Required. Rule 6 |
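
Coverage, ordering and the customer rule can be validated together. A minimal
sketch: `check_containment` is hypothetical, and it assumes "customer locations"
means `at_customer` and `installed_at_customer`.

```python
LOCATIONS = ("wip_at_machine", "finished_goods", "in_transit",
             "at_customer", "installed_at_customer")
# Assumption: these two are the locations that must name a customer.
CUSTOMER_LOCATIONS = {"at_customer", "installed_at_customer"}
URGENCY_RANK = {"immediate": 0, "same_day": 1, "routine": 2}


def check_containment(entries: list[dict]) -> list[str]:
    """Hypothetical helper: list violations of the containment rules."""
    problems = []
    seen = {entry["location"] for entry in entries}
    for location in LOCATIONS:
        if location not in seen:
            problems.append(f"{location} not addressed")
    # Ordered by urgency: ranks must never decrease down the list.
    ranks = [URGENCY_RANK[entry["urgency"]] for entry in entries]
    if ranks != sorted(ranks):
        problems.append("entries not ordered by urgency")
    for entry in entries:
        if entry["location"] in CUSTOMER_LOCATIONS and not entry.get("customer"):
            problems.append(f"{entry['location']} names no customer")
    return problems
```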

## Recurrence — searched at creation

| Field | Type | Behavior | Notes |
|---|---|---|---|
| `recurrence` | enum | Required | `first_occurrence`, `recurrence_prior_capa_held`, `recurrence_prior_capa_failed`, `no_searchable_history` |
| `prior_ncrs_found` | integer | Required | Prior NCRs the search found on the same part, defect, process or supplier, whatever `recurrence` says. |
| `related_records` | list of objects | Degrades | Each: ref, date, what matched, whether the fix held |
| `history_searched` | boolean | Required | |

The search runs **when the NCR is written, not on request**, because the moment
of detection is the only moment anyone is looking.

**`recurrence` judges whether a fix held; `prior_ncrs_found` says whether it
happened before.** Prior NCRs with no CAPA records to judge are recorded as
`no_searchable_history` with `prior_ncrs_found` above zero, and the NCR says
both: "4 prior NCRs on this part; no CAPA records, so whether a fix held
cannot be judged." An NCR whose part label failed the dataset's
NCR-to-work-order check is not counted in `prior_ncrs_found`.

`no_searchable_history` is a distinct value from `first_occurrence` on purpose.
Per `../absent-is-not-zero.md`, silence reads as "no recurrence," which is a much
stronger claim than the evidence supports.
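
The choice among the four values can be sketched as below. `classify_recurrence`
and its `fix_held` argument (whether the earlier corrective action held, or
`None` when there are no CAPA records) are hypothetical. The sketch reads a
false `history_searched` as no history could be searched.

```python
def classify_recurrence(history_searched: bool, prior_ncrs_found: int,
                        fix_held: bool | None) -> str:
    """Hypothetical helper: pick the `recurrence` value."""
    if not history_searched:
        # Nothing was searched, so a first occurrence cannot be claimed.
        return "no_searchable_history"
    if prior_ncrs_found == 0:
        return "first_occurrence"
    if fix_held is None:
        # Prior NCRs exist, but there are no CAPA records to judge.
        return "no_searchable_history"
    if fix_held:
        return "recurrence_prior_capa_held"
    return "recurrence_prior_capa_failed"


print(classify_recurrence(True, 4, None))  # no_searchable_history
```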

## Escape

| Field | Type | Behavior | Notes |
|---|---|---|---|
| `escape_occurred` | boolean | Required | True when containment places parts at or past a customer |
| `escape_possible` | boolean | Required | True when `escape_occurred` is false only because a customer location is `checked: false`, and the evidence makes shipment plausible: orders for the suspect parts promised before today, a shipped or partly fulfilled status, a customer named on the NCR. |
| `verify_shipment_action` | string or null | Required when `escape_possible` | The named check that settles it: *"Confirm in NetSuite or with shipping whether any of WO-88412/413/414 shipped on Example Hydraulics's 7 and 19 Sep orders"* |
| `escape_detected_at` | timestamp with zone or null | Required when `escape_occurred` | Rule 4. When containment **first placed parts at or past a customer** — not `found_at`, which is when the defect was found. Opens Chain 5's escape-to-RFQ window |
| `notification_drafted` | boolean | Required when `escape_occurred` or `escape_possible` | When only possible, the draft is conditional: it says it goes only if the shipment check finds parts shipped |
| `notification_deadline` | timestamp with zone or null | Degrades | The contractual clock, often 24–48 hours |
| `affected_customers` | list of strings | Required when `escape_occurred` | |

The customer notification draft is chained straight off containment so nobody
has to remember to write it separately, under time pressure, against a
contractual window. **Missing that
window is a bigger problem than the defect.**

**Unchecked is not "no escape".** When nobody has verified the customer
locations and the parts were plausibly shipped, `escape_occurred` stays false
(nothing places parts at a customer yet), `escape_possible` is true,
`escape_detected_at` stays null, and the NCR carries a conditional notification
draft and the named shipment check. Silence on a plausible escape is how a
contractual clock runs out unnoticed.
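
A minimal sketch of deriving both flags from containment. `escape_flags`, its
`draft` key and the `shipment_plausible` argument (standing in for the shipment
evidence listed under `escape_possible`) are hypothetical. It assumes the
customer locations are `at_customer` and `installed_at_customer`, and that only
a checked entry places parts there.

```python
# Assumption: these two locations are "at or past a customer".
CUSTOMER_LOCATIONS = {"at_customer", "installed_at_customer"}


def escape_flags(containment: list[dict], shipment_plausible: bool) -> dict:
    """Hypothetical helper: derive the escape flags and the kind of draft needed."""
    entries = [e for e in containment if e["location"] in CUSTOMER_LOCATIONS]
    # Assumption: only a verified, non-zero entry places parts at a customer.
    occurred = any(e["checked"] and e["qty"] > 0 for e in entries)
    unchecked = any(not e["checked"] for e in entries)
    possible = not occurred and unchecked and shipment_plausible
    if occurred:
        draft = "unconditional"
    elif possible:
        draft = "conditional"  # goes only if the shipment check finds parts shipped
    else:
        draft = None
    return {"escape_occurred": occurred, "escape_possible": possible, "draft": draft}
```

Under this logic the two flags are never true together.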

## Approval — rule 8

| Field | Type | Behavior |
|---|---|---|
| `approval_state` | enum | Required. `draft`, `approved`, `rejected` |
| `approved_by` | string or null | Required to proceed down the chain |
| `approved_at` | timestamp with zone or null | Required to proceed |
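
A minimal sketch of checking that an approval is complete, assuming
`approved_at` arrives as an ISO 8601 string with a numeric offset.
`approval_complete` is hypothetical.

```python
from datetime import datetime


def approval_complete(ncr: dict) -> bool:
    """Hypothetical helper: true only for a named, zoned, approved record."""
    if ncr.get("approval_state") != "approved":
        return False
    if not ncr.get("approved_by") or not ncr.get("approved_at"):
        return False
    # Assumption: the timestamp is a string such as 2026-09-07T16:05:00-04:00.
    stamp = datetime.fromisoformat(ncr["approved_at"])
    # utcoffset() is None for a timestamp that carries no zone.
    return stamp.utcoffset() is not None
```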

---

## Two fields worth explaining

**`is_subjective` keeps an opinion labelled.** A finding like "surface looks
wrong" is captured as observed and flagged, because no measurable requirement was
cited. `root-cause-capa` cannot run a computed pattern check against a subjective
finding, and it needs to know that before trying.

**`checked: false` is not `qty: 0`.** A location nobody has walked yet is the most
dangerous kind of containment entry, and it must not read as clear.
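
One way to keep the two apart in printed output is to test `checked` before
looking at `qty`. A minimal sketch; `describe_entry` is hypothetical.

```python
def describe_entry(entry: dict) -> str:
    """Hypothetical helper: render one containment entry."""
    if not entry["checked"]:
        # Tested first, so an unverified zero is never printed as clear.
        return f"{entry['location']}: not checked"
    if entry["qty"] == 0:
        return f"{entry['location']}: 0 (checked)"
    return f"{entry['location']}: {entry['qty']} {entry['uom']}"
```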

---

## Worked example

An abbreviated record with one measurement, containment across all five
locations and a recurrence:

```yaml
contract_version: 4
ncr_ref: NCR-2026-0418
site: Fairview
part_number: PN-4471-B
part_number_verbatim: "4471-B Rev 2"
part_revision: "B"
production_wo: WO-88201
production_wo_verbatim: "88201"
lot_number: LOT-77219
lot_number_verbatim: "77219"
operation: "OP30 mill"
found_by: "T. Alvarez, Inspection"
found_at: 2026-09-07T13:40:00-04:00
disposition_pending: true

condition_found: "True position on 4x mounting holes measured 0.0041 in against a 0.002 in maximum."
measurements:
  - { characteristic: "true position", measured: "0.0041", nominal: "0", tolerance: "0.002 max", uom: in, gage: "CMM-01", source_ref: "inspection-20260907.xlsx:r88" }
is_subjective: false
qty_found: 3
qty_found_reason: null
uom: each

requirement_cited:
  source: "customer drawing"
  document: "4471-B-drawing.pdf"
  locator: "p2, datum B, 4x mounting holes"
  characteristic: "true position"
  stated_value: "0.002 in max"
requirement_not_locatable: false

qty_suspect: 480
qty_suspect_is_minimum: false
scope_basis: lot
scope_reasoning: "All 480 parts on WO-88201 were machined from LOT-77219 on one setup with no intervening tool change, so the whole lot is suspect until sampled. The 3 found were a first-article recheck, not a full inspection."
traceability_complete: true

containment:
  - { location: at_customer, qty: 120, uom: each, checked: true, action: "Notify Example Aerospace; request quarantine of PO-4471 receipt.", urgency: immediate, owner: null, customer: "Example Aerospace", source_ref: "netsuite:shipment/SH-30211" }
  - { location: in_transit, qty: 60, uom: each, checked: true, action: "Intercept shipment SH-30244 at carrier.", urgency: immediate, owner: null, customer: "Example Aerospace", source_ref: "netsuite:shipment/SH-30244" }
  - { location: wip_at_machine, qty: 60, uom: each, checked: true, action: "Stop OP40; hold at cell B.", urgency: immediate, owner: null, customer: null, source_ref: "prod-output-20260907.csv:r412" }
  - { location: installed_at_customer, qty: 0, uom: each, checked: false, action: "Ask Example Aerospace whether any of the 120 have been installed.", urgency: immediate, owner: null, customer: "Example Aerospace", source_ref: "not verifiable from our records" }
  - { location: finished_goods, qty: 240, uom: each, checked: true, action: "Move to quarantine cage, tag NCR-2026-0418.", urgency: same_day, owner: null, customer: null, source_ref: "netsuite:inventory/FG-A12" }

recurrence: recurrence_prior_capa_failed
related_records:
  - { ref: NCR-2025-0912, date: 2025-11-04, what_matched: "same characteristic, same operation, same cell", fix_held: false }
prior_ncrs_found: 1
history_searched: true

escape_occurred: true
escape_possible: false
verify_shipment_action: null
escape_detected_at: 2026-09-07T16:20:00-04:00
notification_drafted: true
notification_deadline: 2026-09-09T13:40:00-04:00
affected_customers: ["Example Aerospace"]

approval_state: approved
approved_by: "Priya Raman, Quality Manager"
approved_at: 2026-09-07T16:05:00-04:00
```

Note the `installed_at_customer` entry: `qty: 0` with `checked: false`. Nobody knows
whether parts are installed, and the entry says so rather than being omitted.
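
The example's containment quantities can be reconciled against `qty_suspect`.
The contract does not require this check; it is a sketch with a hypothetical
`reconcile` helper, using the figures from the record above.

```python
def reconcile(qty_suspect: int, containment: list[dict]) -> tuple[int, list[str]]:
    """Hypothetical helper: return (unlocated quantity, unverified locations)."""
    # Only checked entries count toward the located total.
    located = sum(e["qty"] for e in containment if e["checked"])
    unverified = [e["location"] for e in containment if not e["checked"]]
    return qty_suspect - located, unverified


containment = [
    {"location": "at_customer", "qty": 120, "checked": True},
    {"location": "in_transit", "qty": 60, "checked": True},
    {"location": "wip_at_machine", "qty": 60, "checked": True},
    {"location": "installed_at_customer", "qty": 0, "checked": False},
    {"location": "finished_goods", "qty": 240, "checked": True},
]
print(reconcile(480, containment))  # (0, ['installed_at_customer'])
```

The total balances, yet one location is still open: any installed parts would
come out of the 120 already counted at the customer, so a balanced sum does not
close the unchecked entry.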

---

## Missing behavior for the consumer

| Situation | What `root-cause-capa` does |
|---|---|
| `requirement_cited` null and `requirement_not_locatable` true | **Blocks**, with a pointer back to `ncr-writeup`. Nonconformance is always against a requirement |
| `requirement_cited` null and the flag is false | Blocks. The producer did not follow its own rule |
| `approval_state` is not `approved` | Blocks for anything customer-facing; investigation may proceed as draft |
| `is_subjective` is true | Degrades. Skip computed pattern checks that need a measured characteristic and say why |
| `measurements` empty | Degrades. Reason from the condition as described; no SPC drift check is possible |
| `lot_number` absent | Degrades. Lot-clustering analysis cannot run, so a supplier-caused determination cannot be reached on lot evidence |
| `recurrence` is `no_searchable_history` | Degrades. State that history could not be searched, or held no CAPA records to judge. **Never read as a first occurrence** |
| `traceability_complete` is false | Degrades. Carry the widened scope forward with its reasoning; never re-narrow it |
| `qty_suspect_is_minimum` is true | Degrades. Print the scope as *at least* N everywhere it appears, the 8D and the customer pack included |
| `qty_found` is null | Degrades. Use `qty_found_reason`; never fill in a count |
| `escape_possible` is true | Degrades. Carry the conditional notification and the shipment check forward; no customer-facing pack treats the escape as ruled out |
| `prior_ncrs_found` above zero with `no_searchable_history` | Degrades. Say prior NCRs exist and that whether a fix held cannot be judged |
| A version 3 record lacks the version 4 fields | Degrades. Read `qty_suspect` as possibly a minimum and the escape as not ruled out, and say the record predates those fields |
| A containment entry has `checked: false` | Degrades. Carry it forward as unverified. Never treat as zero |
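
The table can be read as a triage step that separates what blocks from what
degrades. A sketch: `triage`, its `customer_facing` argument and its labels are
hypothetical.

```python
def triage(ncr: dict, customer_facing: bool) -> tuple[list[str], list[str]]:
    """Hypothetical helper: return (blocking reasons, degraded behaviors)."""
    blocks = []
    if ncr.get("requirement_cited") is None:
        if ncr.get("requirement_not_locatable"):
            blocks.append("requirement_not_locatable")
        else:
            blocks.append("producer_broke_requirement_rule")
    if customer_facing and ncr.get("approval_state") != "approved":
        blocks.append("not_approved")

    no_history = ncr.get("recurrence") == "no_searchable_history"
    # A version 3 record lacks the version 4 fields.
    predates_v4 = ncr.get("contract_version") == 3
    conditions = {
        "subjective": ncr.get("is_subjective") is True,
        "no_measurements": not ncr.get("measurements"),
        "no_lot": ncr.get("lot_number") is None,
        "no_history": no_history,
        "widened_scope": ncr.get("traceability_complete") is False,
        "scope_is_minimum": ncr.get("qty_suspect_is_minimum") is True,
        "no_count": ncr.get("qty_found") is None,
        "escape_possible": ncr.get("escape_possible") is True,
        "prior_fix_unjudged": no_history and ncr.get("prior_ncrs_found", 0) > 0,
        "predates_v4": predates_v4,
        "unverified_location": any(
            not entry["checked"] for entry in ncr.get("containment", [])
        ),
    }
    # Degraded conditions accumulate; none of them stops the investigation.
    return blocks, [name for name, applies in conditions.items() if applies]
```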
