# Contract: the pulse day record

**Emitted by** `morning-plant-pulse`, step 3
**Consumed by** the Operations Command Center dashboard's trend panel and week-over-week movers, and by the next pulse run, which reads it back
**Chains** 3 (morning plant pulse)
**Contract version** 1

Rules that govern every contract are in [README.md](README.md). How records
are stored, keyed and read is described in `../live-dashboard.md`.

---

## Why it exists

The pulse used to compare against "the prior report," a page it had no way to
read back. A scheduled run starts in a fresh session and remembers nothing.
The day record supplies the missing history, stored in the dashboard's own
database: one row per site per production day, written by the run that
computed it, and read by every later run to draw the trend.

**The producer writes every field at emit time**, from the report it has just
computed. Nothing on this record is added later by a reader.

---

## Identification

| Field | Type | Behavior | Notes |
|---|---|---|---|
| `contract_version` | integer | Required | |
| `record_key` | string | Required | `<site>_<YYYY-MM-DD>`, where the date is `production_day`, e.g. `Fairview_2026-08-31`. The `ArtifactData` document key in `pulse_days`. A re-run for the same day overwrites it |
| `site` | string | Required | Rule 7 |
| `production_day` | date | Required | The production day under the site's day-boundary rule from `## Plant context`, not the calendar day the run happened |
| `day_boundary` | string | Required | The convention used, e.g. "day starts 07:00; third shift belongs to the day it started" |
| `run_timestamp` | timestamp with zone | Required | Rule 4. When this record was computed |
| `data_as_of` | timestamp with zone or null | Required | The newest source refresh the figures rest on. Null only when no source could be read |
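
A minimal sketch of how `production_day` and `record_key` could be derived,
assuming the 07:00 boundary quoted in the table and a timestamp already in
plant-local time. The function names and the fixed UTC-4 offset are
illustrative, not part of the contract.

```python
from datetime import date, datetime, time, timedelta, timezone


def production_day(local_ts: datetime, day_start: time = time(7, 0)) -> date:
    """Hypothetical helper: the production day a plant-local timestamp falls in."""
    # Before the day start, the timestamp still belongs to the previous day.
    if local_ts.time() < day_start:
        return local_ts.date() - timedelta(days=1)
    return local_ts.date()


def record_key(site: str, day: date) -> str:
    """Hypothetical helper: the <site>_<YYYY-MM-DD> key."""
    return f"{site}_{day.isoformat()}"


plant_zone = timezone(timedelta(hours=-4))  # assumption: fixed offset
third_shift_event = datetime(2026, 9, 1, 2, 30, tzinfo=plant_zone)
print(record_key("Fairview", production_day(third_shift_event)))
# Fairview_2026-08-31
```

A 02:30 event on 1 September lands on the 31 August record, because that is
the day its shift started.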

## Completeness

| Field | Type | Behavior | Notes |
|---|---|---|---|
| `data_complete` | boolean | Required | True only when the planning, production output and downtime exports each cover the whole production day |
| `gaps` | list of strings | Required | Each missing, stale or partial input, named. Empty list only when `data_complete` is true |
| `backfilled` | boolean | Required | True when written by the first run's back-fill rather than the run for that day |

**A day with `data_complete: false` is a gap in the trend, never a zero.** Its
null metrics plot as gaps; any metric that could still be computed plots as
partial. A reader that plots it as a low day has turned "we could not see it"
into "it was bad," which is the failure `../absent-is-not-zero.md` exists to
stop.
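
One way the producer might set `data_complete` and `gaps` together, so the two
cannot disagree. This is a sketch: the function name, the input shape (export
name mapped to "covers the whole day") and the gap wording are assumptions.

```python
REQUIRED_EXPORTS = ("planning", "production output", "downtime")


def completeness(covers_whole_day: dict, other_gaps: tuple = ()) -> dict:
    """Hypothetical helper: build data_complete and gaps from export coverage."""
    # An export with no entry is treated as not covering the day.
    export_gaps = [
        f"{name} export missing or partial"  # assumption: wording of the gap
        for name in REQUIRED_EXPORTS
        if not covers_whole_day.get(name, False)
    ]
    return {
        "data_complete": not export_gaps,
        "gaps": export_gaps + list(other_gaps),
    }


print(completeness({"planning": True, "production output": True}))
# {'data_complete': False, 'gaps': ['downtime export missing or partial']}
```

The rule runs one way: an incomplete day always names a gap, while a complete
day may still list one for some other input.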

## Output against plan

| Field | Type | Behavior | Notes |
|---|---|---|---|
| `planned_qty` | object, unit → number, or null | Degrades | Rule 5. e.g. `{each: 2030, box12: 520}`. Never summed across units. Null when the planning export is missing |
| `actual_qty` | object, unit → number, or null | Degrades | Good output, same shape. Null when the production export is missing |
| `output_provisional` | boolean | Required | True when any match behind these totals rests on a normalization nobody has approved |
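
A sketch of the per-unit shape, assuming the export arrives as `(unit, qty)`
rows or as `None` when it is missing. The function name and the sample rows
are hypothetical.

```python
from typing import Optional


def totals_by_unit(rows: Optional[list]) -> Optional[dict]:
    """Hypothetical helper: total quantities within each unit, never across units."""
    if rows is None:
        return None  # missing export: null, not an empty object and not 0
    totals: dict = {}
    for unit, qty in rows:
        totals[unit] = totals.get(unit, 0) + qty
    return totals


# Assumption: invented rows, for illustration only.
print(totals_by_unit([("each", 1000), ("each", 530), ("box12", 520)]))
# {'each': 1530, 'box12': 520}
```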

## OEE

| Field | Type | Behavior | Notes |
|---|---|---|---|
| `oee` | number 0–1 or null | Degrades | Site-level for the day |
| `availability` | number or null | Degrades | May exceed 1 on unscheduled overtime. Never clamped |
| `performance` | number or null | Degrades | |
| `quality` | number 0–1 or null | Degrades | |
| `quality_convention` | string | Required | "good ÷ (good + scrap)" or first-pass yield, as the report stated it |
| `oee_basis` | string | Required | How the site figure was rolled up, and which assets were excluded and why |

**Null is not 0, and a missing component is never 1.0.** A component that
could not be computed is null, and `oee` is then null too, per
`../../skills/daily-production-report/reference/oee.md`.
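
A minimal sketch of that null rule, assuming the site figure is the usual
product of the three components, rounded to three places. The product form
matches the first worked record, but the roll-up itself is whatever
`oee_basis` states. The function name is illustrative.

```python
from typing import Optional


def oee(
    availability: Optional[float],
    performance: Optional[float],
    quality: Optional[float],
) -> Optional[float]:
    """Hypothetical helper: OEE as a product, null if any component is null."""
    if availability is None or performance is None or quality is None:
        return None  # never substitute 0 or 1.0 for a missing component
    # Assumption: simple product. Availability is used as given, not clamped.
    return round(availability * performance * quality, 3)


print(oee(0.874, 0.833, 0.978))  # 0.712
print(oee(None, None, 0.981))    # None
```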

## Downtime

| Field | Type | Behavior | Notes |
|---|---|---|---|
| `downtime_by_reason` | list of objects or null | Degrades | Each: `reason_code`, `minutes` (number or null), `events` (integer). Null when the downtime export is missing. Ranked records only |
| `downtime_minutes_total` | number or null | Degrades | Ranked records only. Null when the export is missing |
| `open_outages` | integer | Required | Outages still open at the day's end. Their minutes are null, not 0, and are outside the total |
| `uncoded_share` | object or null | Degrades | `{events, minutes, of_events, of_minutes}`: the events and minutes coded `Other` or blank, and the totals they are a share of. Null when the export is missing |
| `blocked_safety_unknown` | integer | Required | Diagnosis records held out for a missing `safety_flagged`. Outside every ranking, total and price |
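
A sketch of how these fields could be rolled up, leaving out `uncoded_share`.
A record is held out of the ranking when its `source_system` is
`breakdown_diagnosis` and `safety_flagged` is missing, and
`duration_minutes: None` marks an outage still open. The two counts are 0 when
the export is missing, as in the second worked record. The function name and
sample records are hypothetical.

```python
from typing import Optional


def downtime_fields(records: Optional[list]) -> dict:
    """Hypothetical helper: roll downtime records up into day-record fields."""
    if records is None:
        return {"downtime_by_reason": None, "downtime_minutes_total": None,
                "open_outages": 0, "blocked_safety_unknown": 0}
    # Diagnosis records with no safety_flagged are held out.
    ranked = [r for r in records
              if not (r.get("source_system") == "breakdown_diagnosis"
                      and r.get("safety_flagged") is None)]
    by_reason: dict = {}
    for r in ranked:
        code = r["reason_code"]
        row = by_reason.setdefault(
            code, {"reason_code": code, "minutes": None, "events": 0})
        row["events"] += 1
        if r["duration_minutes"] is not None:  # open outages add no minutes
            row["minutes"] = (row["minutes"] or 0) + r["duration_minutes"]
    rows = list(by_reason.values())
    return {
        "downtime_by_reason": rows,
        "downtime_minutes_total": sum(
            r["duration_minutes"] for r in ranked
            if r["duration_minutes"] is not None),
        "open_outages": sum(1 for r in ranked if r["duration_minutes"] is None),
        "blocked_safety_unknown": len(records) - len(ranked),
    }


# Assumption: invented records, for illustration only.
sample = [
    {"reason_code": "MECH-01", "duration_minutes": 51, "safety_flagged": False},
    {"reason_code": "MECH-03", "duration_minutes": 44, "safety_flagged": False},
    {"reason_code": "MECH-03", "duration_minutes": None, "safety_flagged": False},
    {"reason_code": "MECH-01", "duration_minutes": 30,
     "source_system": "breakdown_diagnosis"},  # held out: no safety_flagged
]
print(downtime_fields(sample)["downtime_minutes_total"])  # 95
```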

## Losses

| Field | Type | Behavior | Notes |
|---|---|---|---|
| `loss_usd` | object | Required | `{scrap, downtime, currency}`. `downtime` is null when unpriced; `scrap` is null when no standard cost was available |
| `rate_source` | enum | Required | `env_variable`, `profile_confirmed`, `profile_placeholder`, `unset`. Never the rate value itself |
| `unpriced` | list of strings | Required | Each quantity left unpriced and why, e.g. "PN-4402-A scrap, unit conflict each / box12" |
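
A sketch of the pricing rules, assuming an hourly downtime rate and scrap
lines that carry a standard cost or a reason they lack one. The function name,
input keys, part `PN-X`, costs and rate are all made up for illustration.

```python
from typing import Optional


def loss_fields(scrap: list, downtime_minutes: Optional[float],
                rate_per_hour: Optional[float], rate_source: str) -> dict:
    """Hypothetical helper: price what can be priced and name the rest."""
    priced = [s["qty"] * s["std_cost"] for s in scrap if s["std_cost"] is not None]
    unpriced = [f"{s['part']} scrap, {s['why']}"
                for s in scrap if s["std_cost"] is None]
    # Scrap exists but none of it has a standard cost: null, not 0.
    scrap_usd = None if scrap and not priced else sum(priced)

    downtime_usd = None
    if downtime_minutes is None:
        unpriced.append("all downtime: no downtime export")
    elif rate_per_hour is None:
        unpriced.append("all downtime: no rate set")
    else:
        downtime_usd = downtime_minutes * rate_per_hour / 60  # assumption: hourly rate

    # The rate is used above; only its source is returned.
    return {
        "loss_usd": {"scrap": scrap_usd, "downtime": downtime_usd, "currency": "USD"},
        "rate_source": rate_source,
        "unpriced": unpriced,
    }


# Assumption: invented lines and rate.
lines = [
    {"part": "PN-X", "qty": 10, "std_cost": 4.0},
    {"part": "PN-4402-A", "qty": 3, "std_cost": None,
     "why": "unit conflict each / box12"},
]
print(loss_fields(lines, 95, 600.0, "profile_placeholder")["loss_usd"])
# {'scrap': 40.0, 'downtime': 950.0, 'currency': 'USD'}
```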

## Exceptions

| Field | Type | Behavior | Notes |
|---|---|---|---|
| `exceptions` | list of objects | Required | Each: `ref`, `kind`, `commitment_impact`. Class 6 records are never here, unless they carry `contradicted_by` in the dataset: then `kind` is `one_sided_contradicted` |
| `data_problems_count` | integer | Required | The numbered data-problems table's count: classes 1–5 and 8 |
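
A sketch of the two class rules in this table. It assumes candidates have
already been chosen as exceptions, and each one's class is passed in as an
argument; both function names are illustrative.

```python
from typing import Optional

DATA_PROBLEM_CLASSES = {1, 2, 3, 4, 5, 8}


def exception_entry(candidate: dict, mismatch_class: Optional[int]) -> Optional[dict]:
    """Hypothetical helper: the exceptions entry for a candidate, or None."""
    kind = candidate.get("kind")
    if mismatch_class == 6:
        if not candidate.get("contradicted_by"):
            return None  # class 6 stays out unless it is contradicted
        kind = "one_sided_contradicted"
    return {"ref": candidate["ref"], "kind": kind,
            "commitment_impact": candidate["commitment_impact"]}


def data_problems_count(classes: list) -> int:
    """Hypothetical helper: count rows in classes 1-5 and 8."""
    return sum(1 for c in classes if c in DATA_PROBLEM_CLASSES)


print(data_problems_count([1, 2, 6, 7, 8]))  # 3
```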

---

## Worked example

A complete day, then a day whose downtime export did not land.

```yaml
contract_version: 1
record_key: Fairview_2026-08-30
site: Fairview
production_day: 2026-08-30
day_boundary: "day starts 07:00; third shift (23:00) belongs to the day it started"
run_timestamp: 2026-08-31T04:12:00-04:00
data_as_of: 2026-08-31T03:55:00-04:00
data_complete: true
gaps: []
backfilled: true
planned_qty: { each: 1530, box12: 520 }
actual_qty: { each: 1502, box12: 509 }
output_provisional: true
oee: 0.712
availability: 0.874
performance: 0.833
quality: 0.978
quality_convention: "good ÷ (good + scrap); no rework column"
oee_basis: "time-weighted across 5 assets; DOOSAN-PUMA-03 excluded, no output recorded"
downtime_by_reason:
  - { reason_code: MECH-01, minutes: 51, events: 1 }
  - { reason_code: MECH-03, minutes: 44, events: 1 }
downtime_minutes_total: 95
open_outages: 0
uncoded_share: { events: 0, minutes: 0, of_events: 2, of_minutes: 95 }
blocked_safety_unknown: 0
loss_usd: { scrap: 412.50, downtime: 1187.50, currency: USD }
rate_source: profile_placeholder
unpriced: ["PN-4402-A scrap, unit conflict each / box12"]
exceptions:
  - { ref: WO-88412, kind: late_job, commitment_impact: "Example Hydraulics PO ships 2 days late" }
data_problems_count: 6
---
contract_version: 1
record_key: Fairview_2026-08-31
site: Fairview
production_day: 2026-08-31
day_boundary: "day starts 07:00; third shift (23:00) belongs to the day it started"
run_timestamp: 2026-09-01T04:10:00-04:00
data_as_of: 2026-09-01T03:52:00-04:00
data_complete: false
gaps: ["downtime export did not land; availability, OEE and downtime not computed"]
backfilled: false
planned_qty: { each: 1530, box12: 520 }
actual_qty: { each: 1488, box12: 511 }
output_provisional: true
oee: null
availability: null
performance: null
quality: 0.981
quality_convention: "good ÷ (good + scrap); no rework column"
oee_basis: "not computed: no downtime export, so no availability"
downtime_by_reason: null
downtime_minutes_total: null
open_outages: 0
uncoded_share: null
blocked_safety_unknown: 0
loss_usd: { scrap: 380.00, downtime: null, currency: USD }
rate_source: profile_placeholder
unpriced: ["all downtime: no downtime export", "PN-4402-A scrap, unit conflict each / box12"]
exceptions: []
data_problems_count: 6
```

Note the second record: `downtime_minutes_total: null`, not `0`, and
`oee: null`. The trend shows a gap on 31 August for OEE, availability,
performance and downtime, and a point marked partial for quality, which could
still be computed.

---

## Missing behavior

| Situation | What the reader does |
|---|---|
| `data_complete` is false | Plot a gap for every null metric on that day. Plot non-null metrics, marked partial. Leave the day out of week-over-week averages and say how many days each average rests on |
| A metric is null | A gap in the chart and a blank in the table, labelled *not computed* with the reason from `gaps`. Never 0, never 1.0 |
| No record for a day in the window | A gap labelled *no run for this day*. Different from a record with `data_complete: false` |
| `planned_qty` or `actual_qty` carries more than one unit | One series per unit. Never summed |
| `output_provisional` is true | The output point carries the provisional mark, as the day's report did |
| `contract_version` is older | Read the fields it knows; treat the rest as absent, per the README |
| A second record with the same `record_key` | Cannot happen: the write is a `set` by key. If a reader ever sees two, it reports both and uses neither |
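
A minimal sketch of a reader applying these rules to one numeric metric,
assuming each day arrives as the list of records found under its key. The
function names and the returned point shape are assumptions, not the
dashboard's API.

```python
def trend_point(found: list, metric: str) -> dict:
    """Hypothetical helper: what to draw for one day and one metric."""
    if not found:
        return {"kind": "gap", "label": "no run for this day"}
    if len(found) > 1:
        return {"kind": "conflict", "records": found}  # report all, use none
    record = found[0]
    value = record.get(metric)  # a field absent from an older version reads as None
    if value is None:
        return {"kind": "gap", "label": "not computed", "why": record["gaps"]}
    return {"kind": "point", "value": value, "partial": not record["data_complete"]}


def window_average(days: list, metric: str) -> tuple:
    """Hypothetical helper: (average or None, number of days it rests on)."""
    points = [trend_point(found, metric) for found in days]
    values = [p["value"] for p in points if p["kind"] == "point" and not p["partial"]]
    return (sum(values) / len(values) if values else None, len(values))


aug30 = {"data_complete": True, "gaps": [], "oee": 0.712, "quality": 0.978}
aug31 = {"data_complete": False, "gaps": ["downtime export did not land"],
         "oee": None, "quality": 0.981}
window = [[], [aug30], [aug31]]  # no run, complete day, incomplete day
print(window_average(window, "quality"))  # (0.978, 1)
```

The 31 August quality figure is plotted, but the average rests on one day and
returns that count with it.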
