# Contract: the quality register record

**Emitted by** `ncr-writeup` (creates and updates the row, and closes it on the user's word) and `root-cause-capa` (adds the investigation fields)
**Consumed by** the Quality Register dashboard, rebuilt from every row on each run that writes one
**Chains** 2 (inspection to CAPA) and 5 (supplier escape to alternate source)
**Contract version** 1

Rules that govern every contract are in [README.md](README.md). How records
are stored, keyed and read is described in `../live-dashboard.md`.

---

## Why it exists, and why it is not the NCR

A single run knows only the NCR in front of it. A register of open corrective
actions needs every other one too, so each NCR run and each 8D run writes its
row to the register's own database. The page is rebuilt from all of those rows.

**This is a separate contract so [ncr.md](ncr.md) stays stable.** The NCR is
the handoff between two skills; this record is the register's row. The row
copies the few NCR fields the register shows and adds the fields only a
register needs.

**Each field is written by the skill that knows it at that moment.** The NCR
fields and the status are known when `ncr-writeup` writes the NCR. The
investigation fields are known when `root-cause-capa` drafts the 8D. A skill
never writes a field it does not know yet: it leaves that field null, and the
page says so (for the investigation fields, *not yet investigated*).
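
A minimal sketch of that rule for the first write, assuming the row is a plain
dictionary. The field names come from this contract; `first_write` is
hypothetical.

```python
# Fields only root-cause-capa knows, once it has drafted the 8D.
INVESTIGATION_FIELDS = (
    "eight_d_step",
    "leading_cause",
    "supplier_caused",
    "effectiveness_check_due",
)


def first_write(ncr_fields: dict) -> dict:
    """Hypothetical helper: the row as ncr-writeup first creates it."""
    # Unknown fields are present and null rather than guessed.
    return {**ncr_fields, **{name: None for name in INVESTIGATION_FIELDS}}


row = first_write({"ncr_ref": "NCR-2026-0141", "status": "open"})
print(row["leading_cause"])  # prints None
```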

**References, never documents.** The row carries the NCR reference and a
one-line summary, never the NCR, the 8D or anything from a redacted customer pack.
It does carry customer names and notification deadlines, which is why the
register is internal (see `../secret-config.md`).
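
One way to hold that line is an allowlist, sketched here with the NCR as a
dictionary using the field names from [ncr.md](ncr.md). `reference_fields` and
the shortened field list are hypothetical.

```python
# Shortened, hypothetical allowlist: NCR field name -> row field name.
COPIED_FROM_NCR = {
    "ncr_ref": "ncr_ref",
    "site": "site",
    "part_number": "part_number",
    "condition_found": "summary",
    "affected_customers": "customers",
}


def reference_fields(ncr: dict) -> dict:
    """Hypothetical helper: copy only the allowlisted fields onto the row."""
    row = {dst: ncr[src] for src, dst in COPIED_FROM_NCR.items()}
    if "\n" in row["summary"]:
        # A multi-line summary is a document creeping into the row.
        raise ValueError("summary must be one line")
    return row


ncr = {
    "ncr_ref": "NCR-2026-0141",
    "site": "Fairview",
    "part_number": "PN-4471-B",
    "condition_found": "True position 0.0061 in against 0.002 in max.",
    "affected_customers": ["Example Hydraulics"],
    "scope_reasoning": "The whole lot is suspect until sampled.",  # not on the allowlist
}
print("scope_reasoning" in reference_fields(ncr))  # prints False
```

An allowlist fails closed: a field added to the NCR later stays out of the
register until someone adds it on purpose.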

---

## Identification — from the NCR

| Field | Type | Producer | Behavior | Notes |
|---|---|---|---|---|
| `contract_version` | integer | both | Required | |
| `record_key` | string | `ncr-writeup` | Required | `<site>_<ncr_ref>`, e.g. `Fairview_NCR-2026-0141`. The `ArtifactData` document key in `ncrs`. A second run on the same NCR overwrites that row rather than adding one |
| `ncr_ref` | string | `ncr-writeup` | Required | |
| `site` | string | `ncr-writeup` | Required | Rule 7 |
| `part_number` / `part_number_verbatim` | string | `ncr-writeup` | Required | Rule 3 |
| `lot_number` / `lot_number_verbatim` | string or null | `ncr-writeup` | Degrades | |
| `found_at` | timestamp with zone | `ncr-writeup` | Required | Rule 4 |
| `qty_found` / `uom` | number / string | `ncr-writeup` | Required | Rule 5 |
| `requirement_cited` | string or null | `ncr-writeup` | Degrades | One line: document and locator. Null, with `status: blocked`, when the requirement is not locatable |
| `disposition_pending` | boolean | `ncr-writeup` | Required | |
| `summary` | string | `ncr-writeup` | Required | One line. The condition found, never the document |
| `customers` | list of strings | `ncr-writeup` | Required | Affected customers from containment. Empty list when no parts reached a customer |
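
A minimal sketch of how `record_key` keeps one row per NCR. The dictionary is
a stand-in for the `ncrs` collection, not the `ArtifactData` API, and the
helper function is hypothetical.

```python
def record_key(site: str, ncr_ref: str) -> str:
    """Hypothetical helper: build the <site>_<ncr_ref> key."""
    return f"{site}_{ncr_ref}"


ncrs = {}  # assumption: an in-memory stand-in for the ncrs collection

key = record_key("Fairview", "NCR-2026-0141")
ncrs[key] = {"status": "awaiting_approval"}

# A second run on the same NCR builds the same key, so it replaces the row.
ncrs[record_key("Fairview", "NCR-2026-0141")] = {"status": "open"}

print(key, len(ncrs))  # prints Fairview_NCR-2026-0141 1
```

A reader is safer taking `site` and `ncr_ref` from their own fields than
splitting the key, since either part could itself contain an underscore.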

## Register state

| Field | Type | Producer | Behavior | Notes |
|---|---|---|---|---|
| `status` | enum | `ncr-writeup`, `root-cause-capa` | Required | `blocked` (no locatable requirement), `awaiting_approval` (NCR not yet `approved`), `open`, `closed` |
| `approval_state` | enum | `ncr-writeup` | Required | Copied from the NCR at the time of writing: `draft`, `approved`, `rejected` |
| `containment_summary` | string | `ncr-writeup` | Required | e.g. "5 of 5 locations addressed; installed at customer not checked" |
| `escape_clock` | timestamp with zone or null | `ncr-writeup` | Degrades | The NCR's `notification_deadline`. Null when there is no escape. Also null when the contractual window is unknown, in which case `escape_clock_unknown` is true |
| `escape_clock_unknown` | boolean | `ncr-writeup` | Required | True when parts reached a customer and no window could be computed |
| `owner` | string or null | `ncr-writeup`, `root-cause-capa` | Degrades | The person named as owner in the run. Never guessed. Null reads *unassigned* |
| `due_date` | date or null | `ncr-writeup`, `root-cause-capa` | Degrades | The next committed date: the escape clock, then a customer-stated 8D due date. Null reads *no due date*, never overdue |
| `recurrence` | enum | `ncr-writeup` | Required | The NCR's value, unchanged |
| `prior_ncr_refs` | list of strings | `ncr-writeup` | Degrades | From the NCR's `related_records` |
| `previous_fix_held` | boolean or null | `ncr-writeup` | Degrades | Null when there is no prior record or no searchable history. Null is never read as true |
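
The derived escape and due-date fields in this table can be sketched as two
small functions. The function names are hypothetical.

```python
from datetime import date, datetime
from typing import Optional


def escape_fields(customers: list, deadline: Optional[datetime]) -> dict:
    # customers is an empty list when no parts reached a customer.
    escaped = bool(customers)
    return {
        "escape_clock": deadline if escaped else None,
        "escape_clock_unknown": escaped and deadline is None,
    }


def next_due_date(
    escape_clock: Optional[datetime], customer_8d_due: Optional[date]
) -> Optional[date]:
    # The escape clock, then a customer-stated 8D due date.
    if escape_clock is not None:
        return escape_clock.date()  # calendar date in the clock's own zone
    return customer_8d_due


clock = datetime.fromisoformat("2026-08-14T09:20:00-04:00")
print(next_due_date(clock, None))  # prints 2026-08-14
```

The two null cases of `escape_clock` stay distinguishable through
`escape_clock_unknown`, which is true when parts reached a customer and no
window could be computed.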

## Investigation — from the 8D

| Field | Type | Producer | Behavior | Notes |
|---|---|---|---|---|
| `eight_d_step` | string or null | `root-cause-capa` | Degrades | The last discipline drafted, e.g. "D5 drafted; D6 and D8 placeholders". Null until an 8D is drafted |
| `leading_cause` | string or null | `root-cause-capa` | Degrades | One line. The top-ranked candidate, labelled as a candidate, never as established |
| `supplier_caused` | boolean or null | `root-cause-capa` | Degrades | True only when the supplier-caused flag was raised. Null until investigated. The supplier signal itself lives on the Supply Chain page |
| `effectiveness_check_due` | date or null | `root-cause-capa` | Degrades | Only when a date has been committed. Null until then |
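
A minimal sketch of the four fields once an 8D is drafted. The `Candidate:`
prefix follows the worked example; the function, its parameters and writing
`false` when the flag was not raised are assumptions.

```python
from datetime import date
from typing import Optional


def investigation_fields(
    step: str,
    ranked_causes: list,
    supplier_flag_raised: bool,
    committed_check: Optional[date] = None,
) -> dict:
    """Hypothetical helper: what root-cause-capa writes after an 8D draft."""
    # Only the top-ranked cause is kept, and it is labelled as a candidate.
    leading = f"Candidate: {ranked_causes[0]}" if ranked_causes else None
    return {
        "eight_d_step": step,
        "leading_cause": leading,
        # Assumption: investigated without the flag is False, not None.
        "supplier_caused": supplier_flag_raised,
        # Stays None until a date has actually been committed.
        "effectiveness_check_due": committed_check,
    }


fields = investigation_fields(
    "D5 drafted; D6 and D8 placeholders",
    ["bar stock from heat H-4140-2291 out of straightness spec"],
    supplier_flag_raised=True,
)
```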

## Close and provenance

| Field | Type | Producer | Behavior | Notes |
|---|---|---|---|---|
| `closed_at` | timestamp with zone or null | `ncr-writeup` | Required when `status` is `closed` | When the user said to close it |
| `closed_by` | string or null | `ncr-writeup` | Required when `status` is `closed` | The name of whoever said to close it, as they gave it |
| `last_written_by` | string | both | Required | `ncr-writeup` or `root-cause-capa` |
| `last_written_at` | timestamp with zone | both | Required | Rule 4 |
| `first_recorded_at` | timestamp with zone | `ncr-writeup` | Required | Kept from the first write. The oldest value across all rows is the date in the banner |
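
A minimal sketch of the two checks this table implies: the fields a closed row
must carry, and the banner date. Both function names and the second timestamp
are hypothetical, and it assumes timestamps are already parsed with their zone.

```python
from datetime import datetime
from typing import Optional


def missing_close_fields(row: dict) -> list:
    """Hypothetical check: fields a closed row needs but does not have."""
    if row["status"] != "closed":
        return []
    return [f for f in ("closed_at", "closed_by") if row.get(f) is None]


def banner_timestamp(rows: list) -> Optional[datetime]:
    """Hypothetical helper: the oldest first_recorded_at, None if no rows."""
    # Zone-aware datetimes compare as instants, not as wall-clock text.
    return min((row["first_recorded_at"] for row in rows), default=None)


rows = [
    {"first_recorded_at": datetime.fromisoformat("2026-08-12T10:05:00-04:00")},
    # Illustrative row: earlier on the wall clock, later as an instant.
    {"first_recorded_at": datetime.fromisoformat("2026-08-12T09:30:00-07:00")},
]
print(banner_timestamp(rows).isoformat())  # prints 2026-08-12T10:05:00-04:00
```

Comparing those two values as strings would pick the wrong row.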

**An update rewrites the whole row.** `ArtifactData` `set` replaces the
document, so a skill reads the existing row first and carries forward every
field it does not own. `root-cause-capa` never blanks the escape clock, and
a re-run of `ncr-writeup` on the same NCR never blanks the 8D fields.
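
A minimal sketch of that read, merge and replace cycle. A dictionary stands in
for `ArtifactData`, whose real calls are not shown here. `update_row`, the
shortened ownership map and both error cases are assumptions.

```python
SHARED = {"contract_version", "status", "owner", "due_date"}
# Shortened, hypothetical ownership map; the tables hold the full lists.
OWNED = {
    "ncr-writeup": SHARED | {"summary", "escape_clock", "closed_at"},
    "root-cause-capa": SHARED | {"eight_d_step", "leading_cause"},
}


def update_row(store: dict, key: str, skill: str, changes: dict, now: str) -> dict:
    """Hypothetical helper: read the row, merge owned fields, replace it."""
    foreign = sorted(set(changes) - OWNED[skill])
    if foreign:
        # Assumption: touching another skill's field is an error.
        raise ValueError(f"{skill} does not own {foreign}")
    existing = store.get(key, {})
    if not existing and skill != "ncr-writeup":
        # Assumption: only ncr-writeup may create a row.
        raise LookupError(f"no row to update for {key}")
    row = {**existing, **changes}  # untouched fields carry forward
    row.setdefault("first_recorded_at", now)  # kept from the first write
    row["last_written_by"] = skill
    row["last_written_at"] = now
    store[key] = row  # stand-in for set: the whole document is replaced
    return row


store = {}
key = "Fairview_NCR-2026-0141"
update_row(store, key, "ncr-writeup",
           {"status": "open", "escape_clock": "2026-08-14T09:20:00-04:00"},
           "2026-08-12T10:05:00-04:00")
update_row(store, key, "root-cause-capa",
           {"eight_d_step": "D5 drafted; D6 and D8 placeholders"},
           "2026-08-13T15:02:00-04:00")
print(store[key]["escape_clock"])  # prints 2026-08-14T09:20:00-04:00
```

The sketch does not guard against two runs updating the same row at once.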

---

## Worked example

`NCR-2026-0141` after `ncr-writeup` and then `root-cause-capa`:

```yaml
contract_version: 1
record_key: Fairview_NCR-2026-0141
ncr_ref: NCR-2026-0141
site: Fairview
part_number: PN-4471-B
part_number_verbatim: "PN-4471-B"
lot_number: H-4140-2291
lot_number_verbatim: "H-4140-2291"
found_at: 2026-08-12T09:20:00-04:00
qty_found: 3
uom: each
requirement_cited: "4471-B-drawing.pdf, p2, datum B, true position 0.002 in max"
disposition_pending: true
summary: "True position 0.0061 in against 0.002 in max; heat H-4140-2291 ran on three work orders."
customers: ["Example Hydraulics"]

status: open
approval_state: approved
containment_summary: "5 of 5 locations addressed; installed at customer not checked"
escape_clock: 2026-08-14T09:20:00-04:00
escape_clock_unknown: false
owner: "Priya Raman"
due_date: 2026-08-14
recurrence: first_occurrence
prior_ncr_refs: []
previous_fix_held: null

eight_d_step: "D5 drafted; D6 and D8 placeholders"
leading_cause: "Candidate: bar stock from heat H-4140-2291 out of straightness spec"
supplier_caused: true
effectiveness_check_due: null

closed_at: null
closed_by: null
last_written_by: root-cause-capa
last_written_at: 2026-08-13T15:02:00-04:00
first_recorded_at: 2026-08-12T10:05:00-04:00
```

Note `previous_fix_held: null`: there was no prior record, so there is no fix
to have held. That is not the same as `true`.
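
A minimal sketch of reading the field as three values rather than two. The two
null labels come from this contract. The function and the *held* and *did not
hold* labels are assumptions.

```python
from typing import Optional


def previous_fix_label(held: Optional[bool], recurrence: str) -> str:
    """Hypothetical helper: label previous_fix_held without collapsing null."""
    if held is True:
        return "held"  # assumed label
    if held is False:
        return "did not hold"  # assumed label
    # Null: the reason comes from recurrence.
    if recurrence == "first_occurrence":
        return "no prior fix on record"
    return "history not searchable"  # recurrence is no_searchable_history


print(previous_fix_label(None, "first_occurrence"))  # prints no prior fix on record
```

A test such as `held is not False` would read null as held, and `not held`
would read it as failed; both are wrong here.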

---

## Missing behavior

| Situation | What the register page does |
|---|---|
| `status` is `awaiting_approval` | Counted in *awaiting approval*, not in *open*. The row shows the draft state |
| `status` is `blocked` | Listed with the open items, pill *blocked*, reason "no locatable requirement" |
| `owner` null | *unassigned*. Never filled in by the reader |
| `due_date` null | *no due date*. Never counted as overdue, never as on time |
| `escape_clock_unknown` true | Sorted with the escape clocks, at the top, reading *window unknown* |
| `previous_fix_held` null | *no prior fix on record* or *history not searchable*, chosen from `recurrence`. Never read as held |
| Investigation fields null | *not yet investigated* |
| `status` is `closed` | Out of every open count. Shown in the collapsed closed section with `closed_at` |
| `contract_version` is older | Reads the fields it knows and treats the rest as absent, per the README |
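
The grouping, ordering and overdue rules in this table can be sketched as
follows. The function names and sample rows are hypothetical. Two points are
assumptions the table leaves open: unknown windows sort ahead of known clocks,
and overdue is counted over the listed open items only.

```python
from datetime import date, datetime


def sort_key(row: dict) -> tuple:
    # Assumption: unknown windows first, then clocks by deadline, then the rest.
    if row.get("escape_clock_unknown"):
        return (0, 0.0)
    clock = row.get("escape_clock")
    return (1, clock.timestamp()) if clock is not None else (2, 0.0)


def is_overdue(row: dict, today: date) -> bool:
    due = row.get("due_date")
    return due is not None and due < today  # a null date is never overdue


def build_page(rows: list, today: date) -> dict:
    """Hypothetical reader; .get() treats absent fields as null."""
    listed = [r for r in rows if r["status"] in ("open", "blocked")]
    listed.sort(key=sort_key)
    return {
        "listed": [(r["ncr_ref"], r.get("owner") or "unassigned") for r in listed],
        "awaiting": sum(r["status"] == "awaiting_approval" for r in rows),
        # Assumption: overdue is counted over the listed items only.
        "overdue": sum(is_overdue(r, today) for r in listed),
        "closed": [r["ncr_ref"] for r in rows if r["status"] == "closed"],
    }


rows = [  # illustrative rows
    {"ncr_ref": "A", "status": "blocked"},
    {"ncr_ref": "B", "status": "open", "owner": "Priya Raman",
     "escape_clock": datetime.fromisoformat("2026-08-14T09:20:00-04:00"),
     "due_date": date(2026, 8, 14)},
    {"ncr_ref": "C", "status": "open", "escape_clock_unknown": True},
    {"ncr_ref": "D", "status": "awaiting_approval"},
    {"ncr_ref": "E", "status": "closed", "due_date": date(2026, 8, 1)},
]
page = build_page(rows, today=date(2026, 8, 15))
print([ref for ref, _ in page["listed"]])  # prints ['C', 'B', 'A']
```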
