# Contract: the supplier bid, and the selection record

**Emitted by** `supplier-quote-request`, when a returned bid is ingested (step 11), and when the buyer states a decision (step 13)
**Consumed by** `supplier-quote-request` at the comparison (step 12), and `quote-build` at the cost buildup, where the awarded bid becomes a sourced outside-processing line
**Chain** 5, and any sourcing event a quote started
**Contract version** 1

Rules that govern every contract are in [README.md](README.md).

---

## What this carries

**Two records, each written whole at its own emit time.**

1. **The supplier bid** — one per supplier response, written when the bid is
   ingested. It mirrors the mandated response format the package asked for
   (`../../skills/supplier-quote-request/reference/bid-comparability.md`), so a
   conforming bid fills every mandated field and an off-format bid shows
   exactly where it fell short.
2. **The selection record** — one per sourcing event, written when the buyer
   tells the skill which bid they chose. **The buyer decides; the skill records
   it.** A recommendation is never a selection record.

**Every value is what the supplier stated, with where they stated it.** A bid
that quoted a lot price has no unit price on this record. A bid that said
nothing about the quality clauses has not accepted them. Per
`../absent-is-not-zero.md`, a field the supplier did not supply is null and,
where the format mandates it, listed in `fields_missing`. It is never zero,
never a default, never "probably included."

**Both records are internal.** Nothing on them goes to any supplier: not the
prices, not the other bidders' names, not the ranking. Per
`../secret-config.md`, *The outbound document check*.

---

## The supplier bid

### Identification

| Field | Type | Behavior | Notes |
|---|---|---|---|
| `contract_version` | integer | Required | |
| `site` | string | Required | Rule 7 |
| `event_ref` | string | Required | The sourcing event, e.g. `SRC-2026-10-14-PN-4471-B-BO` |
| `bid_ref` | string | Required | `<event_ref>/<supplier_id>/<n>`; `n` increments when a supplier restates |
| `supersedes` | string or null | Optional | The `bid_ref` this restatement replaces |
| `supplier_id` / `supplier_id_verbatim` | string | Required | Rule 3. The vendor record ID, or `unlisted` with the name as the supplier wrote it |
| `supplier_name` | string | Required | |
| `approval_status` | enum | Required | `approved`, `approved_single_source`, `not_confirmed_approved`, from step 8's candidate list. Never upgraded by a good bid |
| `received_at` | timestamp with zone or null | Required | Rule 4. From the email header or file; null with the reason when nothing dates it |
| `received_via` | enum | Required | `email`, `pdf`, `spreadsheet`, `pasted` |
| `source_ref` | string | Required | File name and page, sheet and row, or email subject and date. Rule 6 |
| `ingested_at` | timestamp with zone | Required | When this record was written |
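
A minimal sketch of how `bid_ref` and `supersedes` could be assigned at ingest.
The helper name `next_bid_ref` is hypothetical. It assumes `n` starts at 1, as
in the worked example, and that a restatement replaces the supplier's latest
bid.

```python
from typing import Iterable, Optional, Tuple


def next_bid_ref(
    event_ref: str, supplier_id: str, existing_refs: Iterable[str]
) -> Tuple[str, Optional[str]]:
    """Return (bid_ref, supersedes) for a new response. Hypothetical helper."""
    prefix = f"{event_ref}/{supplier_id}/"
    # Collect n from this supplier's earlier bids on this event only.
    numbers = [
        int(ref[len(prefix):]) for ref in existing_refs if ref.startswith(prefix)
    ]
    if not numbers:
        # Assumption: a supplier's first bid is n = 1 and supersedes nothing.
        return prefix + "1", None
    latest = max(numbers)
    # Assumption: a restatement replaces the supplier's latest bid.
    return f"{prefix}{latest + 1}", f"{prefix}{latest}"
```

Two different `unlisted` suppliers share one `supplier_id`, so this sketch
cannot tell them apart; a caller would need `supplier_id_verbatim` to avoid
reading one as a restatement of the other.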

### Price and quantity

| Field | Type | Behavior | Notes |
|---|---|---|---|
| `currency` | string or null | Required | ISO code as stated. Null when not stated; never assumed from the supplier's country |
| `breaks` | list of objects | Required | One per quantity break the package asked for, **including breaks the supplier did not price** |
| `breaks[].quantity` / `breaks[].uom` | number, string | Required | The break as the package asked for it. Rule 5 |
| `breaks[].unit_price` | number or null | Required | Per unit, as stated. Null when the supplier quoted a lot, a range or nothing |
| `breaks[].as_quoted` | string | Required | The supplier's words for this break, verbatim: *"$240 per lot of up to 100 pcs"* |
| `breaks[].lead_time_first_article` | string or null | Degrades | With its unit and named start event, as stated: *"5 working days from receipt of parts"* |
| `breaks[].lead_time_production` | string or null | Degrades | Same |
| `breaks[].source_ref` | string | Required | Where this break's figures were read |
| `tooling_price` | number or null | Degrades | One-time tooling or NRE, as stated. `0` only when the supplier wrote that none is needed, with `tooling_note` quoting it |
| `tooling_in_unit_price` | boolean or null | Degrades | True when the supplier folded tooling into the piece price. Null when the bid does not say |
| `tooling_ownership` | string or null | Degrades | Who owns it at the end, as stated |
| `tooling_note` | string or null | Optional | Verbatim |
| `moq` / `moq_uom` | number or null, string | Degrades | Minimum order quantity as stated |
| `validity_until` | date or null | Degrades | The date as stated, or the stated period converted to a date in code from `received_at` and shown both ways |
| `freight_basis` | string or null | Degrades | Incoterm or freight term as stated |
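
One way the `validity_until` conversion might look, assuming the period is in
calendar days and counts from the date of `received_at` in its own zone. The
name `validity_from_period` and the 60-day period are illustrative, not taken
from a bid.

```python
from datetime import date, datetime, timedelta
from typing import Optional


def validity_from_period(
    received_at: Optional[datetime], days: Optional[int]
) -> Optional[date]:
    """Convert a stated validity period to a date. Hypothetical helper."""
    if received_at is None or days is None:
        # No start date or no stated period: the field stays null.
        return None
    # Assumption: calendar days, counted from the date in received_at's zone.
    return received_at.date() + timedelta(days=days)


received = datetime.fromisoformat("2026-10-22T09:14:00-04:00")
until = validity_from_period(received, 60)  # 60 is an illustrative period
# Shown both ways: the period as stated, and the computed date.
print(f"60 days from receipt ({until.isoformat()})")
# prints: 60 days from receipt (2026-12-21)
```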

### Quality and exceptions

| Field | Type | Behavior | Notes |
|---|---|---|---|
| `quality_clause_acceptance` | enum | Required | `accepted_all`, `accepted_with_exceptions`, `not_stated`. `not_stated` is never read as accepted |
| `clause_exceptions` | list of strings | Required | Each clause the supplier excepted, with their words. Empty only under `accepted_all` |
| `exceptions` | list of strings | Required | Every other exclusion or assumption the supplier listed, verbatim. Empty list means they listed none |
| `conformance` | enum | Required | `conforming` or `off_format` |
| `fields_missing` | list of strings | **Required** | Every mandated field the supplier did not supply, by name. Always present; empty only for a conforming bid |
| `restatement_requested` | boolean | Required | True once a restatement request has been drafted for the buyer to send. Drafted, not sent |
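
Several of these fields constrain each other. A sketch of a consistency check,
with `bid_errors` as a hypothetical name and the bid held as a plain dict. It
assumes an empty `clause_exceptions` is valid under `not_stated`, as in the
worked example.

```python
def bid_errors(bid: dict) -> list:
    """Return the cross-field rules this bid breaks. Hypothetical helper."""
    errors = []
    acceptance = bid["quality_clause_acceptance"]
    excepted = bid["clause_exceptions"]
    if acceptance == "accepted_with_exceptions" and not excepted:
        errors.append("accepted_with_exceptions lists no clause")
    if acceptance == "accepted_all" and excepted:
        errors.append("accepted_all lists an excepted clause")
    # Assumption: not_stated with an empty list is valid, so it is not checked.

    # A bid is conforming exactly when nothing mandated is missing.
    conforming = bid["conformance"] == "conforming"
    if conforming != (len(bid["fields_missing"]) == 0):
        errors.append("conformance disagrees with fields_missing")

    # A zero tooling price needs the supplier's own words behind it.
    if bid.get("tooling_price") == 0 and not bid.get("tooling_note"):
        errors.append("tooling_price is 0 with no tooling_note")
    return errors
```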

**`fields_missing` is the reason this contract exists.** A buyer reading three
bids sees three prices; what they cannot see is that one of them never stated
a lead time, a minimum order or whether it accepts the right of access. The
list is computed at ingest by checking every mandated field, not by noticing
what stands out.
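
A minimal sketch of that check. The field lists here are inferred from the
worked example's `fields_missing`, not copied from `bid-comparability.md`,
which defines the mandated format. The names `PER_BREAK`, `PER_BID` and
`compute_fields_missing` and the label wording are hypothetical.

```python
# Assumption: these lists stand in for the mandated response format.
PER_BREAK = [
    ("unit_price", "unit price"),
    ("lead_time_first_article", "lead time, first article"),
    ("lead_time_production", "lead time, production"),
]
PER_BID = [
    ("currency", "currency"),
    ("tooling_price", "tooling price, or a statement that none is needed"),
    ("moq", "minimum order quantity"),
    ("validity_until", "price validity"),
]


def compute_fields_missing(bid: dict) -> list:
    """Check every listed field in turn. Hypothetical helper."""
    missing = []
    for brk in bid["breaks"]:
        for key, label in PER_BREAK:
            # `is None`, not falsiness: only a null value counts as missing.
            if brk.get(key) is None:
                missing.append(f"{label} at {brk['quantity']}")
    for key, label in PER_BID:
        if bid.get(key) is None:
            missing.append(label)
    # Assumption: ownership is not needed when the supplier stated no tooling.
    if bid.get("tooling_price") != 0 and bid.get("tooling_ownership") is None:
        missing.append("tooling ownership")
    # Silence on the quality clauses is a gap, not an acceptance.
    if bid["quality_clause_acceptance"] == "not_stated":
        missing.append("quality clause acceptance")
    return missing
```

Testing `is None` keeps a stated `tooling_price: 0` off the list, where a
truthiness test would wrongly report it as missing.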

---

## The selection record

Written once per decision, when the buyer says which bid they chose, or that
they chose none, after the comparison has been on screen. Per
`../approval-gates.md`, *Supplier send and selection*.

| Field | Type | Behavior | Notes |
|---|---|---|---|
| `contract_version` | integer | Required | |
| `site` | string | Required | Rule 7 |
| `event_ref` | string | Required | |
| `decision` | enum | Required | `award`, `split_award`, `no_award`, `rebid` |
| `awarded` | list of objects | Required for `award` and `split_award` | Each: `bid_ref`, `supplier_id`, `supplier_name`, `breaks` (quantity, uom, unit_price, currency, as on the bid), `tooling_price`, `lead_time_production`, `validity_until`, `approval_status` |
| `recommended_bid_refs` | list of strings | Required | What the skill recommended, so a decision against it stays visible. Empty when the skill made no recommendation |
| `follows_recommendation` | boolean | Required | |
| `buyer_reason` | string or null | Optional | The buyer's words, verbatim. Never written for them |
| `decided_by` | string | **Required** | The name the buyer gave, as given. The skill asks for it rather than leaving it blank |
| `decided_at` | timestamp with zone | Required | When the buyer stated the decision in this conversation. If the buyer gives a date that disagrees with the session clock, record their date and mark the time not known |
| `compared_bid_refs` | list of strings | Required | Every bid on screen when the decision was made |
| `not_responded` | list of strings | Required | Suppliers with no bid at the time of the decision. Empty list when every supplier responded |
| `triggered_by` | object | Required | `{kind: quote, inquiry_ref, line_no, operation}`, `{kind: supplier_caused_flag, ncr_ref}` or `{kind: direct}` |
| `po_raised` | boolean | Required | Always `false` from this skill. A purchase order is raised by the buyer in the ERP (NetSuite or Infor M3) |

**A selection record is not a purchase order and not an award notice.**
Nothing is written to the ERP and nothing goes to the supplier. An award
notice and regret notes, if the buyer wants them, are drafts like every other
supplier email.
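
A sketch of the checks a selection record could pass before it is written.
`selection_errors` is a hypothetical name. An awarded bid must be one of
`compared_bid_refs`, because the buyer names a supplier on the comparison that
was on screen.

```python
DECISIONS = {"award", "split_award", "no_award", "rebid"}


def selection_errors(record: dict) -> list:
    """Return the rules this selection record breaks. Hypothetical helper."""
    errors = []
    decision = record["decision"]
    awarded = {a["bid_ref"] for a in record.get("awarded") or []}
    if decision not in DECISIONS:
        errors.append("unknown decision")
    if decision in ("award", "split_award") and not awarded:
        errors.append("awarded is required for this decision")
    # The buyer can only award a bid that was on screen.
    if not awarded <= set(record["compared_bid_refs"]):
        errors.append("awarded bid was not compared")
    # A blank name means the skill still has to ask for one.
    if not (record.get("decided_by") or "").strip():
        errors.append("decided_by is blank")
    if record["po_raised"] is not False:
        errors.append("po_raised must be false from this skill")
    return errors
```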

---

## Worked example

Black oxide for PN-4471-B Rev 2, sourced because the Example Hydraulics quote EH-RFQ-0912
needs it. Two of the three bids compared (the VEND-5133 bid is not shown), one of them
off-format, then the buyer's decision.

```yaml
contract_version: 1
site: Fairview
event_ref: SRC-2026-10-14-PN-4471-B-BO
bid_ref: SRC-2026-10-14-PN-4471-B-BO/VEND-5120/1
supersedes: null
supplier_id: VEND-5120
supplier_id_verbatim: "5120"
supplier_name: "Example Finishing"
approval_status: approved_single_source
received_at: 2026-10-22T09:14:00-04:00
received_via: pdf
source_ref: "bid_example-finishing_2026-10-22.txt, p1"
ingested_at: 2026-10-22T11:02:00-04:00
currency: USD
breaks:
  - quantity: 50
    uom: each
    unit_price: 3.10
    as_quoted: "50 pcs: $3.10 ea"
    lead_time_first_article: "5 working days from receipt of parts"
    lead_time_production: "5 working days from receipt of parts"
    source_ref: "bid_example-finishing_2026-10-22.txt, price table row 1"
  - quantity: 200
    uom: each
    unit_price: 2.20
    as_quoted: "200 pcs: $2.20 ea"
    lead_time_first_article: "5 working days from receipt of parts"
    lead_time_production: "5 working days from receipt of parts"
    source_ref: "bid_example-finishing_2026-10-22.txt, price table row 2"
tooling_price: 0
tooling_in_unit_price: false
tooling_ownership: null
tooling_note: "No tooling or racking charge."
moq: 50
moq_uom: each
validity_until: 2026-12-21
freight_basis: "FOB our dock, Example Manufacturing to deliver and collect"
quality_clause_acceptance: accepted_with_exceptions
clause_exceptions:
  - "Right of access: 48 hours' notice required for customer audits."
exceptions: []
conformance: conforming
fields_missing: []
restatement_requested: false
---
contract_version: 1
site: Fairview
event_ref: SRC-2026-10-14-PN-4471-B-BO
bid_ref: SRC-2026-10-14-PN-4471-B-BO/VEND-5141/1
supersedes: null
supplier_id: VEND-5141
supplier_id_verbatim: "5141"
supplier_name: "Example Metalworks"
approval_status: not_confirmed_approved
received_at: 2026-10-24T16:40:00-04:00
received_via: email
source_ref: "email 'RE: RFQ black oxide PN-4471-B', 2026-10-24"
ingested_at: 2026-10-25T08:30:00-04:00
currency: null
breaks:
  - quantity: 50
    uom: each
    unit_price: null
    as_quoted: "$240 per lot of up to 100 pcs"
    lead_time_first_article: null
    lead_time_production: null
    source_ref: "email body, para 1"
  - quantity: 200
    uom: each
    unit_price: null
    as_quoted: "$410 for 200"
    lead_time_first_article: null
    lead_time_production: null
    source_ref: "email body, para 1"
tooling_price: null
tooling_in_unit_price: null
tooling_ownership: null
tooling_note: null
moq: null
moq_uom: each
validity_until: null
freight_basis: null
quality_clause_acceptance: not_stated
clause_exceptions: []
exceptions: ["Certs available on request."]
conformance: off_format
fields_missing:
  - "unit price at 50 (quoted per lot)"
  - "unit price at 200 (quoted per lot)"
  - "currency"
  - "lead time, first article, from a named event ('about a week')"
  - "lead time, production, from a named event"
  - "tooling price, or a statement that none is needed"
  - "tooling ownership"
  - "minimum order quantity"
  - "price validity"
  - "quality clause acceptance"
restatement_requested: true
---
# the selection record
contract_version: 1
site: Fairview
event_ref: SRC-2026-10-14-PN-4471-B-BO
decision: award
awarded:
  - bid_ref: SRC-2026-10-14-PN-4471-B-BO/VEND-5120/1
    supplier_id: VEND-5120
    supplier_name: "Example Finishing"
    breaks:
      - { quantity: 50, uom: each, unit_price: 3.10, currency: USD }
      - { quantity: 200, uom: each, unit_price: 2.20, currency: USD }
    tooling_price: 0
    lead_time_production: "5 working days from receipt of parts"
    validity_until: 2026-12-21
    approval_status: approved_single_source
recommended_bid_refs: [SRC-2026-10-14-PN-4471-B-BO/VEND-5120/1]
follows_recommendation: true
buyer_reason: "Approved source, no tooling, fits the Example Hydraulics date."
decided_by: "Dana Whitfield"
decided_at: 2026-10-27T10:05:00-04:00
compared_bid_refs:
  - SRC-2026-10-14-PN-4471-B-BO/VEND-5120/1
  - SRC-2026-10-14-PN-4471-B-BO/VEND-5133/1
  - SRC-2026-10-14-PN-4471-B-BO/VEND-5141/1
not_responded: []
triggered_by: { kind: quote, inquiry_ref: EH-RFQ-0912, line_no: 1, operation: "black oxide (OUTSIDE-FINISH)" }
po_raised: false
```

Note the Example Metalworks bid: `unit_price: null` at both breaks, with the lot prices
kept verbatim in `as_quoted`. Dividing $410 by 200 is the buyer-side
normalisation the mandated format exists to avoid. The comparison may show
that division, labelled *derived from a lot price, not quoted*, but it never
ranks on it.
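
The arithmetic shows why. A small sketch, with `derived_display` as a
hypothetical name and two-decimal rounding as an assumption, that returns the
division as labelled text rather than a number:

```python
from decimal import Decimal


def derived_display(lot_price: str, quantity: int) -> str:
    """Show a lot price per unit as labelled text. Hypothetical helper."""
    # Assumption: two decimal places is enough for display.
    per_unit = (Decimal(lot_price) / quantity).quantize(Decimal("0.01"))
    # A labelled string, so it is not mistaken for a quoted unit_price.
    return f"{per_unit} (derived from a lot price, not quoted)"


print(derived_display("410", 200))  # 2.05 (derived from a lot price, not quoted)
print(derived_display("240", 50))   # 4.80 (derived from a lot price, not quoted)
print(derived_display("240", 100))  # 2.40 (derived from a lot price, not quoted)
```

The derived 2.05 would undercut the quoted 2.20 at 200, in a currency the bid
never stated. The $240 lot gives 4.80 or 2.40 depending on which quantity the
reader divides by, and neither figure is one the supplier wrote.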

---

## Missing behavior

### For the comparison (`supplier-quote-request`, step 12)

| Situation | What it does |
|---|---|
| `breaks[].unit_price` null | The cell reads *not quoted per unit* with `as_quoted` beside it. Not ranked at that break. Never 0 |
| `currency` null, or two currencies across bids | No conversion. Each bid stays in its stated currency, and bids in different or unstated currencies are not ranked against each other |
| `tooling_in_unit_price` true | Shown, and the bid is flagged: its piece price is not comparable to a bid with tooling separate |
| `moq` above a break's quantity | Flagged on that break: the price does not buy that quantity |
| `quality_clause_acceptance: not_stated` | Shown as *not stated*, never as accepted. A recommendation that relies on it says so |
| `validity_until` before today | Flagged expired; the bid is shown and not recommended until restated |
| `approval_status: not_confirmed_approved` | Shown, and any recommendation of it names the requalification it needs first |
| `conformance: off_format` | Listed with its `fields_missing`, and the restatement request is drafted |
| A supplier with no bid | Its row reads *no response*, with the due date and days past it. Never "declined", never dropped |
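
The per-bid rows of this table can be sketched for a single break as follows.
`compare_break` and the flag wording are hypothetical. It assumes
`validity_until` is already a `date` and that `moq` and the break share a unit.
Ranking, restatement drafts and *no response* rows are left out.

```python
from collections import defaultdict
from datetime import date


def compare_break(bids: list, quantity: int, today: date):
    """Return (priced by currency, unranked, flags). Hypothetical helper."""
    priced, unranked, flags = defaultdict(list), {}, defaultdict(list)
    for bid in bids:
        ref = bid["bid_ref"]
        # Every bid carries one entry per break asked for, priced or not.
        brk = next(b for b in bid["breaks"] if b["quantity"] == quantity)

        if bid["tooling_in_unit_price"] is True:
            flags[ref].append("tooling in piece price")
        # Assumption: moq and the break use the same unit of measure.
        if bid["moq"] is not None and bid["moq"] > quantity:
            flags[ref].append("moq above break")
        if bid["validity_until"] is not None and bid["validity_until"] < today:
            flags[ref].append("expired")
        if bid["quality_clause_acceptance"] == "not_stated":
            flags[ref].append("quality clauses not stated")
        if bid["approval_status"] == "not_confirmed_approved":
            flags[ref].append("needs requalification")

        if brk["unit_price"] is None:
            unranked[ref] = f"not quoted per unit: {brk['as_quoted']}"
        elif bid["currency"] is None:
            unranked[ref] = "currency not stated"
        else:
            # One list per currency: no conversion, no cross-currency ranking.
            priced[bid["currency"]].append((brk["unit_price"], ref))

    return dict(priced), unranked, dict(flags)
```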

### For `quote-build` (the outside-processing line)

| Situation | What it does |
|---|---|
| A selection record with `decision: award` and this line's operation | Price the outside-processing line from the awarded break, citing supplier, `bid_ref`, `received_at`, `decided_by` and `decided_at`. Its production lead time goes to the date check |
| A bid with no selection record | Cited as *a supplier quote, not awarded*, with its date. Not labelled sourced |
| The quote's quantity matches no awarded break | Name the gap. No interpolation between breaks; ask the estimator which break applies |
| `moq` above the quote's quantity | Flag it on the line: the price does not buy that quantity |
| `validity_until` before the quote's date | Flag the price as expired on the internal sheet |
| `decision` is `no_award` or `rebid` | No sourced line. The outside-processing line stays as it would have been without this event, and says the event is open |
| `contract_version` is older | Read the fields it knows; treat the rest as absent, per the README |
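
A minimal sketch of how `quote-build` might apply these rows to one line.
`price_outside_line`, its return shape and the note wording are hypothetical.
It reads the one awarded entry, as in the worked example, reads `moq` and
`received_at` from the bid because `awarded` does not carry them, and leaves
`split_award` out because the table does not cover it.

```python
from datetime import date
from typing import Optional


def price_outside_line(
    selection: Optional[dict], bids_by_ref: dict, operation: str,
    quantity: int, quote_date: date,
) -> dict:
    """Price one outside-processing line, or say why not. Hypothetical helper."""
    if selection is None or selection["triggered_by"].get("operation") != operation:
        # Any bid on hand may be cited, but it is not labelled sourced.
        return {"sourced": False, "note": "a supplier quote, not awarded"}
    if selection["decision"] in ("no_award", "rebid"):
        return {"sourced": False, "note": "sourcing event is open"}
    if selection["decision"] != "award":
        raise NotImplementedError("split_award is not covered by this sketch")

    award = selection["awarded"][0]  # One entry, as in the worked example
    # Exact match only: no interpolation between breaks.
    brk = next((b for b in award["breaks"] if b["quantity"] == quantity), None)
    if brk is None or brk["unit_price"] is None:
        return {"sourced": False,
                "note": f"no awarded price at {quantity}: ask the estimator"}

    bid = bids_by_ref[award["bid_ref"]]
    flags = []
    if bid["moq"] is not None and bid["moq"] > quantity:
        flags.append("moq above quote quantity")
    if award["validity_until"] is not None and award["validity_until"] < quote_date:
        flags.append("price expired")
    return {
        "sourced": True,
        "unit_price": brk["unit_price"],
        "currency": brk["currency"],
        "lead_time_production": award["lead_time_production"],
        "flags": flags,
        "cites": [award["supplier_name"], award["bid_ref"], bid["received_at"],
                  selection["decided_by"], selection["decided_at"]],
    }
```

With the worked example's breaks, a quote for 200 prices at 2.20, while a quote
for 120 returns the gap rather than a figure between 3.10 and 2.20.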
