# Contract: the supplier-caused flag

**Emitted by** `root-cause-capa`
**Consumed by** `supplier-quote-request`
**Chain** 5, supplier-caused escape to alternate source
**Contract version** 2

Rules that govern every contract are in [README.md](README.md).

---

## Why this one is different

This is **the only cross-area handoff in the plugin**, so its schema is
defined explicitly. It is also the plugin's proof point for working across
areas: a quality finding automatically starts a sourcing action. That almost
never happens today, because quality and purchasing live in different systems
and different departments.

That is also what makes it the most consequential payload here. **A
supplier-caused determination is a commercially significant claim.** It says a
vendor caused a defect, and it starts a search for an alternate source. Chain 5
gates on a human owner before this flag is acted on, and that approval is part of
the payload rather than an assumption the consumer makes.

---

## Fields

### The determination

| Field | Type | Behavior | Notes |
|---|---|---|---|
| `contract_version` | integer | Required | |
| `site` | string | Required | Rule 7 |
| `determination` | enum | Required | `supplier_caused`, `supplier_contributing`, `not_supplier_caused` |
| `confidence` | enum | Required | `high`, `medium`, `low` |
| `is_leading_candidate` | boolean | Required | Whether this was the top-ranked causal chain or a lower one |
| `competing_candidates` | list of strings | **Required** | The other candidate causes and their standing. See below |
| `ncr_ref` | string | Required | The originating NCR |
| `capa_ref` | string or null | Degrades | The 8D, where drafted |

### What was supplied, and by whom

| Field | Type | Behavior | Notes |
|---|---|---|---|
| `part_number` / `part_number_verbatim` | string | Required | Rule 3 |
| `part_revision` | string or null | **Required for sourcing** | See below |
| `lot_number` / `lot_number_verbatim` | string or null | Degrades | The implicated material lot |
| `supplier_id` / `supplier_id_verbatim` | string | Required | Rule 3 |
| `supplier_name` | string | Required | |
| `purchase_order` | string or null | Degrades | The PO the lot arrived on |
| `received_at` | timestamp with zone or null | Optional | Rule 4 |
| `qty_affected` | number | Degrades | Paired with `uom`, rule 5 |
| `uom` | string | Required with `qty_affected` | |

### Evidence

| Field | Type | Behavior | Notes |
|---|---|---|---|
| `evidence_for` | list of strings | Required | Each citing its source, rule 6 |
| `evidence_against` | list of strings | **Required** | May be empty, but the field is present. See below |
| `lot_clustering_observed` | boolean or null | Degrades | Whether failures clustered by material lot |
| `recurrence` | enum | Degrades | `first_occurrence`, `recurrence_prior_capa_held`, `recurrence_prior_capa_failed`, `no_searchable_history` |
| `escape_occurred` | boolean | Required | Whether nonconforming parts reached a customer |

### Chain 5 instrumentation — three timestamps, not two

| Field | Type | Behavior | Notes |
|---|---|---|---|
| `escape_detected_at` | timestamp with zone or null | **Required when `escape_occurred`** | Carried forward from `ncr.md`, where `ncr-writeup` stamped it. Opens the window |
| `determination_made_at` | timestamp with zone | **Required** | Stamped by `root-cause-capa` when this flag is raised. **The middle stamp** |

**The third stamp is deliberately not on this contract.** `rfq_issued_at`
belongs to `supplier-quote-request`, which *consumes* this flag. A consumer
cannot write back into a payload it received without reversing the direction
of flow this contract is built on, so it records that stamp in its own
sourcing record and closes the window there.

So this contract carries the two stamps that exist **at the moment it is
emitted**, and the consumer adds the third at the moment it acts. That is the
only arrangement where each stamp is written by the skill that actually owns
the event.
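
A minimal sketch of that ownership split, assuming Python dataclasses. The
class names, `close_window`, and the choice to copy the two inbound stamps into
the sourcing record are hypothetical; only the field names come from this
contract.

```python
from dataclasses import dataclass
from datetime import datetime
from typing import Optional


@dataclass(frozen=True)  # frozen: the consumer cannot write back into it
class FlagStamps:
    """Hypothetical view of the stamps the flag carries when it is emitted."""
    ncr_ref: str
    escape_detected_at: Optional[datetime]  # stamped by ncr-writeup
    determination_made_at: datetime  # stamped by root-cause-capa


@dataclass(frozen=True)
class SourcingRecord:
    """Hypothetical record owned by supplier-quote-request."""
    ncr_ref: str
    escape_detected_at: Optional[datetime]
    determination_made_at: datetime
    rfq_issued_at: datetime  # the only stamp the consumer originates


def close_window(flag: FlagStamps, rfq_issued_at: datetime) -> SourcingRecord:
    """Build the consumer's own record, leaving the received flag untouched."""
    # Assumption: the inbound stamps are copied so all three sit in one record.
    return SourcingRecord(
        ncr_ref=flag.ncr_ref,
        escape_detected_at=flag.escape_detected_at,
        determination_made_at=flag.determination_made_at,
        rfq_issued_at=rfq_issued_at,
    )
```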

Chain 5's headline metric is *time from escape to alternate-source RFQ issued*,
and it is owned in **two consecutive segments** rather than by one skill:

| Segment | Window | Owner |
|---|---|---|
| Detection and investigation | `escape_detected_at` → `determination_made_at` | `ncr-writeup` (detection, containment) and `root-cause-capa` (investigation) |
| The sourcing handoff | `determination_made_at` → `rfq_issued_at` | `supplier-quote-request` |

**`determination_made_at` is the field most likely to be dropped and the one
that cannot be recovered.** The other two stamps bracket the window and are
obvious; the middle one separates investigation time from handoff time. Without
it the two segments collapse into a single number, and the second segment (the
dead time this chain actually eliminates) disappears behind an investigation
that can legitimately take weeks.

Segmenting the metric is deliberate, not an accounting nicety. If the plugin
cuts the handoff from two weeks to two days, that has to show up **while the
investigation still takes a week.** One blended figure would hide which half
moved.
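
The two segments can be computed roughly as follows. This is a sketch:
`chain5_segments` is a hypothetical helper, returning `None` for the first
segment when no escape occurred is an assumption, and the durations are the
illustrative ones from the paragraph above, not measurements.

```python
from datetime import datetime, timedelta
from typing import Optional


def chain5_segments(
    escape_detected_at: Optional[datetime],
    determination_made_at: datetime,
    rfq_issued_at: datetime,
) -> dict:
    """Hypothetical helper: split the Chain 5 window at the middle stamp."""
    # Assumption: with no escape, there is no first segment to report.
    investigation = (
        None
        if escape_detected_at is None
        else determination_made_at - escape_detected_at
    )
    return {
        "investigation": investigation,
        "handoff": rfq_issued_at - determination_made_at,
    }


escape = datetime.fromisoformat("2026-09-07T14:05:00-04:00")
determined = escape + timedelta(days=7)  # illustrative one-week investigation

# Same investigation, handoff cut from two weeks to two days.
before = chain5_segments(escape, determined, determined + timedelta(days=14))
after = chain5_segments(escape, determined, determined + timedelta(days=2))
```

The blended total falls from 21 days to 9, but only the segmented view shows
that all 12 days came out of the handoff.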

### Approval — rule 8

| Field | Type | Behavior | Notes |
|---|---|---|---|
| `approved_by` | string or null | **Required to act** | The human owner who confirmed the determination |
| `approved_at` | timestamp with zone or null | Required to act | |
| `approval_state` | enum | Required | `draft`, `approved`, `rejected` |
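
Several fields in these tables are required only in combination with another
field. A minimal sketch of those conditional checks, assuming the payload is a
dict whose timestamps are already parsed into `datetime` values.
`conditional_errors` and its messages are hypothetical, and the unconditionally
required fields are left out.

```python
from datetime import datetime

TIMESTAMP_FIELDS = (
    "received_at",
    "escape_detected_at",
    "determination_made_at",
    "approved_at",
)


def conditional_errors(flag: dict) -> list:
    """Hypothetical check of the fields whose requirement depends on another."""
    errors = []
    if flag.get("qty_affected") is not None and not flag.get("uom"):
        errors.append("uom is required with qty_affected")
    if flag.get("escape_occurred") and flag.get("escape_detected_at") is None:
        errors.append("escape_detected_at is required when escape_occurred")
    # Assumption: "required to act" is enforced once the state is approved.
    if flag.get("approval_state") == "approved":
        for name in ("approved_by", "approved_at"):
            if flag.get(name) is None:
                errors.append(f"{name} is required to act")
    for name in TIMESTAMP_FIELDS:
        value = flag.get(name)
        # A naive datetime has no UTC offset, so it carries no zone.
        if value is not None and value.utcoffset() is None:
            errors.append(f"{name} has no zone")
    return errors


# A quantity with no unit and a timestamp with no zone: two errors.
errors = conditional_errors(
    {"qty_affected": 480, "determination_made_at": datetime(2026, 9, 9, 11, 20)}
)
```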

---

## Four fields that carry real weight

**`evidence_against` is required even when empty.** `root-cause-capa` produces
ranked candidate causal chains with supporting *and contradicting* evidence,
never a single unqualified verdict. If only the supporting evidence crossed the
boundary, a ranked hypothesis would reach the consumer looking like a confident
claim, which is how a supplier gets accused on half the picture.

**`competing_candidates` is required for the same reason.** A determination that
was the leading candidate among three near-equals is a different claim from one
that was clearly ahead. The buyer opening a sourcing action deserves to know
which.
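
One way the producer might carry the ranking across the boundary, sketched
under assumptions: `CausalChain`, `ranking_fields`, and the string layout of
each competing candidate are hypothetical, and the list is assumed to be
sorted best first.

```python
from dataclasses import dataclass, field


@dataclass
class CausalChain:
    """Hypothetical shape of one ranked candidate cause."""
    summary: str
    standing: str
    evidence_for: list = field(default_factory=list)
    evidence_against: list = field(default_factory=list)


def ranking_fields(ranked: list, supplier_index: int) -> dict:
    """Emit the flag fields that preserve the ranking (best chain first)."""
    chosen = ranked[supplier_index]
    return {
        "is_leading_candidate": supplier_index == 0,
        # Every other chain travels with its rank and standing.
        # Assumption: this string layout is illustrative only.
        "competing_candidates": [
            f"{chain.summary}, ranked {position + 1}. {chain.standing}"
            for position, chain in enumerate(ranked)
            if position != supplier_index
        ],
        "evidence_for": list(chosen.evidence_for),
        # Always emitted, even when the list is empty.
        "evidence_against": list(chosen.evidence_against),
    }
```

Building all four fields in one place makes it harder to emit the supporting
half without the contradicting half.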

**`part_revision` is required for sourcing even though it is nullable
elsewhere.** `supplier-quote-request` **hard stops** on a revision mismatch
between the document library and the ERP item master, because sending a supplier
the wrong revision is the classic and expensive error that skill exists to
prevent. A flag arriving with no revision cannot clear that check, so it blocks
rather than degrading.
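
A minimal sketch of that check. `revision_stop_reason` is hypothetical, the
library and ERP revisions are assumed to have been looked up already, and exact
string comparison is an assumption.

```python
from typing import Optional


def revision_stop_reason(
    flag_revision: Optional[str],
    library_revision: str,
    erp_revision: str,
) -> Optional[str]:
    """Hypothetical check: return why sourcing stops, or None if it clears."""
    if not flag_revision:
        return "flag carries no part_revision"
    # Assumption: revisions are compared exactly, with no normalization.
    if library_revision != erp_revision:
        return f"library has {library_revision}, ERP has {erp_revision}"
    if flag_revision != erp_revision:
        return f"flag has {flag_revision}, ERP has {erp_revision}"
    return None
```

There is no fallback branch that fills a missing revision from the ERP, since
that would turn a block into a guess.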

**`approval_state` gates the whole payload.** A `draft` flag is a finding to
review. Only an `approved` flag starts a sourcing action, and the consumer must
never infer approval from the flag's existence.

---

## Worked example

An approved determination, leading candidate but not uncontested:

```yaml
contract_version: 2
site: Fairview

determination: supplier_caused
confidence: medium
is_leading_candidate: true
competing_candidates:
  - "Tool wear on cell B, ranked second. Supported by the tool-change interval; contradicted by the same tooling running 4402 in spec that week."
  - "Operator print revision, ranked third. No evidence of uncontrolled prints in circulation."
ncr_ref: NCR-2026-0418
capa_ref: 8D-2026-0418

part_number: PN-4471-B
part_number_verbatim: PN-4471-B
part_revision: "B"
lot_number: LOT-77219
lot_number_verbatim: "77219"
supplier_id: VEND-3310
supplier_id_verbatim: "3310"
supplier_name: "Example Steel"
purchase_order: PO-8841
received_at: 2026-08-19T00:00:00-04:00
qty_affected: 480
uom: each

evidence_for:
  - "Material cert on LOT-77219 reports hardness 232 HB against a 187-217 HB requirement (cert-77219.pdf, p2)."
  - "All 14 out-of-tolerance parts trace to LOT-77219; none to LOT-77188 run on the same cell (inspection-20260901.xlsx)."
evidence_against:
  - "Spindle load telemetry rose across the run on both lots, which a material-only cause does not explain (historian-20260901.csv)."
lot_clustering_observed: true
recurrence: recurrence_prior_capa_failed
escape_occurred: true
escape_detected_at: 2026-09-07T14:05:00-04:00
determination_made_at: 2026-09-09T11:20:00-04:00

approved_by: "Priya Raman, Quality Manager"
approved_at: 2026-09-08T11:40:00-04:00
approval_state: approved
```

Note `recurrence: recurrence_prior_capa_failed` and `escape_occurred: true`. A
recurrence after a closed CAPA is a materially more serious finding than a first
occurrence, and an escape means a customer already has nonconforming parts. Both
raise the urgency with which the consumer acts.

---

## Consumer behavior on missing or weak input

| Situation | What `supplier-quote-request` does |
|---|---|
| `approval_state` is not `approved` | **Blocks.** Report the flag as an unapproved finding and name who needs to own it |
| `part_revision` absent | **Blocks.** The revision check cannot clear |
| `supplier_id` absent | Blocks. There is no determination without a named supplier |
| `evidence_against` absent as a field | Blocks. Its absence means the producer did not follow its own ranking discipline |
| `evidence_against` present and empty | Degrades. Proceed, and state that no contradicting evidence was found |
| `recurrence` is `no_searchable_history` | Degrades. State that history could not be searched. **Never read as a first occurrence** |
| `confidence` is `low`, or `is_leading_candidate` is false | Degrades. Proceed as an exploratory alternate-source search and label it as such, not as a response to an established supplier failure |
| `lot_number` absent | Degrades. Widen the scope and say why it had to widen. Never narrow it |
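
The table can be read as a two-pass triage: collect every block first, then
collect degradation notes. In this sketch `triage`, its return values, and the
message wording are hypothetical, and treating a null value as absent is an
assumption. It covers only the rows in the table.

```python
def triage(flag: dict) -> tuple:
    """Hypothetical triage: return (action, reasons) for a received flag."""
    blocks = []
    if flag.get("approval_state") != "approved":
        blocks.append("unapproved finding; name who needs to own it")
    # Assumption: a null value counts as absent.
    if not flag.get("part_revision"):
        blocks.append("revision check cannot clear")
    if not flag.get("supplier_id"):
        blocks.append("no named supplier")
    # Compared with None, not truthiness: an empty list is present and valid.
    if flag.get("evidence_against") is None:
        blocks.append("evidence_against is absent")
    if blocks:
        return "block", blocks

    notes = []
    if not flag["evidence_against"]:
        notes.append("no contradicting evidence was found")
    if flag.get("recurrence") == "no_searchable_history":
        notes.append("history could not be searched")
    if flag.get("confidence") == "low" or flag.get("is_leading_candidate") is False:
        notes.append("exploratory alternate-source search")
    if not flag.get("lot_number"):
        notes.append("scope widened: no lot number")
    return ("degrade" if notes else "proceed"), notes
```

Collecting all blocks before returning lets the owner fix them in one pass
instead of discovering them one at a time.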

## What the consumer does on receipt

Chain 5's closing step, in order:

1. **Check the gate.** No `approved` state, no outbound package.
2. **Verify the revision** against the ERP item master. Mismatch is a hard stop.
3. **Flag single-source risk.** If this part has exactly one qualified supplier
   and that supplier is the one implicated, that is the finding, and it is
   usually more urgent than the sourcing package itself.
4. **Note requalification lead time.** An alternate supplier cannot ship until
   it is qualified, which is why starting the search early is the value.
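
The steps above can be sketched as follows. `on_receipt`, its result keys, and
the three lookup parameters (`erp_revision`, `qualified_suppliers`,
`requal_lead_days`) are hypothetical stand-ins for data the consumer would
fetch from its own systems.

```python
from typing import Optional


def on_receipt(
    flag: dict,
    erp_revision: str,  # hypothetical: from the ERP item master
    qualified_suppliers: set,  # hypothetical: supplier ids qualified for the part
    requal_lead_days: Optional[int],  # hypothetical: None when unknown
) -> dict:
    """Hypothetical walk through the four closing steps, in order."""
    # Step 1: the gate comes before anything else.
    if flag.get("approval_state") != "approved":
        return {"stopped_at": "gate"}
    # Step 2: a missing revision also fails this comparison.
    if flag.get("part_revision") != erp_revision:
        return {"stopped_at": "revision"}
    return {
        "stopped_at": None,
        # Step 3: exactly one qualified supplier, and it is the implicated one.
        "single_source_risk": qualified_suppliers == {flag["supplier_id"]},
        # Step 4: reported as given, never defaulted to zero.
        "requal_lead_days": requal_lead_days,
    }
```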
