# Contract: the variant manifest

**Emitted by** `design-space-explore`
**Consumed by** `trade-study-report`
**Chain** none. This is the same producer-consumer relationship
`breakdown-diagnosis` has with `daily-production-report` in Chain 4
**Contract version** 4

Rules that govern every contract are in [README.md](README.md).

---

## The constraint that shapes this contract

`trade-study-report` is document-only and consumes a variant manifest, and
**a person can fill one in by hand** if no CAD backend is
available at all.

That is a real design requirement, not a footnote. It means:

- **The manifest must be hand-authorable.** It is a flat table a mechanical
  engineer can fill in using a spreadsheet, not a CAD-internal dump.
- **Every CAD-specific field must be optional.** A hand-filled manifest has no
  document IDs, no regeneration status and no backend.
- **The consumer must not require anything only a CAD tool could produce.**

So the required core is small and the CAD fields sit around it.
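
As a minimal sketch of what hand-authorable means in practice, the code below
turns a spreadsheet export into variant rows with no CAD tool involved. The
`mass_kg` column, the IDs, the values and the `rows_from_sheet` helper are all
hypothetical, not part of the contract.

```python
import csv
import io

# Hypothetical spreadsheet export. The mass_kg column and all values are invented.
SHEET = """variant_id,wall_thickness,rib_count,mass_kg,source_ref
H-001,3.0,2,0.36,hand-calc/sheet-1
H-002,4.0,3,,hand-calc/sheet-2
"""


def rows_from_sheet(text, parameters):
    """Hypothetical helper: build hand-authored variant rows from CSV text."""
    rows = []
    for record in csv.DictReader(io.StringIO(text)):
        properties = {}
        # A blank cell means unmeasured, so the property is left out.
        if record["mass_kg"].strip():
            properties["mass"] = {"value": float(record["mass_kg"]), "uom": "kg"}
        rows.append({
            "variant_id": record["variant_id"],
            "parameter_values": {p: float(record[p]) for p in parameters},
            "status": "hand_authored",
            "status_detail": "Entered by hand from a spreadsheet",
            "properties": properties,
            "source_ref": record["source_ref"],
        })
    return rows


rows = rows_from_sheet(SHEET, ["wall_thickness", "rib_count"])
```

No row carries a `document_ref`, and none needs one.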

---

## Manifest header

| Field | Type | Behavior | Notes |
|---|---|---|---|
| `contract_version` | integer | Required | |
| `site` | string | Required | Which plant the study belongs to, rule 7. A hand-authored manifest still carries it |
| `study_ref` | string | Required | Ties the variants to a trade study |
| `base_model` | object or null | **Optional** | Null for a hand-authored manifest |
| `cad_backend` | enum or null | Optional | `fusion` or `none`. See the adapter note |
| `parameters_varied` | list of objects | Required | Each: name, unit, range, step or sampling strategy |
| `parametric_check` | object or null | Optional | See below |
| `generated_at` | timestamp with zone or null | Optional | Rule 4 |
| `variant_count_confirmed` | boolean | Required | Whether the engineer approved the count before generation |

When present, `base_model` carries `document_ref`, `name` and `version`. The
base model is **never modified**: variants are new documents or clearly named
configurations.
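
The header table can be sketched as a check, assuming the manifest has already
been parsed into a dict. The `header_problems` helper and its message wording
are hypothetical. Only the five required fields and the shape of `base_model`
are checked.

```python
REQUIRED_HEADER = {
    "contract_version": int,
    "site": str,
    "study_ref": str,
    "parameters_varied": list,
    "variant_count_confirmed": bool,
}
BASE_MODEL_FIELDS = ("document_ref", "name", "version")


def header_problems(manifest):
    """Hypothetical helper: list header fields that are missing or mistyped."""
    problems = []
    for field, expected in REQUIRED_HEADER.items():
        # Exact type match, because bool is a subclass of int in Python.
        if type(manifest.get(field)) is not expected:
            problems.append(f"{field}: expected {expected.__name__}")
    base_model = manifest.get("base_model")
    # Null or absent is valid: that is a hand-authored manifest.
    if base_model is not None:
        for field in BASE_MODEL_FIELDS:
            if field not in base_model:
                problems.append(f"base_model.{field}: missing")
    return problems


hand_authored = {
    "contract_version": 4,
    "site": "Fairview",
    "study_ref": "TS-2026-014",
    "parameters_varied": [],
    "variant_count_confirmed": True,
}
print(header_problems(hand_authored))  # prints []
```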

## Variant rows

One row per variant. This is the part that must survive being typed by hand.

| Field | Type | Behavior | Notes |
|---|---|---|---|
| `variant_id` | string | Required | Stable, and traceable to its parameter set |
| `parameter_values` | object | Required | One entry per parameter in `parameters_varied` |
| `status` | enum | Required | `generated`, `regeneration_failed`, `skipped`, `hand_authored`, or (from version 4) `reused_existing`: a variant document with the same name and parameter values already existed, from a partial batch or a re-run, and was measured rather than created again |
| `status_detail` | string or null | Required when not `generated` | Why it failed or was skipped |
| `document_ref` | string or null | Optional | Absent on a hand-authored row |
| `properties` | object | Degrades | Model-computed values. See below |
| `analysis_results` | object or null | **Optional** | See the handoff boundary |
| `source_ref` | string | Required | Rule 6. Where each row's values came from |
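
A minimal sketch of the row rules, with a hypothetical `row_problems` helper. It
assumes the literal reading of the table, in which every status other than
`generated` needs a non-empty `status_detail`.

```python
STATUSES = {
    "generated",
    "regeneration_failed",
    "skipped",
    "hand_authored",
    "reused_existing",
}


def row_problems(row, parameter_names, contract_version):
    """Hypothetical helper: list the ways one variant row breaks the table."""
    problems = []
    for field in ("variant_id", "source_ref"):
        if not row.get(field):
            problems.append(f"{field}: required")
    status = row.get("status")
    if status not in STATUSES:
        problems.append("status: unknown value")
    else:
        if status == "reused_existing" and contract_version < 4:
            problems.append("status: reused_existing needs version 4")
        # Assumption: "required when not generated" applies to all other statuses.
        if status != "generated" and not row.get("status_detail"):
            problems.append("status_detail: required")
    # Exactly one entry per parameter in parameters_varied.
    if set(row.get("parameter_values") or {}) != set(parameter_names):
        problems.append("parameter_values: does not match parameters_varied")
    return problems


row = {
    "variant_id": "V-001",
    "parameter_values": {"wall_thickness": 3.0, "rib_count": 2},
    "status": "generated",
    "status_detail": None,
    "source_ref": "design-space-explore/2026-09-08/TS-2026-014",
}
print(row_problems(row, ["wall_thickness", "rib_count"], 4))  # prints []
```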

### `properties`

Whatever the model could compute. Each value carries its unit, rule 5.

```yaml
properties:
  mass: { value: 0.412, uom: kg }
  volume: { value: 152.6, uom: cm3 }
  bounding_box: { x: 180, y: 96, z: 42, uom: mm }
```

**A property the model could not compute is absent, not zero.** A variant with
`mass: 0` reads as massless rather than unmeasured, and it would win a
lower-is-better weight criterion outright.
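
On the producer side the rule amounts to a filter. This sketch covers scalar
properties only and uses `None` in its input for a measurement that was not computed;
`build_properties` and the `UNITS` table are hypothetical.

```python
# Hypothetical unit table, using the units from the example above.
UNITS = {"mass": "kg", "volume": "cm3"}


def build_properties(measured):
    """Hypothetical helper: attach units and drop anything not computed."""
    return {
        name: {"value": value, "uom": UNITS[name]}
        for name, value in measured.items()
        # In this sketch, None marks a measurement the model could not compute.
        if value is not None
    }


print(build_properties({"mass": 0.412, "volume": None}))
# prints {'mass': {'value': 0.412, 'uom': 'kg'}}
```

The test is `is not None` rather than truthiness, so a value that really was
computed as zero still survives.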

---

## The handoff boundary

`design-space-explore` **does not run simulation.** It produces variants and the
manifest describing them. An analysis tool or a person then evaluates each
variant and returns results, which `trade-study-report` consumes.

That is why `analysis_results` is optional and why it lives on the variant row
rather than in a separate payload. The consumer must distinguish three states:

| State | Meaning | What `trade-study-report` does |
|---|---|---|
| `analysis_results` absent or null on every row | No analysis has been run | Produce the scored comparison and **clearly mark it judgment-based, not analysis-based** |
| Present on some rows | Partial analysis | Score what is analyzed, report the gap, **never impute a score** |
| Present on all rows | Complete | Score normally, citing each result to its source |
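
The three states can be sketched as one classification. The `analysis_state`
helper and its state names are hypothetical, and it assumes a null
`analysis_results` counts the same as an absent one.

```python
def analysis_state(rows):
    """Hypothetical helper: return (state, variant IDs lacking analysis)."""
    # Assumption: a null value and a missing key both mean "not analyzed".
    gap = [r["variant_id"] for r in rows if r.get("analysis_results") is None]
    if len(gap) == len(rows):
        return "judgment_based", gap
    if gap:
        # The gap is returned so it can be reported, never filled in.
        return "partial", gap
    return "complete", []


# Illustrative rows; the max_stress result is invented.
rows = [
    {"variant_id": "V-001", "analysis_results": {"max_stress": 88.0}},
    {"variant_id": "V-002", "analysis_results": None},
]
print(analysis_state(rows))  # prints ('partial', ['V-002'])
```

The sketch counts every row it is given, so a failed or skipped row shows up in
the gap unless the caller filters it out first.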

## `parametric_check`

The single biggest practical risk in `design-space-explore` is that a real
production model is not properly parametric, so the check must run **before**
generation, not after.

```yaml
parametric_check:
  ran: true
  driving_parameters: ["wall_thickness", "rib_count", "fillet_radius"]
  requested_not_driving: ["hole_pattern"]
  external_references_present: true
```

`requested_not_driving` is the field that matters. If the engineer wanted to vary
a parameter that is not actually a driving dimension in the model, those variants
could not be generated. The manifest has to name that parameter rather than
silently producing fewer rows.
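
The field lists the requested parameters that are not driving. A minimal sketch
that takes the driving parameters and the external-reference flag as inputs;
`build_parametric_check` is a hypothetical name.

```python
def build_parametric_check(requested, driving, has_external_refs):
    """Hypothetical helper: compare requested parameters with driving ones.

    driving and has_external_refs are the results of checking the base model.
    """
    driving_set = set(driving)
    return {
        "ran": True,
        "driving_parameters": list(driving),
        # Keeps the order in which the engineer requested the parameters.
        "requested_not_driving": [p for p in requested if p not in driving_set],
        "external_references_present": has_external_refs,
    }


check = build_parametric_check(
    requested=["wall_thickness", "rib_count", "hole_pattern"],
    driving=["wall_thickness", "rib_count", "fillet_radius"],
    has_external_refs=True,
)
print(check["requested_not_driving"])  # prints ['hole_pattern']
```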

## Regeneration failures are expected

Self-intersecting geometry and features that fail to rebuild at range extremes
are **normal**, not a bug, and they do not abort the batch. Each failure is a row
with `status: regeneration_failed` and a `status_detail`.

**A failed variant is never dropped from the manifest.** A dropped row is
indistinguishable from a variant nobody considered, and the trade study would
then report a design space narrower than the one actually explored.
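
A minimal sketch of a batch loop that honors both rules. `run_batch`,
`RegenerationError` and the `regenerate` callable are hypothetical stand-ins for
whatever the CAD adapter provides, not a Fusion API.

```python
class RegenerationError(Exception):
    """Hypothetical: raised when a variant fails to rebuild."""


def run_batch(plan, regenerate, source_ref):
    """Emit exactly one row per planned variant, whether or not it rebuilt."""
    rows = []
    for variant_id, values in plan.items():
        row = {
            "variant_id": variant_id,
            "parameter_values": values,
            "analysis_results": None,
            "source_ref": source_ref,
        }
        try:
            document_ref, properties = regenerate(variant_id, values)
        except RegenerationError as err:
            # The failure becomes a row and the loop moves on.
            row.update(status="regeneration_failed", status_detail=str(err),
                       document_ref=None, properties={})
        else:
            row.update(status="generated", status_detail=None,
                       document_ref=document_ref, properties=properties)
        rows.append(row)
    return rows


def fake_regenerate(variant_id, values):
    """Hypothetical backend that fails at the top of both ranges."""
    if values["wall_thickness"] >= 5.0 and values["rib_count"] >= 4:
        raise RegenerationError("Rib fillets self-intersect")
    return f"doc/{variant_id}", {}


plan = {
    "V-005": {"wall_thickness": 5.0, "rib_count": 4},
    "V-001": {"wall_thickness": 3.0, "rib_count": 2},
}
rows = run_batch(plan, fake_regenerate, "example-source")
```

Only the rebuild failure is caught, so an unrelated error in the producer still
surfaces instead of being recorded as a geometry problem.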

## Keep the adapter interface regardless

Fusion is the one implementation behind the interface today. `cad_backend` is
part of the contract even with one backend, so a CAD connector appearing later
drops in as a new enum value without a redesign.

**Version 3** (2026-10-13) removed the second CAD backend from the allowed
values; it was never wired up. Nothing else changed. A version 2 manifest
carrying that value is handled as the missing-behavior table below describes.
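
One way to read the field, sketched with a hypothetical `read_backend` helper.
The note wording and the `legacy-cad` value are invented for illustration;
`legacy-cad` is not the name of the removed backend.

```python
from enum import Enum


class CadBackend(Enum):
    # A new connector would be one more member here.
    FUSION = "fusion"
    NONE = "none"


def read_backend(value):
    """Hypothetical helper: return (backend or None, note or None)."""
    if value is None:
        return None, None
    try:
        return CadBackend(value), None
    except ValueError:
        # An unknown value degrades to a note instead of rejecting the manifest.
        return None, (f"Backend '{value}' is not supported, so its document "
                      "references cannot be reopened.")


backend, note = read_backend("legacy-cad")  # hypothetical older value
```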

---

## Worked example

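Six variants: four generated, one failed at a range extreme, one skipped because
its parameter was not driving. No analysis yet. Only two of the four generated
rows are shown; a real manifest lists all six variants.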

```yaml
contract_version: 4
site: Fairview
study_ref: TS-2026-014
base_model:
  document_ref: "fusion://Fairview/BracketUpper/v7"
  name: "Bracket, Upper, 4471"
  version: 7
cad_backend: fusion
parameters_varied:
  - { name: wall_thickness, unit: mm, range: [3.0, 5.0], step: 0.5 }
  - { name: rib_count, unit: count, range: [2, 4], step: 1 }
parametric_check:
  ran: true
  driving_parameters: ["wall_thickness", "rib_count", "fillet_radius"]
  requested_not_driving: ["hole_pattern"]
  external_references_present: false
generated_at: 2026-09-08T10:22:00-04:00
variant_count_confirmed: true

variants:
  - variant_id: V-001
    parameter_values: { wall_thickness: 3.0, rib_count: 2 }
    status: generated
    status_detail: null
    document_ref: "fusion://Fairview/BracketUpper-V001/v1"
    properties:
      mass: { value: 0.351, uom: kg }
      volume: { value: 130.0, uom: cm3 }
      bounding_box: { x: 180, y: 96, z: 42, uom: mm }
    analysis_results: null
    source_ref: "design-space-explore/2026-09-08/TS-2026-014"

  - variant_id: V-002
    parameter_values: { wall_thickness: 3.5, rib_count: 3 }
    status: generated
    status_detail: null
    document_ref: "fusion://Fairview/BracketUpper-V002/v1"
    properties:
      mass: { value: 0.418, uom: kg }
      volume: { value: 154.8, uom: cm3 }
      bounding_box: { x: 180, y: 96, z: 42, uom: mm }
    analysis_results: null
    source_ref: "design-space-explore/2026-09-08/TS-2026-014"

  - variant_id: V-005
    parameter_values: { wall_thickness: 5.0, rib_count: 4 }
    status: regeneration_failed
    status_detail: "Rib fillets self-intersect at 5.0 mm wall with 4 ribs; feature Fillet3 failed to rebuild."
    document_ref: null
    properties: {}
    analysis_results: null
    source_ref: "design-space-explore/2026-09-08/TS-2026-014"

  - variant_id: V-006
    parameter_values: { wall_thickness: 4.0, rib_count: 3 }
    status: skipped
    status_detail: "Requested hole_pattern variation is not a driving parameter in the base model; see parametric_check.requested_not_driving."
    document_ref: null
    properties: {}
    analysis_results: null
    source_ref: "design-space-explore/2026-09-08/TS-2026-014"
```

V-005 and V-006 stay in the manifest with empty `properties`. `trade-study-report`
must report them as unevaluated options. Treating their missing values as zero
would rank them best on any lower-is-better mass criterion.
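
The sketch below runs both readings over the four rows above, trimmed to the
fields it uses. `rank_by_mass` and its output keys are hypothetical.

```python
ROWS = [
    {"variant_id": "V-001", "status": "generated",
     "properties": {"mass": {"value": 0.351, "uom": "kg"}}},
    {"variant_id": "V-002", "status": "generated",
     "properties": {"mass": {"value": 0.418, "uom": "kg"}}},
    {"variant_id": "V-005", "status": "regeneration_failed", "properties": {}},
    {"variant_id": "V-006", "status": "skipped", "properties": {}},
]
UNEVALUATED = {"regeneration_failed", "skipped"}


def rank_by_mass(rows):
    """Hypothetical helper: rank lightest first, reporting what was left out."""
    candidates = [r for r in rows if r["status"] not in UNEVALUATED]
    measured = [r for r in candidates if "mass" in r["properties"]]
    measured.sort(key=lambda r: r["properties"]["mass"]["value"])
    return {
        "ranked": [r["variant_id"] for r in measured],
        "unscored": [r["variant_id"] for r in candidates
                     if "mass" not in r["properties"]],
        "unevaluated": [r["variant_id"] for r in rows
                        if r["status"] in UNEVALUATED],
    }


# The mistake: defaulting a missing mass to zero puts V-005 and V-006 first.
wrong = [r["variant_id"] for r in sorted(
    ROWS, key=lambda r: r["properties"].get("mass", {"value": 0})["value"])]
print(wrong)                         # prints ['V-005', 'V-006', 'V-001', 'V-002']
print(rank_by_mass(ROWS)["ranked"])  # prints ['V-001', 'V-002']
```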

---

## Missing behavior for the consumer

| Situation | What `trade-study-report` does |
|---|---|
| `analysis_results` absent or null throughout | Degrades. Score on judgment and **mark the study judgment-based** |
| `analysis_results` on some rows only | Degrades. Report the gap per option. **Never impute a score** |
| A `properties` value absent | Degrades. Report the option as unscored on that criterion. Never treat as zero |
| `status` is `reused_existing` | Score it like `generated`; its `document_ref` is the existing document. Say it was reused |
| `status` is `regeneration_failed` or `skipped` | Degrades. List as an unevaluated option, excluded from the ranking, and say it was excluded |
| `requested_not_driving` is non-empty | Degrades. State that part of the requested design space was not explored |
| `variant_count_confirmed` is false | Degrades. Note that the variant set was not confirmed with the engineer |
| `source_ref` absent on a row | Blocks that row. Every score must cite its source, so an unsourced property cannot be scored |
| `base_model` and `cad_backend` both null | Degrades silently. This is a valid hand-authored manifest and needs no comment |
| `cad_backend` holds a value other than `fusion` or `none` (an older manifest) | Degrades. Read the rows as given; say the backend named is not one this plugin supports, so its document references cannot be reopened |
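
A partial sketch of the table, covering the `status`, `requested_not_driving`,
`variant_count_confirmed` and `source_ref` rows. It shows the difference between
degrading (add a note, carry on) and blocking (the row cannot be scored). The
`triage` helper, the note wording and the sample manifest are hypothetical.

```python
def triage(manifest):
    """Hypothetical helper: return (scorable variant IDs, notes for the report)."""
    notes = []
    check = manifest.get("parametric_check") or {}
    not_driving = check.get("requested_not_driving")
    if not_driving:
        notes.append("Not explored: " + ", ".join(not_driving))
    if not manifest["variant_count_confirmed"]:
        notes.append("Variant set was not confirmed with the engineer")

    scorable = []
    for row in manifest["variants"]:
        variant_id, status = row["variant_id"], row["status"]
        if not row.get("source_ref"):
            # Blocks this row only; the rest of the study proceeds.
            notes.append(f"{variant_id}: blocked, no source_ref")
        elif status in ("regeneration_failed", "skipped"):
            notes.append(f"{variant_id}: unevaluated, excluded from the ranking")
        else:
            if status == "reused_existing":
                notes.append(f"{variant_id}: reused an existing document")
            scorable.append(variant_id)
    return scorable, notes


# Invented manifest, trimmed to the fields triage reads.
manifest = {
    "variant_count_confirmed": False,
    "parametric_check": {"requested_not_driving": ["hole_pattern"]},
    "variants": [
        {"variant_id": "A", "status": "reused_existing", "source_ref": "s1"},
        {"variant_id": "B", "status": "generated"},
        {"variant_id": "C", "status": "skipped", "source_ref": "s1"},
    ],
}
scorable, notes = triage(manifest)
print(scorable)  # prints ['A']
```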

## What the consumer adds

The manifest carries variants and their measured properties. It does **not** carry
criteria, weights or scores. Those belong to the trade study matrix that
`trade-study-report` loads separately, along with:

- **Criterion direction**, set per criterion, since some are lower-is-better (mass,
  cost) and some higher-is-better. Getting this wrong silently inverts the result.
- **Constraint compliance**, checked separately from scoring. An option violating
  a hard requirement is **disqualified, not low-scoring**. Mixing the two is a
  common error.
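
The contract does not prescribe a scoring method, so this sketch uses a
ratio-normalized weighted sum, `trade-study-report`'s default for a measured
criterion, purely to show both points. The helpers,
criteria, weights, constraint and values are all hypothetical, and every
eligible option is assumed to have a value for every criterion.

```python
def normalize(values, direction):
    """Ratio normalization: the best value scores 1.0 and proportions survive."""
    if direction not in ("lower", "higher"):
        raise ValueError(f"unknown direction: {direction}")
    if direction == "lower":
        best = min(values.values())
        return {key: best / v for key, v in values.items()}
    best = max(values.values())
    return {key: v / best for key, v in values.items()}


def score(options, criteria, constraints):
    """Hypothetical helper: disqualify first, then score what remains."""
    disqualified = {}
    for key, option in options.items():
        violated = [name for name, ok in constraints.items() if not ok(option)]
        if violated:
            disqualified[key] = violated
    eligible = {k: o for k, o in options.items() if k not in disqualified}
    totals = dict.fromkeys(eligible, 0.0)
    if eligible:
        for name, (weight, direction) in criteria.items():
            scaled = normalize({k: o[name] for k, o in eligible.items()}, direction)
            for key in eligible:
                totals[key] += weight * scaled[key]
    return totals, disqualified


# Invented data: A is the lightest option but breaks a hard requirement.
options = {
    "A": {"mass": 0.30, "stiffness": 80},
    "B": {"mass": 0.35, "stiffness": 120},
    "C": {"mass": 0.40, "stiffness": 150},
}
criteria = {"mass": (0.7, "lower"), "stiffness": (0.3, "higher")}
constraints = {"min_stiffness": lambda o: o["stiffness"] >= 100}
totals, disqualified = score(options, criteria, constraints)
print(disqualified)  # prints {'A': ['min_stiffness']}
```

Option A gets no score at all, and it does not set the best value that B and C
are measured against. Flipping `mass` to `"higher"` would hand the win from B to C
without raising any error.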
