# The ERP connector: Oracle NetSuite or Infor M3

**Shared across the plugin.** Wherever a skill says *the ERP*, it means
whichever of these two is live for the plant: **Oracle NetSuite** or **Infor
M3**. A plant runs one. The profile's `### Systems` line names it
(`../skills/onboarding/reference/config-profile.md`).

NetSuite is the worked example throughout the skills because it came first.
This file records where M3 differs. Read it before any M3 pull.

---

## Which one is live

**A connector is live only when its tools exist in this session and return a
result.**

- **NetSuite:** the NetSuite connector's tools.
- **Infor M3:** tools named `M3_<program>_<transaction>`, for example
  `M3_MNS150MI_GetUserData_CurrentUser`. The server's own name differs per
  company; the `M3_` tool names do not. The connection test is
  `MNS150MI_GetUserData_CurrentUser`: it returns the signed-in user's
  `Company`, `Division`, `Facility` and `Warehouse`, and pulls no business data.
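
A minimal sketch of the liveness rule for M3. It assumes the session's tools
are available as a mapping from tool name to a callable, and that the
connection test returns a mapping of field names. The `tools` mapping and
`m3_is_live` are hypothetical; the tool name and the four fields are the ones
above.

```python
CONNECTION_TEST = "M3_MNS150MI_GetUserData_CurrentUser"
USER_FIELDS = ("Company", "Division", "Facility", "Warehouse")


def m3_is_live(tools):
    """Hypothetical helper. `tools` maps tool name -> zero-argument callable."""
    test = tools.get(CONNECTION_TEST)
    if test is None:
        return False  # the tool does not exist in this session
    try:
        user = test()
    except Exception:
        return False  # the tool exists but did not return
    # Assumption: "returned" means all four user fields came back.
    return all(field in user for field in USER_FIELDS)
```

The check keys on the `M3_` tool name, not the server name, because only the
tool name is stable across companies.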

Infor CloudSuite Industrial and Infor LN are different products from M3. This
connector does not cover them; they stay in the `custom-connector` registry.

---

## Record by record

The only M3 calls a skill may make are the ones in this table.

| What the plugin reads | NetSuite | Infor M3 call | M3 fields used |
|---|---|---|---|
| Part master | `item`, `assemblyitem` | `MMS200MI_SearchItem`, `MMS200MI_GetItmBasic` | `ItemNumber`, `ItemName`, `Status`, `BasicUnitOfMeasure`, `MakeBuyCode`, `ItemGroup` |
| Item at a warehouse | `item` by location | `MMS200MI_GetItmWhsBasic`, `MMS200MI_GetItmWhsBal` | `Warehouse`, `Location`, `Buyer` |
| On hand by location and lot | `inventorynumber`, `location` | `MMS060MI_List` | `Location`, `BatchNumber` (the lot), `BalanceIdStatus`, `ApprovedOnHandBalance`, `AllocatedQuantityBasicUom` |
| Production work orders | `workorder` | `PMS100MI_SearchMO`, `PMS100MI_Get` | `ManufacturingOrderNumber`, `ProductNumber`, `WorkOrderStatus`, `OrderedQuantity`, `ManufacturedQuantity`, `StartDate`, `PlannedFinishDate`, `Facility` |
| Operation standards and actuals | closed work orders | `PMS100MI_LstOperations` | `OperationNumber`, `WorkCenter`, `SetupTime`, `RunTime`, `UsedLaborSetupTime`, `UsedLaborRunTime`, `CompletedQuantity`, `ScrappedQuantity`, `ReportingDate` |
| Materials on a work order | work order components | `PMS100MI_LstMaterials` | component item and quantities, as returned |
| Sales orders | `salesorder` | `OIS100MI_SearchHead_LimitedOutput` | `OrderNumber`, `CustomerNumber`, `OrderDate`, `RequestedDeliveryDateAtDestination`, `HighestOrderStatus`, `LowestOrderStatus` |
| Shipped lines | `itemfulfillment` | `MWS411MI_LstDelLnByOrd`, `DRS100MI_LstShipment` | `DeliveryNumber`, `OrderNumber`, `OrderLineNumber`, `ItemNumber`, `TransactionQuantity`; shipment `DepartureDate`, `HighestShipmentStatus` |
| Purchase orders | `purchaseorder` | `PPS200MI_SearchHead`, `PPS200MI_LstLine` | `PurchaseOrderNumber`, `SupplierNumber`, `ItemNumber`, `PurchasePrice`, `OrderedQuantity`, `ReceivedQuantity`, `RejectedQuantity`, `ReceiptDate` |
| Receipts | `itemreceipt` | `PPS200MI_LstReceiptsByPO` | `ReceivingNumber`, `TransactionDate`, `ReportedQuantity` |
| Suppliers | `vendor` | `CRS620MI_SearchSupplier`, `PPS115MI_LstAltSupplier` | `SupplierNumber`, `SupplierName`, `Status`, `Country` |
| Usage and open demand | usage history | `MMS080MI_LstMtPlByItmWhs` | `PlanningDate`, `TransactionQuantity`, `OrderCategory`, `OrderNumber` |
| Server clock | account time zone | `ARS200MI_ServerTimeZone` | `UTCTime` |

**Scope.** NetSuite scopes by subsidiary and location; M3 scopes by
**facility and warehouse**. Company and division come from the signed-in user.
Every M3 pull is filtered by the facility and warehouses in the profile's
`### ERP scope` and by the date window. Never run an unfiltered search.
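
One way to make an unfiltered search impossible is to build the filters from
the scope and refuse when any part is missing. This is a sketch: `ErpScope`,
`scoped_filters` and the filter keys are hypothetical, not M3 parameter names.

```python
from dataclasses import dataclass
from datetime import date


@dataclass(frozen=True)
class ErpScope:
    """Hypothetical stand-in for the profile's ERP scope."""
    facility: str
    warehouses: tuple


def scoped_filters(scope: ErpScope, start: date, end: date) -> dict:
    """Return the scope and date filters; refuse if the scope is incomplete."""
    if not scope.facility or not scope.warehouses:
        raise ValueError("ERP scope needs a facility and at least one warehouse")
    if start > end:
        raise ValueError("date window starts after it ends")
    # Hypothetical keys.
    # Company and division are left out because they come from the signed-in user.
    return {
        "facility": scope.facility,
        "warehouses": scope.warehouses,
        "from": start,
        "to": end,
    }
```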

---

## What M3 does not give, and what the skill does instead

Each input below takes the fallback the skill already uses for that one input
when the ERP is not connected. Say in the output which input fell back and why.
Every other ERP input still comes from M3.

| Not available from M3 | Why | Fallback |
|---|---|---|
| Standard cost | `MMS200MI_GetItmPrice` is not called | Last purchase price from `PPS200MI_LstLine`, then an export or a supplied cost, labelled with its source. Never zero |
| Quote history | `OIS100MI_SearchQuotation` is not called | Prior quotes from documents only |
| Customer order lines by search | `OIS100MI_SearchLine_LimitedOutput` is not called | Lines come from delivery lines (`MWS411MI_LstDelLnByOrd`) and the material plan |
| Lot on a shipment or a receipt | Not in either call's output | On-hand lots and lots on work orders are read; what shipped or came in by lot is **unverified** until confirmed |
| Part revision | Not on the item record | Where the profile's `### ERP scope` says it lives: item-ID suffix, or the drawing |
| Routings and BOMs | Not exposed by the M3 server | The routing or BOM export, as for a NetSuite account without routings licensed |
| Customer contacts, supplier contacts | Not in the search output | Documents, or asked for |

The skills do not call `MMS200MI_GetItmPrice`, `OIS100MI_SearchQuotation` or
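`OIS100MI_SearchLine_LimitedOutput`. If an Infor M3 tool call returns an
error, tell the user and fall back to a file export. The exception is "Record
does not exist" from a list call, which means *none found* (see *Reading M3
output*).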
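
The standard-cost row has an ordered fallback, sketched here. It assumes the
purchase order lines are for one item, with `PurchasePrice` and `ReceiptDate`
already parsed, and that "last" means the latest `ReceiptDate`. The function
name, its parameters and the source labels are hypothetical.

```python
from datetime import date
from decimal import Decimal


def fallback_cost(po_lines, export_cost=None, supplied_cost=None):
    """Hypothetical helper. Return (cost, source); cost is None, never zero."""
    # Assumption: a missing or zero price is treated as no price at all.
    priced = [
        line for line in po_lines
        if line.get("PurchasePrice") and line.get("ReceiptDate")
    ]
    if priced:
        # Assumption: the last purchase is the most recently received line.
        last = max(priced, key=lambda line: line["ReceiptDate"])
        return last["PurchasePrice"], "last purchase price (PPS200MI_LstLine)"
    for cost, source in ((export_cost, "export"), (supplied_cost, "supplied")):
        if cost:
            return cost, source
    return None, "not available"


# Illustrative values only.
lines = [
    {"PurchasePrice": Decimal("4.10"), "ReceiptDate": date(2026, 9, 1)},
    {"PurchasePrice": Decimal("4.25"), "ReceiptDate": date(2026, 10, 15)},
]
cost, source = fallback_cost(lines)
```

Returning the source with the cost keeps the label attached, so the output can
say which input fell back.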

---

## Reading M3 output

1. **Empty comes back as an error.** "Record does not exist" from a list call
   means *none found*. Report it as empty, never as a failed check and never as
   zero (`absent-is-not-zero.md`). Any other error is a failed check, reported
   with the call that failed.
2. **Two date formats, sometimes in one record.** `YYYYMMDD` (`20261015`) and
   `YYYY-MM-DD` (`2026-10-15`) both occur; shipments carry one of each. Read
   both. A time like `1600` is 16:00.
3. **Status codes come back as numbers or names.** A purchase order searched
   with `Put-away` can return `"75"`. Key status logic on the code:
   order lines `66` delivered, `77` invoiced, `90` deleted; purchase orders
   `75` put away, `85` invoiced. Work orders are keyed on the `WorkOrderStatus`
   name instead (`OrderCompleted` and `OrderReady` are closed). Deleted records
   (`90`) are excluded from every count.
4. **Searches stop at about 30 rows and say nothing.** When a call returns 30
   or more rows, assume more exist: narrow the filter (by date, item or status)
   and pull again until every slice returns fewer than 30. Say in the data
   quality report when a source was pulled in slices.
5. **`RunTimeHours` is not hours.** Use `SetupTime`, `RunTime`,
   `UsedLaborSetupTime` and `UsedLaborRunTime`, in the time unit the profile's
   `### ERP scope` records for M3, and never `RunTimeHours`. M3 sets the unit
   per work center, so it is asked for at onboarding, never assumed. Until it is
   recorded, operation times are reported as read, unit unconfirmed, and are
   not costed.
6. **Quantities are positive.** M3 writes order, delivery and receipt
   quantities as positive numbers, where NetSuite writes sales order and
   fulfilment lines as negative. In M3, only the material plan signs demand
   negative. Record the M3 sign rule per record type in `join-keys.md`'s
   *Integrity checks*.
7. **Inspection status is on the balance.** `BalanceIdStatus` `1` is under
   inspection, `2` approved, `3` rejected. Stock under inspection is not
   available stock, and NCR containment reads it as already held.
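
Rules 1 to 4 and 7 can be sketched as below. Every function name is
hypothetical, as are `M3Error` and the `search(start, end)` callable that wraps
one scoped call over an inclusive date window. Halving the date window is one
way to narrow the filter, not the only one. Treating rejected stock as
unavailable is an assumption.

```python
from datetime import date, datetime, time, timedelta

ROW_CAP = 30  # rule 4: this many rows or more means more may exist
EMPTY_MESSAGE = "Record does not exist"


class M3Error(Exception):
    """Hypothetical: raised with the error text an M3 call returns."""


def parse_m3_date(text: str) -> date:
    """Rule 2: accept both YYYYMMDD and YYYY-MM-DD."""
    fmt = "%Y-%m-%d" if "-" in text else "%Y%m%d"
    return datetime.strptime(text, fmt).date()


def parse_m3_time(text: str) -> time:
    """Rule 2: read a four-digit time such as 1600."""
    return datetime.strptime(text, "%H%M").time()


def pull(search, start: date, end: date):
    """Rules 1 and 4: return (rows, sliced) for the inclusive window."""
    try:
        rows = search(start, end)
    except M3Error as err:
        if EMPTY_MESSAGE in str(err):
            return [], False  # none found: empty, not a failed check
        raise  # any other error is a failed check
    if len(rows) < ROW_CAP:
        return rows, False
    if start == end:
        # Dates cannot narrow further; the caller must filter another way.
        raise RuntimeError(f"{start} is still full: narrow by item or status")
    # Discard the possibly truncated result and pull each half separately.
    mid = start + timedelta(days=(end - start).days // 2)
    left, _ = pull(search, start, mid)
    right, _ = pull(search, mid + timedelta(days=1), end)
    return left + right, True


def without_deleted(rows, status_field):
    """Rule 3: drop status 90, whether it arrives as text or as a number."""
    return [row for row in rows if str(row[status_field]) != "90"]


def is_available(balance) -> bool:
    """Rule 7: only approved stock counts (assumption: rejected does not)."""
    return str(balance["BalanceIdStatus"]) == "2"
```

The `sliced` flag is what the data quality report needs. The two halves do not
overlap, so no row is counted twice.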

**Source tags.** Rows from M3 carry `source_system` `infor_m3`, and a
reference is `infor_m3:<record>/<id>`, such as `infor_m3:mo/4001015937` or
`infor_m3:delivery/4111327`.
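
A small sketch of building and reading that reference. Both function names are
hypothetical, and keeping the id as text is an assumption, made so that nothing
in it is lost to number conversion.

```python
SOURCE_SYSTEM = "infor_m3"


def m3_ref(record: str, record_id: str) -> str:
    """Hypothetical helper: build infor_m3:<record>/<id>."""
    return f"{SOURCE_SYSTEM}:{record}/{record_id}"


def parse_m3_ref(ref: str):
    """Hypothetical helper: return (record, id), with the id kept as text."""
    system, _, rest = ref.partition(":")
    record, _, record_id = rest.partition("/")
    if system != SOURCE_SYSTEM or not record or not record_id:
        raise ValueError(f"not an M3 reference: {ref}")
    return record, record_id
```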

---

## Never written to

The same write guard as NetSuite (`approval-gates.md`). **No skill calls any M3
transaction outside the table above**, approval or not. The M3 server exposes
writes that can add, change and delete customer orders, create, hold, split,
reschedule and delete work orders, approve and change purchase orders, change
item prices, confirm pick lists and release orders. None of them is ever
called. A request to do one ("release MO 4001015937") gets a draft of the
change for a person to make in M3, and says nothing was changed.
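
The guard can be sketched as an allowlist. The transaction names are the
connection test plus the *Record by record* table; `may_call` is hypothetical,
and it assumes the tool name arrives as `M3_<program>_<transaction>` with no
server prefix.

```python
ALLOWED = frozenset({
    "MNS150MI_GetUserData_CurrentUser",  # connection test
    "MMS200MI_SearchItem", "MMS200MI_GetItmBasic",
    "MMS200MI_GetItmWhsBasic", "MMS200MI_GetItmWhsBal",
    "MMS060MI_List",
    "PMS100MI_SearchMO", "PMS100MI_Get",
    "PMS100MI_LstOperations", "PMS100MI_LstMaterials",
    "OIS100MI_SearchHead_LimitedOutput",
    "MWS411MI_LstDelLnByOrd", "DRS100MI_LstShipment",
    "PPS200MI_SearchHead", "PPS200MI_LstLine", "PPS200MI_LstReceiptsByPO",
    "CRS620MI_SearchSupplier", "PPS115MI_LstAltSupplier",
    "MMS080MI_LstMtPlByItmWhs",
    "ARS200MI_ServerTimeZone",
})
PREFIX = "M3_"


def may_call(tool_name: str) -> bool:
    """Hypothetical guard: True only for an exact match on the allowlist.

    It takes no approval argument, because approval does not change the answer.
    """
    # Assumption: the name has no server prefix in front of "M3_".
    return tool_name.startswith(PREFIX) and tool_name[len(PREFIX):] in ALLOWED
```

An allowlist fails closed: a transaction it does not name is refused without
anyone having to list it, including reads such as `MMS200MI_GetItmPrice`.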
