# Live dashboards — one page per site, updated in place

**Shared across the plugin.** Two pages are published to the Claude artifact
store and updated in place on every later run, so the user does not have to
save each new copy over the last one:

| Dashboard | Fixed title | Published by | Records |
|---|---|---|---|
| Operations | `<Site>: Operations Command Center` | `morning-plant-pulse` only | `pulse_days`, per `contracts/pulse-day-record.md` |
| Quality | `<Site>: Quality Register` | `ncr-writeup` and `root-cause-capa` (and so `inspection-to-capa`, which runs them) | `ncrs`, per `contracts/quality-register-record.md` |

Every other command-center page stays what `command-center.md` describes: a
page offered in the conversation, with its placement line.

**This is not a write to M365 or to any system of record.** The artifact store
belongs to the user's Claude account. The M365 read-only rule in
`artifact-style.md` stands unchanged, and nothing here gives a skill a write
path into SharePoint, Teams, the ERP, the CMMS or the quality system.

---

## What "updated" means

**A skill says "updated" only when the publish call returned a URL in this
same run.** Not when it intended to publish, not when a publish was attempted,
and not because the dashboard was updated yesterday. A plant person who reads
"updated" stops checking, so the word has to be true every time it is printed.

The line that reports it names the dashboard and the URL:

> *Updated **Fairview: Operations Command Center** — `<url>`. Private to you
> until you share it.*

**The dashboard is private until the user shares it. No skill shares it, and
no skill says it is shared.** Sharing is something the user does in claude.ai.
Never write "shared with the team," "posted," "published to the plant" or
"scheduled."

---

## Fall back, never stall

**If the publish tools are not available in this session, or a call fails,
the run still completes the old way:** the page in the conversation, its
placement line, and one plain sentence saying the dashboard was not updated.

> *The dashboard was not updated: the artifact tools are not available in this
> session. Here is today's page; save it over yesterday's.*

Say why in a few words (tools not available, the publish was refused, the
record write failed). Never say "updated," "published," "scheduled" or
"shared" on a fallback run, and never offer to publish it "later" or "once
X is confirmed": that promises a run nobody has scheduled.

**Unattended publishing is unverified.** Whether a session started by a
schedule, with nobody watching, can publish and update artifacts has not been
tested. Until it is, a scheduled pulse run checks for the tools like any other
run and falls back when they are absent. **Never claim a scheduled run
published anything.** Only the run's own tool results say what happened.

---

## Where the dashboard URL lives

**In the `## Dashboards` block on the Open work page, one line per
dashboard** (`replies.md`, *The open work*). It does not go in the
`## Plant context` block: changing that block takes two turns and an approval
(`onboarding`, *Two turns, never one*), which an unattended run cannot get.
The URL is a pointer to the user's own page, not plant configuration, so the
skill writes this line without an approval gate:

```
## Dashboards
- Fairview: Operations Command Center — https://claude.ai/artifact/…
- Fairview: Quality Register — https://claude.ai/artifact/…
```

Write the line the first time a dashboard is created, and replace it if a run
has to create a new one. Use `put --block "Dashboards" --entry "<title>"` for
both, so no other line or block changes. If the page cannot be written this
session, report the URL and say *"The link was not saved to your Open work
page: [reason]."* The title lookup below will still find the dashboard next
time.
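
To show what "no other line or block changes" means, here is a minimal sketch
of the one-line upsert on the page text. It models the intended effect and is
not the `put` implementation. `put_dashboard_line` is a hypothetical name, and
the sketch covers a page that already has the block, with entries following
the heading directly, as in the example block.

```python
SEP = " \u2014 "  # the dash between title and URL in each entry


def put_dashboard_line(page: str, title: str, url: str) -> str:
    """Hypothetical helper: add or replace one '## Dashboards' entry."""
    lines = page.splitlines()
    entry = f"- {title}{SEP}{url}"

    # The entries are the run of "- " lines right after the heading.
    start = lines.index("## Dashboards") + 1
    end = start
    while end < len(lines) and lines[end].startswith("- "):
        end += 1

    for i in range(start, end):
        if lines[i].startswith(f"- {title}{SEP}"):
            lines[i] = entry  # same title: replace only this line
            break
    else:
        lines.insert(end, entry)  # new title: add it after the last entry
    return "\n".join(lines) + "\n"
```

Matching on the title plus the separator keeps one title from matching a
longer title that starts with the same words.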

---

## The steps, with the tool calls

These are the tools the dashboards are published and updated with. Use
exactly these.

| Step | Tool call |
|---|---|
| Find the dashboard | The `## Dashboards` line on the Open work page first. Then `Artifact` action `list`, matching the **exact** title |
| Create on first run | `Artifact` publish with the HTML file, `capabilities: {db: {}}` and the fixed `title`. Save the returned URL to the `## Dashboards` line, then `open` the dashboard so it, not the Open work page, is what the person sees (`replies.md`) |
| Update on later runs | `Artifact` action `read` with the URL, then publish with the same `url`. A publish without the read is refused |
| Write a record | `ArtifactData` action `set` (overwrite by key), or `batch` for several, against the dashboard URL |
| Read history for trends | `ArtifactData` action `query` or `list` on the collection |

If the runtime requires its own capabilities or design guidance to be loaded
before a publish, load it first. The house style in `artifact-style.md` still
governs the look.

### 1. Find it before creating it

**Scheduled runs start in a fresh session with no memory of earlier runs**, so
the skill finds the dashboard every time rather than assuming:

1. **The stored URL.** If the `## Dashboards` line on the Open work page has
   one, `read` it. If the read works, that is the dashboard.
2. **The exact title.** If there is no stored URL, or it no longer opens,
   `list` and match the fixed title exactly. Write the URL found back to the
   `## Dashboards` line.
3. **Create it.** Only when both find nothing.

**A renamed artifact breaks the title lookup.** If someone renames the
dashboard and the stored URL is lost, the next run finds nothing and creates a
second one. Say so in the run output whenever a dashboard is created on a run
that is not the first: *"No dashboard titled 'Fairview: Operations Command
Center' was found, so a new one was created. If you renamed the old one, its
history is still there; rename it back and delete this one."*

**Two artifacts with the exact title:** use the one the stored URL names. With
no stored URL, use the most recently updated, and name both URLs in the run
output. An unattended run cannot ask which one is right, so it says which it
used.
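
The lookup order and the duplicate-title rule can be sketched as one function.
`can_read`, `list_artifacts` and the `Listed` fields are hypothetical
stand-ins for the `read` and `list` actions, and the sketch assumes a stored
URL that no longer opens is treated like no stored URL.

```python
from dataclasses import dataclass
from datetime import datetime
from typing import Callable, Optional


@dataclass
class Listed:
    """Hypothetical shape of one `list` result."""
    title: str
    url: str
    updated: datetime


def find_dashboard(
    title: str,
    stored_url: Optional[str],
    can_read: Callable[[str], bool],             # stand-in for `read`
    list_artifacts: Callable[[], list[Listed]],  # stand-in for `list`
) -> tuple[Optional[str], list[str]]:
    """Return (URL to use, URLs to name in the output). None means create."""
    if stored_url and can_read(stored_url):
        return stored_url, []  # the stored URL wins, even over duplicates

    # Assumption: a dead stored URL is handled like a missing one.
    matches = [a for a in list_artifacts() if a.title == title]  # exact match
    if not matches:
        return None, []

    matches.sort(key=lambda a: a.updated, reverse=True)  # newest first
    duplicates = [a.url for a in matches] if len(matches) > 1 else []
    return matches[0].url, duplicates
```

A non-empty second value means the run chose between duplicates, so the output
names every URL in it.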

### 2. Keyed records, written before or after the publish

History lives in the artifact's own database, one record per production day or
per NCR. **Every write is a `set` by key, so a re-run overwrites and never
adds a second record.** That is what keeps the pulse idempotent.

| Collection | Key | Contract |
|---|---|---|
| `pulse_days` | `<site>_<YYYY-MM-DD>`, e.g. `Fairview_2026-08-31` | `contracts/pulse-day-record.md` |
| `ncrs` | `<site>_<ncr_ref>`, e.g. `Fairview_NCR-2026-0141` | `contracts/quality-register-record.md` |
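
A minimal sketch of the two key formats and why a re-run cannot add a second
record. The function names are hypothetical, and a plain dict stands in for
the collection, assuming `set` overwrites the way dict assignment does.

```python
from datetime import date


def pulse_key(site: str, day: date) -> str:
    """Hypothetical helper: <site>_<YYYY-MM-DD>."""
    return f"{site}_{day.isoformat()}"


def ncr_key(site: str, ncr_ref: str) -> str:
    """Hypothetical helper: <site>_<ncr_ref>."""
    return f"{site}_{ncr_ref}"


# Assumption: this dict behaves like the collection under `set`.
pulse_days = {}
key = pulse_key("Fairview", date(2026, 8, 31))
pulse_days[key] = {"data_complete": False}  # first run for the day
pulse_days[key] = {"data_complete": True}   # re-run overwrites the same key
print(len(pulse_days), key)  # 1 Fairview_2026-08-31
```

The key holds only the site and the day or NCR reference. A run timestamp in
the key would make every re-run a new record.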

Order the calls so a failure loses as little as possible:

- **Dashboard already exists:** `read` it, `query` the history, `set` this
  run's record(s), then compute and publish. If the publish then fails, the
  history is already stored and the next run renders it.
- **First run:** publish first (the database belongs to the artifact, so
  there is nowhere to write until it exists), then `batch` the records against
  the new URL.

If a record write fails after a successful publish, the page is updated but
its history is not: say *"Updated the dashboard; the record for 2026-08-31 was
not stored, so the trend will show a gap for that day until this day is
re-run."*
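
A sketch of the two call orders and what each leaves behind on a failure.
`tools`, its method signatures, `render` and `ToolError` are hypothetical
wrappers, not the real tool interface; only the action names come from the
steps table.

```python
class ToolError(Exception):
    """Hypothetical: raised by a wrapper when a tool call fails."""


def update_dashboard(tools, url, records, render):
    """Return (published URL or None, whether the records were stored)."""
    published, stored = None, False
    try:
        if url is not None:
            # Existing dashboard: store history before the publish.
            tools.read(url)  # a publish without the read is refused
            history = tools.query(url)
            for key, record in records.items():
                tools.set(url, key, record)
            stored = True
            # This run's records replace any stored ones with the same key.
            published = tools.publish(render({**history, **records}), url)
        else:
            # First run: the database does not exist until the publish.
            published = tools.publish(render(records), None)
            tools.batch(published, records)
            stored = True
    except ToolError:
        pass  # the returned pair records how far the run got
    return published, stored
```

`(None, True)` is a fallback run whose history the next run renders.
`(url, False)` is a published page whose record is missing.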

**Every run shows its record(s) in the reply as well**, stored or not, so the
numbers can be checked and a fallback run says what would have been written.
Show them as the summary table in `replies.md`, with the key and
`data_complete` under those names, never as a raw YAML block.

### 3. Keep the page static

**The skill reads the records, computes every figure in code, and bakes the
numbers into the HTML it publishes. The page never calls the database when
someone opens it.** That way it opens with no consent prompt, works for anyone
it is later shared with, and the figures block still covers every number on
the page. The `db` declaration gives the records somewhere to live; it is not
there so the page can read them.

Declare `capabilities: {db: {}}` on the create. On an update, omit
`capabilities` so the page keeps what it has.
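
A minimal sketch of both rules: the number is computed before publishing and
lands in the HTML as text, and `capabilities` is sent only on the create. The
function names are hypothetical, and the page
leaves out the banner, figures block and styling a real dashboard carries.

```python
from html import escape
from typing import Optional


def render_page(title: str, rows: list[dict]) -> str:
    """Hypothetical helper: bake one computed count into script-free HTML."""
    open_count = sum(1 for row in rows if row["status"] != "closed")
    return f"<h1>{escape(title)}</h1><p>{open_count} open</p>"


def publish_args(title: str, url: Optional[str] = None) -> dict:
    """Hypothetical helper: the arguments sent along with the HTML file."""
    if url is None:
        # Create: declare the database and set the fixed title.
        return {"title": title, "capabilities": {"db": {}}}
    # Update: same URL, no capabilities, so the page keeps what it has.
    return {"url": url}
```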

### 4. Report it

The run output ends with the dashboard line: *Updated* with the URL, or the
fallback sentence. A created dashboard says *Created* with the URL. On the
Quality Register, the sensitivity line follows it (see below).
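
One way to keep the word honest is to choose it only from the URL the publish
call returned in this run. This sketch uses the sentences in this document;
`report_line` is a hypothetical name, and it assumes the *Created* line
mirrors the *Updated* wording.

```python
from typing import Optional

SENSITIVITY = (
    "Internal: it lists customer names and notification deadlines. "
    "Check who you share it with."
)


def report_line(
    title: str, returned_url: Optional[str], created: bool, reason: str
) -> str:
    """Hypothetical helper: returned_url comes from this run's publish call."""
    if not returned_url:
        # No URL from this run means the fallback sentence.
        return (
            f"The dashboard was not updated: {reason}. "
            "Here is today's page; save it over yesterday's."
        )
    verb = "Created" if created else "Updated"  # assumption: same wording
    line = (
        f"{verb} **{title}** \u2014 `{returned_url}`. "
        "Private to you until you share it."
    )
    if title.endswith(": Quality Register"):
        line += "\n" + SENSITIVITY  # follows every register URL
    return line
```

Pass the publish result, never the stored URL: the stored URL only proves
that an earlier run published.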

---

## Rules that carry over unchanged

A published dashboard is still a page this plugin produced, and every rule a
page follows applies:

- **House style**, per `artifact-style.md`. No new palette.
- **The freshness banner first**, never a footnote. Only a safety-flagged
  record or a blocked safety status sits above it.
- **Absent is not zero**, per `absent-is-not-zero.md`. A day whose export did
  not land is stored `data_complete: false`, and the trend shows a **gap**
  for it, never a zero plotted as if the line stopped. A metric that could
  not be computed is null in the record and blank in the chart.
- **The figures block**, per `computed-figures.md`. Every number on the page,
  including every trend point and every count in the header, is printed from
  a computation listed in the block.
- **Every count has an example row.**
- **The header carries both clocks:** *Updated [timestamp] · data as of
  [timestamp]*. "Updated" is the publish time of this run; "data as of" is
  the newest source the numbers rest on. A fallback page, which was not
  published, says *Generated [timestamp] · data as of [timestamp]* instead.
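
The gap rule and the two clocks can be sketched as follows. The function names
are hypothetical and the timestamp format is passed in; the field names other
than `data_complete` belong to the record contract.

```python
from datetime import date, datetime, timedelta
from typing import Optional


def trend_points(
    records: dict, metric: str, start: date, end: date
) -> list[tuple[Optional[float], bool]]:
    """Hypothetical helper: one (value, partial) point per day; None is drawn as a gap."""
    points = []
    day = start
    while day <= end:
        record = records.get(day)
        if record is None:
            points.append((None, False))  # absent day: gap, not zero
        else:
            # null stays None, a real 0 stays 0; an incomplete day is marked partial
            points.append((record.get(metric), not record["data_complete"]))
        day += timedelta(days=1)
    return points


def clock_line(
    published: bool, run_time: datetime, sources: list[datetime], fmt: str
) -> str:
    """Hypothetical helper: 'data as of' is the newest source timestamp."""
    verb = "Updated" if published else "Generated"
    return (
        f"{verb} {run_time.strftime(fmt)} \u00b7 "
        f"data as of {max(sources).strftime(fmt)}"
    )
```

Walking the calendar instead of the stored records also leaves a gap for a day
whose record was never written.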

---

## Back-fill on the first run

**When the first run's exports cover several production days, that run stores
a record for each of them, so the trend opens with history.** A day counts as
complete only when the exports fully cover it: the planning, production output
and downtime exports each hold that day, and each export's window runs past
the day's end. A day only partly covered is still written, as
`data_complete: false` with its gaps named, so it shows as a gap rather than
as a low day.

Back-fill happens once, on the run that creates the dashboard. Later runs
write their own production day; a re-run for an earlier day overwrites that
day's record by key.
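
A minimal sketch of the coverage test for one back-filled day. `Export` and its
fields are hypothetical names; `gaps` is the field in
`contracts/pulse-day-record.md`. The end of the production
day is passed in rather than assumed to be midnight.

```python
from dataclasses import dataclass
from datetime import date, datetime

REQUIRED = ("planning", "production output", "downtime")


@dataclass
class Export:
    """Hypothetical summary of one export."""
    days: set             # production days the export holds
    window_end: datetime  # end of the export's window


def backfill_coverage(day: date, day_end: datetime, exports: dict) -> dict:
    """Name every required export that does not fully cover the day."""
    gaps = [
        name
        for name in REQUIRED
        if name not in exports                   # export did not land
        or day not in exports[name].days         # day is not in it
        or exports[name].window_end <= day_end   # window does not pass day end
    ]
    return {"data_complete": not gaps, "gaps": gaps}
```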

**With no history at all**, the trend panel says so in a sentence (*"First run:
no stored history yet. The trend starts tomorrow."*) and week-over-week is
skipped, not shown empty.

---

## The Quality Register

The register exists because a single run knows one NCR, and a list of open
corrective actions needs the others. Each NCR or 8D run writes its own row
and then rebuilds the page from every row in `ncrs`.

**Banner, first, always:**

> *Tracks NCRs run through this plugin since [date of the oldest record]. Not
> your full quality library.*

**The date is never dropped.** On a fallback run, with no register to read
the oldest record from, the banner says *"since [date unknown: the register
was not reachable this run]"*. The sentence keeps its shape, so a reader
always sees either the start date or the reason it is missing.

A manager reading "3 open" will assume that is every open NCR; the banner
prevents that. Where the M365 quality library is readable in this run, a read-only
check may list NCRs found there but missing from the register, as a separate
*"In the library, not in this register"* list. Nothing is written to the
library.
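
A small sketch of the banner and the read-only library check. Both function
names are hypothetical, `None` stands for an unreachable register, and the ISO
date format is an assumption.

```python
from datetime import date
from typing import Iterable, Optional


def register_banner(record_dates: Optional[list[date]]) -> str:
    """Hypothetical helper: the 'since' slot is always filled."""
    if record_dates is None:
        since = "[date unknown: the register was not reachable this run]"
    else:
        # Each run writes its own row, so a reachable register is not empty.
        since = min(record_dates).isoformat()  # assumed date format
    return (
        f"Tracks NCRs run through this plugin since {since}. "
        "Not your full quality library."
    )


def library_only(library: Iterable[str], register: Iterable[str]) -> list[str]:
    """Hypothetical helper: NCR refs in the library but not in this register."""
    return sorted(set(library) - set(register))  # compares only, writes nothing
```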

**Page content, in order:**

1. **Header counts:** open, overdue, awaiting approval. Each count is printed
   from the records and carries example rows below it.
2. **Open items table.** Customer-escape clocks first, soonest deadline at the
   top; then the rest by age. Columns: NCR, part, lot, status, 8D step,
   owner, due, escape clock, age in days. NCR, part and lot numbers in mono.
   Status pills use the existing semantic colors: `--critical` for an escape
   clock running or overdue, `--warn` for awaiting approval or blocked,
   `--good` for closed. An owner nobody has assigned reads *unassigned*, never
   blank.
3. **Recurrence and supplier-caused flags.** A recurrence whose previous fix
   did not hold is flagged on its row. The supplier-caused flag shows here as
   a flag only; **the supplier signal stays on its own Supply Chain page**, per
   `command-center.md`.
4. **Closed items**, in a collapsed `<details>` section, with the close date.

**Overdue** means a due date before today on a row that is not closed. A row
with no due date is *no due date*, not overdue and not on time.
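
The overdue test and the open-table order can be sketched as follows. The
`Row` fields are a subset of those in
`contracts/quality-register-record.md`, and the caller supplies the sort key
for "by age".

```python
from dataclasses import dataclass
from datetime import date, datetime
from typing import Callable, Optional


@dataclass
class Row:
    """Subset of a register row."""
    ncr_ref: str
    status: str
    due_date: Optional[date] = None
    escape_clock: Optional[datetime] = None  # timestamp with zone


def due_state(row: Row, today: date) -> str:
    if row.status == "closed":
        return "closed"  # a closed row is never overdue
    if row.due_date is None:
        return "no due date"  # neither overdue nor on time
    return "overdue" if row.due_date < today else "on time"  # due today is on time


def open_table(rows: list[Row], by_age: Callable[[Row], int]) -> list[Row]:
    """Escape clocks first by soonest deadline, then the rest by age."""
    open_rows = [r for r in rows if r.status != "closed"]
    clocks = [r for r in open_rows if r.escape_clock is not None]
    rest = [r for r in open_rows if r.escape_clock is None]
    clocks.sort(key=lambda r: r.escape_clock)
    rest.sort(key=by_age)
    return clocks + rest
```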

**Closing an NCR is the user's decision.** For now the user tells the skill
(*"close NCR-2026-0141"*) and the skill sets that row's status to `closed`,
with who said so and when, and republishes. Closing it in the register does
not close it in the plant's quality system; say that the NCR itself is closed
by whoever owns it. If the register is unavailable this run, say the close was
**not recorded** and the register was not updated. Never report it closed.
There is no in-page editing.
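
A sketch of the close. `set` replaces the whole row under its key, so
the existing fields are copied forward. `set_row` and `republish` are
hypothetical names, and `closed_by` and `closed_at` are the fields in
`contracts/quality-register-record.md`.

```python
from datetime import datetime
from typing import Callable, Optional


def close_ncr(
    row: dict,
    who: str,
    when: datetime,
    set_row: Callable[[dict], bool],         # stand-in for `set`; True if stored
    republish: Callable[[], Optional[str]],  # returns the URL, or None
) -> str:
    """Hypothetical helper: report only what the calls confirm."""
    # Copy the row forward, then add the close fields.
    closed = {
        **row,
        "status": "closed",
        "closed_by": who,
        "closed_at": when.isoformat(),
    }
    if not set_row(closed):
        return "The close was not recorded and the register was not updated."
    if republish() is None:
        # The row is stored, but the publish returned no URL.
        return "The Quality Register was not updated: the publish failed."
    return (
        f"Closed {row['ncr_ref']} in the register only. "
        "The NCR itself is closed by whoever owns it."
    )
```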

**Sensitivity.** The register is internal. It holds customer names and
customer-notification deadlines. It carries the NCR and the 8D **by
reference** (the identifier and a one-line summary), never the documents,
and never any content from a redacted customer pack. Every line that reports
the register's URL is followed by:

> *Internal: it lists customer names and notification deadlines. Check who you
> share it with.*

See `secret-config.md`, *The audience rule*.

---

## One dashboard per site

A plant with two sites has two Operations dashboards and two Quality
Registers, each with its site in the title and in every record key. A record
never lands in another site's dashboard. There is no combined multi-site view
yet.
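
Because the site appears in both the title and the key, a write can be checked
before it is sent. A minimal sketch: `check_site` is a hypothetical name, and
it assumes site names contain no underscore.

```python
def check_site(title: str, key: str) -> None:
    """Hypothetical guard: raise if the key's site is not the title's site."""
    title_site, sep, _ = title.rpartition(": ")  # "<Site>: <dashboard name>"
    key_site = key.split("_", 1)[0]  # assumption: no "_" in site names
    if not sep or key_site != title_site:
        raise ValueError(f"record {key!r} does not belong in {title!r}")


check_site("Fairview: Quality Register", "Fairview_NCR-2026-0141")  # passes
```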
