# What a reply holds — documents, records, memory and names

**Shared across every skill.** Four rules about what goes in front of the
person and where things are kept.

---

## Documents are printed in full; records are summarised

A **document** is what a person reads, signs or sends: the quote, the cost
sheet, the NCR, the 8D, the RFQ package, an email draft, the morning report,
the intake form. **It is printed in the reply, in full.** Saving a copy to a
file as well is fine; a file *instead of* the reply is not. The person reads
the reply, and every delimited block and outbound check lives in it.

### Reports are the exception: a short reply when the page was written

The morning report, the Operations page and the supplier bid comparison are
read on a page, not in the chat. **When this run wrote the full page somewhere
the person can open** (a publish returned its URL, or the page was saved as an
HTML file and the reply names the file), the reply is a summary of about 150
words. **200 words is a hard limit: count before sending.** Each item below is
one sentence; an exception or a decision names the thing and its number, with
the explanation left on the page. For the bid comparison, the headline (item
3) is the provisional recommendation and its main tradeoff, the exceptions
(item 4) are the requirements still open before an award, and the decision
waiting (item 5) is the next-step question.

1. Safety first, one line per item: a safety-flagged record, a record under
   *"Blocked — safety status unknown"*, or *"Safety status: not assessed"*.
   Lockout lines come first, in full, and do not count toward the limit.
2. The site, the production day, and the freshness state in one line: data
   complete, or the gap.
3. The headline: good output against plan, and OEE or why it is not computed.
4. Up to three exceptions, one line each.
5. The decisions waiting today, or *"No decisions waiting today."*
6. Where the full page is: the URL or the file path.
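
The six items and the word limit can be sketched as one check. This is a
minimal illustration, not a script the plugin ships: `build_summary` and its
parameters are hypothetical, it assumes a word is a whitespace-separated token,
and it assumes the exceptions arrive already ranked.

```python
from typing import Sequence

HARD_LIMIT = 200     # words, from the rule above
MAX_EXCEPTIONS = 3


def build_summary(lockouts: Sequence[str], safety: Sequence[str],
                  context: str, headline: str, exceptions: Sequence[str],
                  decisions: Sequence[str], page: str) -> str:
    """Hypothetical helper: assemble the summary, or refuse if it is too long."""
    counted = [
        *safety,
        context,
        headline,
        *exceptions[:MAX_EXCEPTIONS],  # assumption: already ranked
        *(decisions or ["No decisions waiting today."]),
        page,
    ]
    # Assumption: a word is a whitespace-separated token.
    words = sum(len(line.split()) for line in counted)
    if words > HARD_LIMIT:
        raise ValueError(f"summary is {words} words; the limit is {HARD_LIMIT}")
    # Lockout lines come first, in full, and are left out of the count.
    return "\n".join([*lockouts, *counted])
```

Refusing an over-long summary, instead of truncating it, keeps a cut from
silently dropping the page's URL on the last line.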

No tables, logs or methods in the summary; they are on the page. Every number
in the summary is one the page prints.

**The summary replaces the whole report only.** A request that picks sections
or skips some ("freshness and the rankings, skip OEE this time"), a question, a
record the person asked to see, or text to paste is answered in the reply in
full, in report order; the page may still be saved as well. **When nothing
could be written** (no file writer and no publish), the page is printed in the
reply in full, like any other document. Where a skill offers "the page in the
conversation", a saved file named in the reply satisfies that offer. Documents
someone signs or sends (quotes, NCRs, 8Ds, RFQ packages, email drafts) are
always printed in full.
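
The choice between a summary and a full print comes down to three conditions
that must all hold. A minimal sketch, in which `reply_mode`, its parameters and
the kind strings are hypothetical labels, not contract values:

```python
from typing import Optional

# Hypothetical labels for the three outputs read on a page.
REPORTS = {"morning report", "operations page", "bid comparison"}


def reply_mode(kind: str, whole_report: bool,
               page_location: Optional[str]) -> str:
    """Return "summary" or "full" for what the reply should hold.

    page_location is the URL or file path this run wrote, or None.
    """
    if kind in REPORTS and whole_report and page_location:
        return "summary"
    # Signed or sent documents, partial requests and unwritten pages land here.
    return "full"
```

Full print is the default, so a kind missing from `REPORTS` is never shortened
by accident.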

### Saved copies: Word for documents, Excel for tables, never .txt

When a document is also saved as a file (and it should be wherever the person
downloads from a file card, as in Cowork), use a format a plant opens without
thinking about it:

| What it is | File |
|---|---|
| A controlled document: customer quote, supplier RFQ package, NCR, escape notification, 8D, trade study memo | `.docx` |
| A table someone works in: internal cost sheet, bid comparison, ranked candidates, scrap or downtime lists | `.xlsx` |
| A report or dashboard | the HTML page, per `artifact-style.md` |
| A record (contract payload, day record, register row) | its contract's format, as below |

**Never `.txt` or `.md` for a document.** A plain-text quote reads as a draft
nobody finished, and plain text is what a person gets by default when no
format is named.

- **How.** Use the session's Word or Excel skill where there is one (Cowork
  has both); else `python-docx` or `openpyxl` where already installed. Never
  install a package for it and never hand-build the file's XML: a file Word
  cannot open is worse than none. With no writer, write no file and say so in
  one line: *"No Word copy this session: no Word writer available."* The
  reply already holds the document.
- **The plant's template.** A controlled document keeps the structure
  `onboarding` captured. Where that example is a `.docx` in the documents
  folder, start the Word copy from that file; otherwise use a plain layout
  and keep the *template not on file* flag the document already carries.
- **What goes in which file.** The customer's file holds only what the
  sendable block holds. Internal figures (hours, rates, margin, the cost
  build-up) go in their own file, the internal cost sheet, and never into the
  customer's.
- **Names.** What it is and its reference: `quote-Q-EXAMPLE-MEDICAL-4402A-01.docx`,
  `cost-sheet-Q-EXAMPLE-MEDICAL-4402A-01.xlsx`, `NCR-2026-0141.docx`. Name each file in
  the reply.
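
The format table and the **How** rule can be sketched together. `plan_copy`,
its parameters and the kind keys are hypothetical. `python-docx` is
imported as `docx`, so that is the module name the check looks for.

```python
from importlib.util import find_spec
from typing import Callable, Optional, Tuple

# Hypothetical kind keys: (extension, product name, importable module).
FORMATS = {
    "controlled document": (".docx", "Word", "docx"),
    "table": (".xlsx", "Excel", "openpyxl"),
}


def already_installed(module: str) -> bool:
    """Look for a top-level module without importing or installing it."""
    return find_spec(module) is not None


def plan_copy(kind: str, stem: str, has_skill: bool,
              installed: Callable[[str], bool] = already_installed,
              ) -> Tuple[Optional[str], Optional[str]]:
    """Return (file name, writer), or (None, None) when there is no writer."""
    extension, product, module = FORMATS[kind]
    if has_skill:
        return stem + extension, f"{product} skill"
    if installed(module):
        return stem + extension, module
    # No writer: no file, no install, no hand-built XML.
    # The reply says so in one line.
    return None, None
```

For example, `plan_copy("controlled document", "NCR-2026-0141", has_skill=True)`
names `NCR-2026-0141.docx` and the Word skill.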

### Records: saved in full, summarised in the reply

A **record** is a handoff to another skill or a store: a contract payload (a
downtime record, a geometry estimate), a register row, a pulse day record, a
supplier bid record, a selection record, a sourcing-event row. **It is never
pasted into the reply as a raw YAML or JSON block.** A quality manager, a
buyer or an estimator should not have to read 150 lines of field names to
find out what happened.

Instead:

1. **Save the full record** where its contract says, or to a file next to the
   run's other outputs, and **name the file** in the reply.
2. **Show a short table of the fields a person decides on**, under their
   contract names so nothing is lost in translation: the key, the status,
   and whichever of these the record has: `fields_missing`, `data_complete`,
   `decided_by`, `decided_at`, `follows_recommendation`, `actuals_confidence`,
   `geometry_path`, `reading_basis`, `approval`. One row per record, or one
   row per field for a single record. Never more than about a dozen rows.
3. **If the record cannot be saved** (no write access this session), print it
   in full, **as a table, not a code block**, marked *not stored — paste this
   back next time*.

The person can always ask for the raw record ("show me the YAML"). Then print
it.
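
The short table for a single record (one row per field) might be built as
follows. This is a sketch: `decision_table` is hypothetical, and it assumes the
record is already parsed into a dict and that its status field is named
`status` unless the caller says otherwise.

```python
from typing import Any, Mapping

# The decision fields listed above, under their contract names.
DECISION_FIELDS = (
    "fields_missing", "data_complete", "decided_by", "decided_at",
    "follows_recommendation", "actuals_confidence", "geometry_path",
    "reading_basis", "approval",
)


def decision_table(record: Mapping[str, Any], key_field: str,
                   status_field: str = "status") -> str:
    """Hypothetical helper; the default status field name is an assumption."""
    rows = ["| Field | Value |", "|---|---|"]
    for name in (key_field, status_field, *DECISION_FIELDS):
        if name not in record:
            continue  # show only the fields this record has
        value = record[name]
        if isinstance(value, list):
            value = ", ".join(str(item) for item in value) or "none"
        # Escape pipes so a value cannot split the table cell.
        text = str(value).replace("|", "\\|")
        rows.append(f"| `{name}` | {text} |")
    return "\n".join(rows)
```

The key, the status and nine decision fields give at most eleven rows, which
stays within the dozen.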

## Where the plant's memory lives

### The plant setup, the rates and the open work: three private pages

The plant profile and the plant's rates are written once, by `onboarding`, and
every later run finds them with no folder, no project and nothing to upload.
**Every skill that reads the profile or a rate first runs, from the task's own
folder (never from inside the plugin's folder, which the script refuses)**

    python3 -I <this skill's folder>/../../shared/scripts/plant_setup.py find

**and does its `setup_page_first` step before anything else.** That step lists
the user's artifacts for two private pages and brings them into the task:

| Page | File | Holds |
|---|---|---|
| `Plant setup: <company>` | `setup/plant-context.txt` | The `## Plant context` block. No rate values, so it can be shared with teammates |
| `Plant rates: <company>` | `setup/plant-rates.txt` | The `## Plant rates` block: each rate's value, state, who gave it and when. Its readable view shows states only. It stays private |
| `Open work: <company>` | `setup/open-work.txt`, plus `inquiries/` and `sourcing/` | The three working blocks, the paused intake forms and the bid records. Its readable view shows references and states, never a price. Private |

The pages are read and published with the artifact tools: `Artifact` in
Claude Code, `mcp__claude-artifacts__*` in Cowork. Either counts. An older page
may hold the same file as `.md` (`setup/plant-context.md`,
`setup/plant-rates.md`); read that when the `.txt` file is not there.

Then read the profile at `profile_path` and any rate at `rates_path`. **No page
and no file at `profile_path`:** read the `## Plant context` block from
`CLAUDE.local.md` (Claude Code) or the project's memory (Cowork); that is an
older profile. **No artifact tools, or a call to them refused:** use the files
at the paths as printed and say nothing about a page.
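
The two fallbacks (`.txt` before `.md` on a page, `profile_path` before the
older memory block) can be sketched as below. The function names are
hypothetical, this is not how `plant_setup.py` is known to do it, and it
assumes a block runs from its `## ` heading to the next `## ` heading.

```python
from pathlib import Path
from typing import Collection, Optional, Tuple


def pick_page_file(names: Collection[str], stem: str) -> Optional[str]:
    """Prefer the .txt file; fall back to the older .md name."""
    return next((stem + ext for ext in (".txt", ".md") if stem + ext in names),
                None)


def extract_block(text: str, heading: str) -> Optional[str]:
    """Assumption: a block ends at the next "## " heading or at end of file."""
    lines = text.splitlines()
    if f"## {heading}" not in lines:
        return None
    start = lines.index(f"## {heading}")
    # A "### " subheading does not start with "## ", so it stays in the block.
    end = next((i for i in range(start + 1, len(lines))
                if lines[i].startswith("## ")), len(lines))
    return "\n".join(lines[start:end]).rstrip()


def load_profile(profile_path: Path, memory: Path) -> Tuple[Optional[str], str]:
    """Hypothetical helper: return (profile text, where it came from)."""
    if profile_path.is_file():
        return profile_path.read_text(encoding="utf-8"), "profile_path"
    if memory.is_file():
        block = extract_block(memory.read_text(encoding="utf-8"), "Plant context")
        if block is not None:
            return block, "older profile"
    return None, "not found"
```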

**Saving** (onboarding's yes, or a value written back later): write the files
at `profile_path` and `rates_path`, then follow `install`'s
`after_any_change`. For a first save, follow these steps instead:

1. `render` each file (`--kind rates` for the rates file).
2. When the page already exists, read the page itself before publishing.
3. Publish with the `file_path` and `files` printed.
4. Read the file back.
5. Give `saved`'s line word for word.

`"yes, folder only"` skips the pages; in Cowork the files then last only for
this task, so say so. A rate value never goes in the setup file: `render`
refuses it.

### The open work: `Open work: <company>`

Three blocks persist between conversations: `## Dashboards` (the dashboard
URLs, `live-dashboard.md`), `## Open inquiries` (one line per paused RFQ,
`contracts/intake-form.md`) and `## Sourcing events` (the supplier tracker,
`supplier-quote-request`). With them go the files they point to: each paused
intake form (`inquiries/<customer-slug>-<rfq_reference>.intake.txt`) and each
ingested bid record and selection record
(`sourcing/<event-id>/<supplier-slug>.bid.txt`, `decision.txt`). All of it
lives on the third private page, **in Claude Code and in Cowork alike**
whenever the artifact tools exist, so a new chat with no project and nothing
attached picks up where the last one stopped. The three block headings are
unchanged on the page. A line that is closed out (an RFQ quoted, declined or
withdrawn; an event decided and closed by the buyer) moves to `## Closed` with
its date, and its files are dropped 90 days later. A Closed line reads
`- <reference> | <state> <close date>`; the close date is the first date after
the reference.

**Finding it**, in this order, every time a skill reads or writes one of the
three blocks:

1. **The page.** `find`'s `setup_page_first` step brings it in when it exists:
   `install --kind work`, then the blocks are at `work_path` and the files
   beside it.
2. **An older block**: no page, but a block kept in memory
   (`CLAUDE.local.md` in Claude Code, the project's memory in Cowork).
   Read it. On this skill's next write, move it: `migrate --from <that file>
   --company <company>`, publish, check `saved`, then say *"Moved your open
   RFQs and supplier tracker to your Open work page. The old copy in [where]
   is untouched; you can delete it."* Never delete or keep writing to the old
   copy. A line whose intake file cannot be found keeps `file: missing`; ask
   for the RFQ when it is resumed.
3. **A table the person pastes.** Never reconstruct a send history.
4. **Nothing found**: ask the person.
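
The four steps are a first-match lookup in which only the older block triggers
a move. A minimal sketch, with hypothetical names and `None` standing for a
source that was not found:

```python
from typing import NamedTuple, Optional


class OpenWork(NamedTuple):
    """Hypothetical result type for the lookup."""
    source: str
    text: Optional[str]
    migrate_on_next_write: bool


def find_open_work(page: Optional[str], memory: Optional[str],
                   pasted: Optional[str]) -> OpenWork:
    # Compare with None so that an existing but empty page still wins.
    if page is not None:
        return OpenWork("page", page, False)
    if memory is not None:
        # Read it now; move it to the page on the next write, never delete it.
        return OpenWork("older block", memory, True)
    if pasted is not None:
        return OpenWork("pasted table", pasted, False)
    return OpenWork("ask", None, False)
```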

**More than one `Plant setup:` page and no company named: ask which plant
before reading any page.** A company's open work is the page titled exactly
`Open work: <company>`, the same company string as its setup page. Never merge
two companies' open work. No setup page at all: create the Open work page
anyway, titled from the company the person names; if they name none, ask.
Never title it "unnamed plant".
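
Choosing the page title can be sketched with exact strings. The function
name is hypothetical, and `named` is the company the person named, the same
company string as its setup page where there is one.

```python
from typing import Iterable, Optional

SETUP_PREFIX = "Plant setup: "
WORK_PREFIX = "Open work: "


def work_page_title(titles: Iterable[str],
                    named: Optional[str]) -> Optional[str]:
    """Return the exact Open work title, or None when the person must be asked."""
    companies = [t[len(SETUP_PREFIX):] for t in titles
                 if t.startswith(SETUP_PREFIX)]
    if named:
        return WORK_PREFIX + named
    # No company named: only a single setup page settles the question.
    return WORK_PREFIX + companies[0] if len(companies) == 1 else None
```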

**Writing** needs no approval gate: it is the person's working record, not
plant configuration, and the gates inside each workflow are unchanged.
Change one block, or one entry in it, with

    python3 -I <this skill's folder>/../../shared/scripts/plant_setup.py put --block "<block>" --entry <reference or event id> --text-file <file holding the new text> [--company "<company>"] --by <skill>

(`--remove` drops the entry). Every other block and every other file is left
byte for byte. Write an intake form or bid record as a `.txt` file at the path
its line names, under `work_path`'s folder. Then save the page in the same
turn: `put` prints `after_any_change` (prune, render, read the page just before
publishing, publish, read every file back, `saved`). A first save publishes
without a URL, titled as `render` prints. If the publish is refused because a
newer version exists, re-read the page, `install` it, re-run only this run's
`put` and publish again. Never force the publish. After two refusals, stop and
print the block, marked not saved.
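
The refusal rule is an optimistic-concurrency retry. In this sketch every name
is hypothetical: the three callables stand in for the real `put` command, the
publish call and the re-read plus `install` step, and `NewerVersion` stands in
for however the refusal is actually reported.

```python
from typing import Callable

MAX_REFUSALS = 2


class NewerVersion(Exception):
    """Hypothetical signal: publish refused because a newer version exists."""


def put_and_publish(put: Callable[[], None], publish: Callable[[], None],
                    reinstall: Callable[[], None]) -> bool:
    """Return True once published, False after two refusals."""
    put()
    refusals = 0
    while True:
        try:
            publish()  # never forced
            return True
        except NewerVersion:
            refusals += 1
            if refusals == MAX_REFUSALS:
                return False  # caller prints the block, marked not saved
            reinstall()  # re-read the newer page and install it
            put()        # re-apply only this run's change on top of it
```

Re-applying the one `put` on top of the newer copy leaves every other block
and every other file byte for byte. A `True` result still needs the read-back
and the `saved` check.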

**The skill's own result is what opens, never a memory page.** The person
sees the artifact published last. When a run publishes its own result (a
dashboard, a register, a report page) and also saves one of the three pages,
save the page first and publish the result last. Where the order can't be kept
(a first run that needs the result's URL for `## Dashboards`), finish by opening
the result (`Artifact` action `open` with its URL, or the same call in
`mcp__claude-artifacts__*`) and end the reply with the result's link. Never end
on the setup, rates or Open work page unless saving it was the whole request.
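
For a run that publishes its own result, the ordering can be written out as a
short plan. A minimal sketch; the function, its parameters and the step labels
are hypothetical:

```python
from typing import List


def publish_plan(saves_page: bool, page_needs_result_url: bool) -> List[str]:
    """Hypothetical helper: order the steps so the result is seen last."""
    if not saves_page:
        return ["publish result"]
    if page_needs_result_url:
        # The page save must follow the result, so reopen the result to finish.
        return ["publish result", "save page", "open result"]
    return ["save page", "publish result"]
```

Every plan ends on the result, never on a memory page.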

**Say "saved to your Open work page" only after `saved` returned `ok: true` in
this run.** Otherwise print the block (and the form) in the reply, marked
*Not saved to your Open work page: [reason]*. Example: *"Saved the sourcing
tracker to your Open work page."*

**No artifact tools, or a call refused:** write the blocks to `CLAUDE.local.md`
at the workspace root (Claude Code) and the files to `plant-setup/open-work/`
beside the task, and say once that they last only as long as that folder. If
the workspace is a git repository and `CLAUDE.local.md` is not ignored, add it
to `.gitignore` and say so. **Never** write them to the export folder, a shared
or synced folder, or a file a repository commits.
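
One way to do the ignore check is `git check-ignore -q`, which exits 0 for an
ignored path and 1 for one that is not. The function names are hypothetical,
and the sketch assumes the workspace root is also the repository root.

```python
import subprocess
from pathlib import Path
from typing import Callable

MEMORY_FILE = "CLAUDE.local.md"


def git_ignores(root: Path, name: str) -> bool:
    """Ask git itself, so that patterns and global excludes count."""
    code = subprocess.run(["git", "check-ignore", "-q", name], cwd=root).returncode
    if code not in (0, 1):
        raise RuntimeError(f"git check-ignore failed with exit code {code}")
    return code == 0


def ensure_ignored(root: Path,
                   is_ignored: Callable[[Path, str], bool] = git_ignores) -> bool:
    """Return True when .gitignore was changed, so the reply can say so."""
    # Assumption: the workspace root is the repository root.
    if not (root / ".git").exists() or is_ignored(root, MEMORY_FILE):
        return False
    gitignore = root / ".gitignore"
    text = gitignore.read_text(encoding="utf-8") if gitignore.exists() else ""
    if text and not text.endswith("\n"):
        text += "\n"  # do not join the new entry onto the last one
    gitignore.write_text(text + MEMORY_FILE + "\n", encoding="utf-8")
    return True
```

A `.gitignore` entry does not untrack a file git already tracks. A tracked
`CLAUDE.local.md` is a file the repository commits, so the blocks do not go
there.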

## Who said yes is asked, never inferred

An approval, a decision, a confirmed rate or a selection record carries **the
name the person gave**. It is never taken from the session account, an email
address, git config, the operating-system user, or a file's metadata, because
the person at the keyboard is often not the person whose name belongs on a
quote release or a supplier award.

If the name has not been given in the conversation, **ask once**, in the same
turn as the request for the yes: *"Who should I record as approving this?"*
If they decline, record `not given` and say so. Never fill it in.
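
A minimal sketch of the rule, in which `approver_name` and the `ask` callable
are hypothetical and `ask` returns the name given, or `None` when the person
declines:

```python
from typing import Callable, Optional

QUESTION = "Who should I record as approving this?"


def approver_name(given: Optional[str],
                  ask: Callable[[str], Optional[str]]) -> str:
    """Hypothetical helper: the name comes from the conversation or nowhere."""
    name = (given or "").strip()
    if not name:
        # Ask once. None means the person declined.
        name = ask(QUESTION)
    return "not given" if name is None else name
```

The function takes no account, environment or file argument, so it has nothing
to infer a name from.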

## A system the profile lists as file-based is not "waiting to be connected"

When the `### Systems` section says a system is `file`, that is the plant's
decision, recorded at onboarding. A skill working from that system's exports
says so (*"NetSuite: from the export, per your profile"*) and does **not**
tell the person it "needs authorising" or give connector setup steps, unless
they ask how to connect it. Where data a connector would have supplied is
missing, name the export or document that would supply it.

A system the profile lists as `live` that turns out not to be live this
session is different: say it is not live right now, and give its setup row
from `../skills/custom-connector/reference/known-systems.md`, word for word.
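
The two cases side by side, as a sketch. `system_note` and its parameters are
hypothetical, `setup_rows` is assumed to hold the rows already read from
`known-systems.md`, and the "not live" wording is illustrative.

```python
from typing import Mapping, Optional


def system_note(name: str, mode: str, live_now: bool,
                setup_rows: Mapping[str, str]) -> Optional[str]:
    """Hypothetical helper: what to say about a system, or None for nothing."""
    if mode == "file":
        # The plant's decision: no mention of authorising or connecting.
        return f"{name}: from the export, per your profile"
    if mode == "live" and not live_now:
        # Assumption: setup_rows holds the rows verbatim, keyed by system name.
        return f"{name} is not live right now.\n{setup_rows[name]}"
    return None
```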
