# Scheduling — what the plugin provides, and what it does not

Chain 3 is the only chain designed to run on a schedule, and the reason it
matters is simple: the morning report is rewritten overnight so it exists before
anyone asks for it. That is the plugin's clearest demonstration of its own
concept.

**A plugin cannot schedule itself.** It ships skills — markdown that shapes how
Claude works — not a running process. Nothing inside this repository can wake up
at 4am. Pretending otherwise is how a plant ends up believing a report is being
produced when nothing is producing it.

So the responsibility splits, and both halves have to hold:

| Side | Responsibility |
|---|---|
| **The plugin provides** | A run that is safe to execute unattended: it asks nobody anything, it is idempotent, and it reports its own gaps rather than stalling on them |
| **The host provides** | The trigger — whatever wakes a Claude session on a cadence |

---

## What "safe to execute unattended" actually requires

It requires three properties, and each is a real constraint on how the skills
are written.

**It asks nobody anything.** There is no one at 4am to answer. Where an
attended run would ask (which date range, which export to use when several are
present), the unattended run takes the production-day range from the
`## Plant context` block and says which it used. A run that blocks on a question
produces no report at all, and no report is worse than a partial one, because
nobody finds out until the meeting.
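
The skills are markdown, not code, but the rule can be sketched as a function. A
minimal sketch, taking the site's day boundary (07:00 here) from
the `## Plant context` block:

```python
from datetime import datetime, time, timedelta

# Sample value standing in for the boundary in the Plant context block.
DAY_START = time(7, 0)


def range_note(now, day_start):
    """Describe yesterday's production day and the source of its range."""
    start = datetime.combine(now.date() - timedelta(days=1), day_start)
    end = start + timedelta(days=1)
    return (
        f"Production day {start:%Y-%m-%d %H:%M} to {end:%Y-%m-%d %H:%M} "
        "(boundary from Plant context)"
    )


print(range_note(datetime(2025, 3, 11, 4, 0), DAY_START))
# Production day 2025-03-10 07:00 to 2025-03-11 07:00 (boundary from Plant context)
```

With this boundary, a 4am run and a 6:15am run on the same morning resolve to
the same range, and both state where it came from.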

**It is idempotent.** A re-run for the same production day rewrites that day's
report rather than appending a second one. Someone will re-run it, either after
a late export lands or because the first run was mistrusted, and two reports for
one day are worse than one, because now the meeting argues about which is right.
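
One common way to get this property is to key the output on the production day
rather than on the time of the run. A minimal sketch that names a file after
the day record's key, `<site>_<YYYY-MM-DD>`; the `write_report` helper is
hypothetical, not something the plugin ships:

```python
import os
import tempfile
from datetime import date
from pathlib import Path


def write_report(report_dir, site, production_day, body):
    """Write the single report for a production day, replacing any earlier one."""
    report_dir.mkdir(parents=True, exist_ok=True)
    # File name derived only from the site and the date.
    target = report_dir / f"{site}_{production_day.isoformat()}.html"
    staging = target.with_suffix(".tmp")
    staging.write_text(body, encoding="utf-8")
    # Rename over the target so a reader never opens a half-written report.
    os.replace(staging, target)
    return target


with tempfile.TemporaryDirectory() as tmp:
    reports = Path(tmp)
    write_report(reports, "Fairview", date(2025, 3, 10), "first run")
    latest = write_report(
        reports, "Fairview", date(2025, 3, 10), "re-run after late export"
    )
    names = sorted(path.name for path in reports.iterdir())
    final_text = latest.read_text(encoding="utf-8")

print(names)       # ['Fairview_2025-03-10.html']
print(final_text)  # re-run after late export
```

A run timestamp in the name would break the property: every re-run would then
leave another report behind.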

**It reports gaps rather than failing on them.** If last night's export did not
land, the run still completes and says so at the top. A missing export is a
finding, not an exception. Silence, stale data, and a crashed run all read the
same way to a supervisor at 6am: nothing to look at.
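
Treating a gap as a finding can be sketched as collecting gaps into lines that
are placed above the report sections (directly under any safety block, and
first when there is none). The export names and the banner wording are sample
data made for illustration:

```python
from datetime import datetime


def gap_findings(landed_at):
    """Turn missing exports into report lines instead of exceptions."""
    findings = []
    for name, stamp in sorted(landed_at.items()):
        if stamp is None:
            findings.append(f"MISSING: {name} export did not land")
    return findings


def render_report(landed_at, sections):
    """Always return a page, with any gaps listed above the sections."""
    return "\n".join(gap_findings(landed_at) + sections)


# Hypothetical export names and landing times.
landed = {"downtime": None, "output": datetime(2025, 3, 11, 1, 30)}
page = render_report(landed, ["Output section"])
print(page)
# MISSING: downtime export did not land
# Output section
```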

Underneath these properties, **the approval-gate posture is what makes this safe
at all.** Chain 3 writes to no system of record: it reads and produces a page.
It is the only chain with no approval gate, and that is precisely why it is the
only one that may run unattended, since a gate needs a person present to
approve. No other chain in this build should ever be scheduled.
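
Stated as a predicate, the rule is short. A minimal sketch of a check a host
could apply before scheduling anything; the `Chain` record, its field names, and
the second chain are hypothetical:

```python
from dataclasses import dataclass


@dataclass(frozen=True)
class Chain:
    """Hypothetical description of a chain; not a plugin data structure."""

    name: str
    writes_system_of_record: bool
    has_approval_gate: bool


def may_run_unattended(chain):
    """Allow scheduling only for a read-only chain with nothing to approve."""
    return not chain.writes_system_of_record and not chain.has_approval_gate


chain_3 = Chain("Chain 3", writes_system_of_record=False, has_approval_gate=False)
# Hypothetical stand-in for any gated chain.
gated = Chain("gated chain", writes_system_of_record=True, has_approval_gate=True)

print(may_run_unattended(chain_3))  # True
print(may_run_unattended(gated))    # False
```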

## How a plant actually schedules it

Any mechanism that starts a Claude session on a cadence works. The plugin does
not care which, and does not ship one:

- **Claude Code's own scheduling**, where the customer runs Claude Code and it
  is available to them
- **The operating system** — cron, systemd timers, Task Scheduler — invoking
  Claude headlessly against a prompt like *"run the morning production report
  for yesterday"*
- **A person**, which is a legitimate answer. Saying "morning report" at 6:15am
  produces the same artifact. It costs the supervisor two minutes rather than
  the ninety they typically spend assembling it by hand, and it is where
  most plants will start

The plugin's job is to make all three produce the same output. That is what
idempotence and the no-questions rule buy.
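
For the operating-system route, the host's half can be as small as one crontab
line. A minimal sketch that builds such a line, assuming Claude Code's
non-interactive `-p` flag is what the site uses; the binary path, working
directory, and log file are hypothetical and will differ per plant:

```python
import shlex

PROMPT = "run the morning production report for yesterday"


def crontab_line(hour, workdir, binary, prompt, log):
    """Build a crontab entry that starts a headless session once a day."""
    # Assumption: `-p` runs the prompt non-interactively and exits.
    call = shlex.join([binary, "-p", prompt])
    command = f"cd {shlex.quote(workdir)} && {call} >> {shlex.quote(log)} 2>&1"
    # cron treats a bare % in the command field as a newline, so escape it.
    command = command.replace("%", "\\%")
    return f"0 {hour} * * * {command}"


# Hypothetical paths; an absolute binary path avoids relying on cron's PATH.
line = crontab_line(
    4, "/srv/plant-reports", "/usr/local/bin/claude", PROMPT, "morning-report.log"
)
print(line)
```

The snippet only prints the line. Installing it, and making sure the session is
authenticated and permitted to read the exports without prompting, remains the
host's job.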

## What a skill may claim

**A skill may say it is safe to run unattended.** It may describe the run as
overnight, because that is the intended cadence and it shapes correct behavior —
the production-day boundary, the freshness banner, the fallback date range.

**A skill may not claim it schedules itself, or report a scheduled run as having
happened.** "Chain 3 runs this overnight" describes the design. "I have
scheduled the morning report" would be false, and no skill says it.

**A skill may say the dashboard was updated**, but only when the publish
call returned a URL in that same run, per `live-dashboard.md`. That is a
statement about a call that ran. It is still never a statement about a
schedule: *"Updated the Operations Command Center"* is allowed after a
successful publish; *"the dashboard will update every morning"* is not, because
nothing in the plugin makes that happen.
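
The "same run" condition is the easy half to miss: a URL left over from
yesterday does not count. A minimal sketch that takes the current run, the run
that made the publish call, and the URL that call returned:

```python
def dashboard_claim(current_run, publish_run, url):
    """Return the only statement this run's own publish result supports."""
    if publish_run == current_run and url:
        return f"Updated the Operations Command Center: {url}"
    # No call, no URL, or a URL from an earlier run: make no update claim.
    return "The dashboard was not updated."


# Placeholder identifiers and URL.
url = "https://example.com/dashboard"

print(dashboard_claim("run-2", "run-2", url))
# Updated the Operations Command Center: https://example.com/dashboard
print(dashboard_claim("run-3", "run-2", url))
# The dashboard was not updated.
```

Neither branch can produce a sentence about future mornings, because the
function's only inputs describe the current run and a call that already ran.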

**Whether a scheduled, unattended session can publish at all is unverified.**
No scheduled run has been observed publishing or updating an artifact. So the
pulse checks for the publish tools on every run, and when they are absent it
falls back to the page in the conversation and says the dashboard was not
updated. A skill never claims that a scheduled run published anything; only
that run's own tool results can say so.
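
The check-then-fall-back behavior can be sketched as follows, with a function
standing in for the publish step when the session has the publish tools, and
`None` when it does not:

```python
def deliver(page, publish_step):
    """Publish when the session can, otherwise keep the page in the conversation."""
    # Check on every run; never assume an earlier session's tools.
    url = publish_step(page) if publish_step is not None else None
    if url:
        return {"where": "dashboard", "url": url, "updated": True}
    # Tools absent, or no URL returned: show the page and report no update.
    return {"where": "conversation", "page": page, "updated": False}


without_tool = deliver("report page", None)
# A stub stands in for the publish step; the URL is a placeholder.
with_tool = deliver("report page", lambda _: "https://example.com/d")

print(without_tool["where"], without_tool["updated"])  # conversation False
print(with_tool["where"], with_tool["updated"])        # dashboard True
```

Checking at run time means the behavior stays correct whichever way the open
question about unattended publishing is eventually answered.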

If a customer asks the plugin to schedule something, the honest answer is this
file: here is what the run needs, here is how to trigger it on your side.
