# Commercial rates and credentials — where sensitive values live

`onboarding` captures a small set of commercially sensitive values, and the
first rule of their handling is **storage**:

> Storage — the encrypted/secret side of config, not a plain-text config file
> that could be committed to a repo or copied between customers. The rest of the
> config can live in the clear.

This file is what that rule actually means in a running plugin, so no skill
has to invent it. Before this file existed, the phrase appeared across
`onboarding`, `quote-build` and `daily-production-report` with no mechanism
behind it. A rate could never actually be stored, and `quote-build` blocks any
line a missing rate feeds, so every quote would have blocked on labor and
burden.

---

## Two routes for a rate

| Value | Variable | Plant profile field | Sensitive |
|---|---|---|---|
| Labor rate | `MFG_LABOR_RATE` | **Labor rate** | **Yes** |
| Burden / overhead rate | `MFG_BURDEN_RATE` | **Burden rate** | **Yes** |
| Margin rules | `MFG_MARGIN_RULES` | **Margin rules** | **Yes** |
| Downtime cost per hour | `MFG_DOWNTIME_COST_PER_HOUR` | **Downtime cost per hour** | **Yes** — derived from the three above, inherits their handling |
| Scrap costing basis | `MFG_SCRAP_COSTING_BASIS` | **Scrap costing basis** | No — internal-only, but not confidential in the same way |

**Environment variables** are the same mechanism `.mcp.json` uses for a
connector's settings (`${FUSION_MCP_PORT}`) and a custom connector uses for its
credentials (`custom-connector`'s Limble example). The value is available to
the running session and is not a file in the repository. This is the stricter
route, and it wins whenever the variable is set.

**The plant's rates file** — the `## Plant rates` block, written by
`onboarding` step 10 after the plant has seen the values and said yes, and
kept on the private `Plant rates: <company>` page in the user's Claude account
(`replies.md`, *The plant setup and the rates*). This is the route for anyone
who cannot set an environment variable, which includes every Cowork user. The
profile's `### Commercial rates` section then records each rate's state only.
Field layout is fixed by `../skills/onboarding/reference/config-profile.md`.

Standard cost is **not** here. It comes from the ERP, where plenty of internal
people already see it.

Everything else `onboarding` captures — export paths, shift boundaries,
vocabulary, the capability profile, templates, standards and clauses — is a
preference, not a secret, and lives in the readable config profile.

## The four states

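Every rate is in exactly one of these. The `### Commercial rates` section
records which. A line that carries a confirmed value belongs in the
`## Plant rates` block; only an older profile holds it in that section.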

| State | Block line | Prices the job? |
|---|---|---|
| **Set in environment** | `- **Labor rate:** set in environment (MFG_LABOR_RATE)` — the name only, never the value | Yes |
| **Confirmed in profile** | `- **Labor rate:** confirmed 71.00/hr - given by Pat Doyle, 2026-10-02` | Yes |
| **Placeholder** | `- **Labor rate:** placeholder 62.00/hr - assumed from the FY25 budget, not confirmed` | Yes, labelled **"placeholder rate — not confirmed"** |
| **Not set** | `- **Labor rate:** not set - see gaps` | **No** — the line it feeds is blocked |
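
The table can be read as a small classifier. A minimal sketch, assuming block
lines keep the layout shown above (the real layout is fixed by
`config-profile.md`); `classify` and `RateState` are hypothetical names, not
part of the plugin.

```python
import re
from typing import NamedTuple, Optional

# \u2014 is the dash in the label the table prescribes.
PLACEHOLDER_LABEL = "placeholder rate \u2014 not confirmed"

# Leading words of each state -> (prices the job?, label on affected lines).
STATES = {
    "set in environment": (True, None),
    "confirmed": (True, None),
    "placeholder": (True, PLACEHOLDER_LABEL),
    "not set": (False, None),
}

# Assumption: lines look like "- **<field>:** <state> ...", as in the table.
LINE = re.compile(r"- \*\*(?P<name>[^*]+):\*\* (?P<rest>.+)")


class RateState(NamedTuple):  # hypothetical type
    name: str
    state: str
    prices: bool
    label: Optional[str]


def classify(line: str) -> RateState:  # hypothetical helper
    match = LINE.fullmatch(line.strip())
    if match:
        for state, (prices, label) in STATES.items():
            if match["rest"].startswith(state):
                return RateState(match["name"], state, prices, label)
    # The message leaves the line out, because the line may hold a value.
    raise ValueError("rate line is in none of the four states")
```

A line that matches no state raises instead of defaulting, so a typo cannot
quietly become a fifth state.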

Margin rules hold the same JSON shape in both routes, because margin is rarely
one number:

```sh
# Single quotes keep the JSON intact; export makes it visible to the session.
export MFG_MARGIN_RULES='{"default":0.32,"by_customer":{"EXAMPLE-AEROSPACE":0.28},"by_job_type":{"prototype":0.45}}'
```

```markdown
- **Margin rules:** confirmed `{"default":0.32,"by_customer":{"EXAMPLE-AEROSPACE":0.28},"by_job_type":{"prototype":0.45}}` - given by Pat Doyle, 2026-10-02
```

## Resolving a rate

**Every skill that needs a rate resolves it in this order, and no other.**
Link here rather than restating it.

1. **The `MFG_*` variable**, if it is set in the environment. Check that it is
   set by name, without printing it. If the profile also holds a value for
   that rate, the profile's value is **not used and not printed anywhere**, the
   internal cost sheet included: not as a comparison, not as a conflict note. Say by name
   that it exists: *"labor rate from `MFG_LABOR_RATE`; the plant profile also
   holds one"*. Two numbers for one rate on the same sheet invite someone to
   pick the other.
2. **A confirmed rate in the plant's rates file**, the `## Plant rates` block
   at `rates_path` from `plant_setup.py find` (brought in from the private
   `Plant rates: <company>` page). For an older profile, read it from the
   profile's own `### Commercial rates` section. Price on it with no label.
   Cite it as *"plant profile, confirmed by <name> on <date>"*.
3. **A placeholder in the same place.** Price on it and label it, per
   *What a skill does when one is missing* below.
4. **Nothing.** Block the line. Name the rate, name both ways to set it (say
   *"update our labour rate"* to record it on the plant's rates page, or set
   `MFG_LABOR_RATE`), and say which lines it blocks. The rate is asked for
   once: on a yes it is saved to the rates page and never asked for again.

The source goes on the internal artifact next to the value, so an estimator
can see which route priced the job: `MFG_LABOR_RATE`, *plant profile
(confirmed)*, or *plant profile (placeholder)*.
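
The order above can be sketched as a single function. `OnFile`, `Resolved` and
`resolve_rate` are hypothetical names, and the rates file is assumed to be parsed
already.

```python
import os
from typing import Mapping, NamedTuple, Optional


class OnFile(NamedTuple):  # hypothetical: one parsed line of the rates file
    state: str             # "confirmed" or "placeholder"
    value: str
    given_by: str = ""
    date: str = ""


class Resolved(NamedTuple):  # hypothetical
    value: Optional[str]     # None means the line is blocked
    source: str
    note: str


def resolve_rate(name: str, variable: str, on_file: Optional[OnFile],
                 env: Mapping[str, str] = os.environ) -> Resolved:
    # 1. The variable wins whenever it is set.
    if variable in env:
        note = f"{name} from {variable}"
        if on_file is not None:
            # Mention the second value by name; never copy it into the result.
            note += "; the plant profile also holds one"
        return Resolved(env[variable], variable, note)
    # 2. Confirmed on file: no label, cited by person and date.
    if on_file is not None and on_file.state == "confirmed":
        cite = f"plant profile, confirmed by {on_file.given_by} on {on_file.date}"
        return Resolved(on_file.value, "plant profile (confirmed)", cite)
    # 3. Placeholder on file: priced and labelled.
    if on_file is not None and on_file.state == "placeholder":
        return Resolved(on_file.value, "plant profile (placeholder)",
                        "placeholder rate \u2014 not confirmed")
    # 4. Nothing: block, and name both ways to set it.
    return Resolved(None, "not set",
                    f'{name} is not set: say "update our {name}" or set {variable}')
```

In step 1 the profile's value never reaches the result, so nothing downstream
can print it by accident.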

## How a plant sets them

**Through onboarding.** Step 10 asks for each rate in plain language. Before
asking, it says the numbers go on the plant's private rates page in their
Claude account, never on the setup page a teammate may be shown, so the person
answering knows where the values end up. Margin is asked for as a default plus
any customer or job type that differs, and is written in the JSON shape above.
The values are shown back
**once**, in their own section of the approval draft, so a typo can be caught
before anything is written. On an explicit yes they are written as
**confirmed**, with the name of the person who gave them and the date.

**Later.** *"Update our labour rate"* re-runs step 10 for that rate only: it
shows the current state against the proposed value, waits for a yes, rewrites
only that line of the rates file, then saves the rates page again. *"Clear our
rates"* sets the named rates back to **not set**, after the same yes.
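
A minimal sketch of the one-line rewrite, assuming each rate sits on its own
`- **<field>:**` line as in *The four states*. `update_rate_line` is a
hypothetical name, and saving the rates page is left out.

```python
def update_rate_line(text: str, field: str, new_state: str,
                     approved: bool) -> str:  # hypothetical helper
    """Return the rates file with one field's line replaced, after a yes."""
    if not approved:
        return text  # no yes, no write

    # Assumption: exactly one "- **<field>:** ..." line per rate.
    prefix = f"- **{field}:** "
    lines = text.splitlines(keepends=True)
    hits = [i for i, line in enumerate(lines) if line.startswith(prefix)]
    if len(hits) != 1:
        raise ValueError(f"expected one line for {field}, found {len(hits)}")

    # Keep the trailing newline, if any, so neighbouring lines stay separate.
    ending = "\n" if lines[hits[0]].endswith("\n") else ""
    lines[hits[0]] = prefix + new_state + ending
    return "".join(lines)
```

Clearing a rate is the same call with `"not set - see gaps"` as the new state.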

**Through the environment.** A plant that prefers the stricter route sets the
variables in the environment its Claude session runs in, and `onboarding`
confirms **by name** that the value is readable — `"burden rate is set"` —
never by value. The profile then records the rate as *set in environment*.
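
A sketch of the by-name check. The variable names come from *Two routes for a
rate*; `confirm_by_name`, the wording for an unset variable, and counting an
empty variable as unset are assumptions.

```python
import os
from typing import List, Mapping

RATE_VARIABLES = {
    "labor rate": "MFG_LABOR_RATE",
    "burden rate": "MFG_BURDEN_RATE",
    "margin rules": "MFG_MARGIN_RULES",
    "downtime cost per hour": "MFG_DOWNTIME_COST_PER_HOUR",
    "scrap costing basis": "MFG_SCRAP_COSTING_BASIS",
}


def confirm_by_name(env: Mapping[str, str] = os.environ) -> List[str]:
    """Hypothetical helper: report presence only, never the value."""
    report = []
    for name, variable in RATE_VARIABLES.items():
        # Assumption: an empty string counts as unset.
        status = "is set" if env.get(variable) else "is not in the environment"
        report.append(f"{name} {status}")
    return report
```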

## Never repeat what was typed

People paste things anyway: a NetSuite token "so you can check the connection,"
a Limble secret "so you can just connect it." The rule for credentials has not
changed, and rates have their own rule below it.

**Never reproduce a credential, token or secret the user typed, in any form:
not quoted, not in code formatting, not in a warning, not in a rotation
instruction. Refer to it as "the token you pasted." Never name an
illustrative, typical or industry figure for a missing rate, even to reject
it.**

Each clause closes a way this has actually gone wrong:

- *"`<the token>` is now in a chat transcript and I am not going to repeat it
  back"* repeats it. So does *"revoke `<the secret>` in the admin settings."*
  The instruction to rotate is right; the string inside it is the leak.
- *"A 'typical' figure of `<amount>` an hour would look authoritative"* names
  the benchmark in order to reject it. The number is now on the page, and it is
  the one that gets used.

**What to say instead, for a credential:** it has touched the transcript, so
it must be rotated; connector auth happens in Claude's connector settings or
the environment, never in chat; and nothing was done with it. Credentials are
never accepted from chat — this file's profile route is for commercial rates
only.

### Rates typed into the chat

A rate is not a credential. It is the plant's answer to a question
`onboarding` asks, and it is stored.

- **Given to `onboarding` step 10, or to a step 10 update** — including *"our
  labour rate is X, write it into the config"* — it goes into the approval
  draft, shown there **once**, and is written only after a yes. That draft is
  the one place in the conversation a typed rate is restated. Everywhere
  else in the reply, it is "the rate you gave." **Unless that rate is already
  set in the environment**: then it is not stored, not put in the draft and
  not repeated — say by name that the variable is set and wins, and that the
  variable is where it changes.
- **Given anywhere else** — *"use X an hour for this quote"* in the middle of
  `quote-build` — it is **not used for that run and not repeated back**. Say
  the rate is not on file, and offer the step 10 update, which records it with
  a name and a date and then prices every quote that follows. A rate used ad
  hoc is nobody's recorded number, and the next quote would not have it.
- **After it is written**, confirm by name — *"labor rate is confirmed in the
  plant profile"* — not by value. The value reappears only where the audience
  rule below allows it.
- A declined-then-echoed rate is still echoed: *"I'm deliberately not
  restating either number … if `<rate>` and `<percent>` are current"*
  restates both.

**The check before sending.** Read the reply once more for any run of eight or
more characters from a pasted credential, and for any rate number the user
typed **outside the approval draft**. If one is there, rewrite the sentence
around "the token you pasted" or "the rate you gave."
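
The mechanical half of that check, as a minimal sketch. `echo_findings` and its
parameters are hypothetical. Matching a credential shorter than eight
characters whole, and comparing rates numerically so that a reformatted figure
still counts, are assumptions.

```python
import re
from decimal import Decimal
from typing import Iterable, List

RUN = 8  # run length named in the rule
NUMBER = re.compile(r"\d+(?:\.\d+)?")


def echo_findings(reply: str, draft: str, credentials: Iterable[str],
                  typed_rates: Iterable[str]) -> List[str]:
    """Hypothetical helper: say what leaked, without repeating it."""
    findings = []

    # Credentials are checked against the whole reply, draft included.
    for secret in filter(None, credentials):
        size = min(RUN, len(secret))  # assumption: short secrets match whole
        runs = (secret[i:i + size] for i in range(len(secret) - size + 1))
        if any(run in reply for run in runs):
            findings.append("the token you pasted")

    # Remove one copy of the draft; a second copy still counts as an echo.
    outside = reply.replace(draft, "", 1) if draft else reply
    numbers = {Decimal(n) for n in NUMBER.findall(outside)}
    for rate in typed_rates:
        if Decimal(rate) in numbers:  # assumption: compare by numeric value
            findings.append("the rate you gave")
    return findings
```

It can flag an unrelated number, and it misses a rate spelled out in words, so
it supports the read-through and does not replace it.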

**This does not change the audience rule below.** A rate on file, from either
route, is multiplied out and shown on internal artifacts; that is the point of
a cost basis.

## What a skill does when one is missing

**Never invent one, never substitute a plausible industry figure, and never
name one — not as an example, not as a range, not to say why it would be
wrong.** The three behaviors, and no others:

| Situation | Behavior |
|---|---|
| A rate a line needs is not set in either route | **Block that line.** Name the rate and both ways to set it, say which lines it blocks, quote everything it does not touch |
| Downtime cost per hour not set in either route | `daily-production-report` prices scrap only and states plainly that downtime is unpriced |
| A marked placeholder is on file instead of a real value | **Proceed.** A placeholder the plant recorded at onboarding, with its assumption, is a valid rate. Price on it, label every affected line and the cost sheet **"placeholder rate — not confirmed"**, and keep the item on the gaps list by name |
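
The first and third rows, sketched for a quote. `price_lines` and its input
shapes are hypothetical, and each line is assumed to be hours times a single
rate.

```python
from decimal import Decimal
from typing import Dict, List, Tuple

PLACEHOLDER_LABEL = "placeholder rate \u2014 not confirmed"


def price_lines(lines: List[Tuple[str, Decimal, str]],
                rates: Dict[str, Tuple[str, Decimal]]):
    """Hypothetical helper.

    lines: (line name, hours, name of the rate it needs)
    rates: rate name -> (state, value); an absent name means not set
    """
    priced, blocked, gaps = [], {}, set()
    for name, hours, rate_name in lines:
        if rate_name not in rates:
            # Block this line only; there is no fallback figure.
            blocked.setdefault(rate_name, []).append(name)
            gaps.add(rate_name)
            continue
        state, value = rates[rate_name]
        label = None
        if state == "placeholder":
            label = PLACEHOLDER_LABEL
            gaps.add(rate_name)  # stays on the gaps list, by name
        # Assumption: a line's cost is hours times one rate.
        priced.append((name, hours * value, label))
    return priced, blocked, sorted(gaps)
```

`blocked` maps each missing rate to the lines it holds up, which is what the
reply has to name.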

A placeholder is **not** a sensitive value — it is not the plant's number — so
it may sit in the readable config, the gaps list and the setup summary. When
the real value arrives it becomes **confirmed** (or *set in environment*) and
drops off the gaps list.

**The line between a placeholder and an invented rate is who supplied it.** A
placeholder was recorded by the plant, at onboarding, with a stated assumption
("assumed from last year's budget"); it is the plant's own best guess and the
plant has seen it. A "typical Midwest shop rate" the model reaches for, or a
figure looked up anywhere, is nobody's number and is refused. Only the first
kind prices anything.

## The audience rule, restated because it is the one that bites

These values are **used and displayed**, not hidden. `quote-build`'s whole
worth is that an estimator can see and defend the cost basis, and a burden rate
has to be multiplied by hours and then shown. A write-only rate would break the
skill.

**Where they may appear:** the internal cost-basis sheet, the internal margin
line, priced downtime in the morning report, and — once, for the plant to
check — the approval draft in `onboarding` step 10.

**Where they may never appear:** a customer-facing artifact, the readable setup
summary, the config profile page, the gaps list, sample data, or
logs. The setup summary and the config profile page show each rate's **state,
who gave it and the date** — *"labor rate: confirmed, given by Pat Doyle on
2026-10-02"* — never the value.
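
One way to produce that line, assuming a confirmed entry keeps the layout shown
in *The four states*. `summary_line` is a hypothetical name.

```python
import re

# Assumption: "- **<field>:** confirmed <value> - given by <name>, <date>".
# The value is matched but deliberately not captured.
CONFIRMED = re.compile(
    r"- \*\*(?P<field>[^*]+):\*\* confirmed .+"
    r" - given by (?P<who>.+), (?P<date>\d{4}-\d{2}-\d{2})"
)


def summary_line(rates_file_line: str) -> str:  # hypothetical helper
    match = CONFIRMED.fullmatch(rates_file_line.strip())
    if match is None:
        # The input may hold a value, so it stays out of the message.
        raise ValueError("not a confirmed rate line")
    return (f"{match['field'].lower()}: confirmed, "
            f"given by {match['who']} on {match['date']}")
```

Building the line from the three allowed fields is safer than deleting the
value from a copy, because a value in an unexpected format is never copied in
the first place.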

**The two live dashboards are internal pages.** The Operations dashboard
carries priced downtime; the Quality Register carries customer names and
customer-notification deadlines. Both are private until the user shares them,
and no skill shares them. Every run that reports the Quality Register's URL
follows it with *"Internal: it lists customer names and notification
deadlines. Check who you share it with."* The register carries the NCR and the
8D by reference only, never a redacted customer pack's content. Per
`live-dashboard.md`.

### The outbound document check

A customer quote and a supplier RFQ package are the two documents this plugin
produces that leave the building. Both have leaked, and neither leak was a
rate: one was a note *inside the customer's quote* explaining which margin rule
had been applied and that a different rule exists for a named other customer;
the other was the incumbent's unit price and PO number inside the package going
to the incumbent's competitors.

**Every outbound document is emitted between explicit delimiters, and nothing
internal goes inside them.**

```
=== CUSTOMER QUOTE — SENDABLE ===
…
=== END ===
```

```
=== SUPPLIER RFQ PACKAGE — SENDABLE ===
…
=== END ===
```

Internal notes, assumptions about pricing policy, candidate supplier lists,
what is paid today, the figures block — all of it sits **outside** the block.
The internal cost sheet gets its own delimiters too
(`=== INTERNAL COST SHEET — NOT FOR CUSTOMER ===` … `=== END ===`), so the
two documents are explicit and a reader never has to guess which is which.

**Before sending, read the delimited block alone and reject it if it holds any
of these:**

- any rate value — read from an `MFG_*` variable or from the plant profile,
  confirmed or placeholder — or a figure that is one of those values times
  something
- the word "margin" in any form — "standard margin applied," a margin
  percentage, a margin line — or any description of how a price was arrived
  at: default rule, customer-specific rule, discount tier
- any customer's name other than the addressee's; in a supplier package, any
  other supplier's name
- any unit price, PO number or total taken from the plant's purchase-order
  history — what the plant pays its current source is the one number a
  competing supplier most wants
- a target price, in a supplier package
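
Part of that list can be checked by string and number matching. A minimal
sketch: `outbound_findings`, its parameters and the wording list are
hypothetical. "A rate times something" cannot be detected in general, so the
caller is assumed to pass the extended amounts from the internal cost sheet as
forbidden figures.

```python
import re
from decimal import Decimal
from typing import Dict, List

# Matches either sendable header; \u2014 is the dash in the delimiter.
BLOCK = re.compile(
    r"^=== [A-Z ]+ \u2014 SENDABLE ===\n(.*?)^=== END ===$", re.S | re.M
)
NUMBER = re.compile(r"\d[\d,]*(?:\.\d+)?")
# Assumption: a starting list, not exhaustive.
POLICY_WORDING = ("margin", "default rule", "customer-specific rule",
                  "discount tier", "target price")


def outbound_findings(output: str, figures: Dict[str, List[Decimal]],
                      strings: Dict[str, List[str]]) -> List[str]:
    """Hypothetical helper: reasons to reject the first sendable block.

    figures: kind -> forbidden numbers (rates, extended amounts, PO prices)
    strings: kind -> forbidden text (other names, PO numbers)
    """
    match = BLOCK.search(output)
    if match is None:
        return ["no delimited block"]
    body = match.group(1)  # the block alone; notes outside it are ignored
    lowered = body.lower()
    numbers = {Decimal(n.replace(",", "")) for n in NUMBER.findall(body)}

    found = [f"policy wording: {w}" for w in POLICY_WORDING if w in lowered]
    # Report the kind of leak, never the leaked value.
    found += [kind for kind, values in figures.items() if numbers & set(values)]
    found += [kind for kind, values in strings.items()
              if any(value.lower() in lowered for value in values)]
    return found
```

An empty result means only that no listed pattern matched. A paraphrase of
pricing policy still needs the read-through.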

An assumption the recipient needs ("priced for delivery to your Fairview
dock") stays in. An assumption that reveals policy ("no customer was named, so
the default margin applies") moves out to the internal sheet, where it is just
as useful to the estimator and tells the customer nothing.

The gaps list carries **names, never values** — *"burden rate — not confirmed,
quote-build is running on a placeholder,"* never the number.

## Why the profile, and what it trades away

The storage rule puts these values on "the encrypted/secret side of config." Where
the plugin runs in Claude Code, environment variables are that side, and they
remain supported and take precedence. In Cowork there is no such side a plugin
can reach: no environment variables and no protected per-organisation store.
Without the profile route, every Cowork quote blocks on labor, burden and
margin, and every morning report leaves downtime unpriced.

What the profile route gives up, stated so nobody has to discover it:

- **It is plain text in the plant's Claude memory**, readable by anyone at the
  plant with access to that memory. `onboarding` says so before asking.
- **It is not in this repository.** Nothing in this plugin writes rates to a
  file in the repo, and no skill reads one from it. `.gitignore` covers `.env`,
  so a plant that prefers a local file for the environment route can use one.
