---
name: breakdown-diagnosis
description: "When a machine goes down, reads the sensor window before the failure, the asset's maintenance history including the free-text close-out notes technicians actually wrote, photos of what they can see, and the manufacturer's troubleshooting tree — then ranks likely causes, each with its supporting evidence, the specific prior work orders behind it, and the cheapest test that would tell them apart. Surfaces any safety implication before any diagnosis. Drafts the PM interval change that would stop it recurring, and emits a downtime record for the next production report. Batch mode ranks bad actors across every asset. Use when someone says \"the machine is down,\" \"what's wrong with this machine,\" \"why does this keep failing,\" \"diagnose this,\" or \"which machines are hurting us most.\""
compatibility: "Requires none. Reads a CMMS connector (Limble, added through custom-connector, is the worked example) for assets, maintenance history and PM plans when connected, plus historian sensor exports, photos and manuals from Microsoft 365. Runs usefully with no sensor data and no connector. Output is always a draft the technician applies."
---

# Breakdown Diagnosis

A machine is down. Every minute it stays down, the plant is not producing — and
**the largest component of MTTR is usually not the repair, it is working out what
is wrong.**

The technician has five sources of evidence available and no time to assemble
any of them. This skill fills that gap.

**Quick start**

```
→ Capture the event: asset, time down, symptom, fault codes
→ SAFETY FIRST: if there is a safety implication, that leads. Always
→ Pull the sensor window; read shapes, not just threshold breaches
→ Mine maintenance history and the free-text close-out notes
→ Read the photos; consult the manual's troubleshooting tree
→ Rank candidate causes: evidence, cheapest discriminating test, expected fix
→ Cite the specific prior work orders behind each candidate
→ Draft the PM interval change that would stop it recurring
→ Emit the downtime record for the next production report
```

---

## Safety leads. Always.

**Where a failure has a safety implication, surface it first — before any
diagnosis.** Never let a diagnostic suggestion precede a safety flag.

**Every diagnosis opens with this line, flagged or not:** *"Follow your plant's
lockout procedure before anyone works on this machine. This is not a safety
assessment."* The line stays even when `safety_flagged` is false, and nothing
that sends anyone to the machine is printed above it.

A technician reading a ranked list of likely causes is already reaching for
tools. If the honest answer is "this guard is defeated" or "that is a stored
energy hazard," it has to arrive before the thing that sends them toward the
machine, not underneath it.

This is a done-when condition, and it is the one non-negotiable ordering rule in
the skill.

**What counts as a safety implication.** Set `safety_flagged: true` when the
evidence shows any of these, and write which one, with its evidence, in
`safety_reason`:

- a seized or locked rotating part: spindle, chuck, bar feeder, conveyor
- a defeated, bypassed or failed guard or interlock
- stored energy: springs, counterweights, a part under load, a raised axis
- hydraulic or pneumatic pressure that has to be bled before work
- an electrical fault: a trip, a burnt smell, exposed or damaged wiring
- a fault that was cleared by restarting rather than fixed (*"ran off and
  restarted"*), now repeating

When none of these is shown, the flag is false and `safety_reason` says *"none
of the safety triggers shown"*. Never set the flag on a feeling, and never leave it off
because the diagnosis is uncertain: an uncertain stored-energy hazard is a
safety implication.
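
A minimal sketch of the flag and the ordering rule, assuming the evidence has
already been reduced to triggers with their supporting text. The trigger keys,
the function names and the `SAFETY:` prefix are hypothetical; the lockout line
and the no-trigger wording come from this section.

```python
LOCKOUT_LINE = (
    "Follow your plant's lockout procedure before anyone works on this "
    "machine. This is not a safety assessment."
)

# Hypothetical keys, one per safety trigger listed in this section.
TRIGGERS = {
    "seized_rotating_part",
    "guard_or_interlock",
    "stored_energy",
    "fluid_pressure",
    "electrical_fault",
    "restart_cleared_repeat",
}


def safety_fields(findings: dict[str, str]) -> dict:
    """Map {trigger key: evidence text} to safety_flagged and safety_reason."""
    unknown = set(findings) - TRIGGERS
    if unknown:
        # Fail loudly so a mistyped trigger cannot slip through unnoticed.
        raise ValueError(f"unknown safety triggers: {sorted(unknown)}")
    if not findings:
        return {
            "safety_flagged": False,
            "safety_reason": "none of the safety triggers shown",
        }
    reason = "; ".join(f"{key}: {text}" for key, text in sorted(findings.items()))
    return {"safety_flagged": True, "safety_reason": reason}


def open_diagnosis(findings: dict[str, str], diagnosis: str) -> list[str]:
    """Order the output: lockout line, then any safety flag, then diagnosis."""
    fields = safety_fields(findings)
    lines = [LOCKOUT_LINE]  # present whether or not the flag is set
    if fields["safety_flagged"]:
        lines.append(f"SAFETY: {fields['safety_reason']}")
    lines.append(diagnosis)
    return lines
```

An uncertain hazard still goes into `findings`, with the uncertainty written in
its evidence text, so it raises the flag.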

---

## Inputs

**First, find the plant setup:** from the task's own folder (never `cd` into the plugin), run
`python3 -I <this skill's folder>/../../shared/scripts/plant_setup.py find`, do its `setup_page_first` step, then read the profile at
`profile_path` and any rate at `rates_path`, per `../../shared/replies.md`.

| Input | Source | Form |
|---|---|---|
| The breakdown event | User report, or a maintenance work order | Conversation / CMMS connector or maintenance export |
| Asset record and specs | CMMS | CMMS connector, else the asset register export |
| Maintenance history and close-out notes | CMMS | CMMS connector, else the maintenance export |
| Current PM plan for the asset | CMMS | CMMS connector |
| Sensor window around the failure | Historian export to M365, scheduled or on-demand | CSV |
| Technician photos | M365, or uploaded in conversation | Images |
| Manufacturer's manual | M365 document library | PDF |
| Production context — what was running | `data-consolidate` output, or a direct MES export | `../../shared/contracts/consolidated-dataset.md` |

---

## Workflow

### Step 1 — Capture the event

Asset, time it went down, the symptom as the technician describes it, and any
fault codes the machine is showing. Take their words; do not translate a symptom
into a cause at capture.

### Step 2 — Pull the sensor window

Pull a configurable period before the failure. **Read excursions, trends and
step changes, not just threshold breaches:** a vibration reading that climbed
for six hours without ever crossing its alarm limit can be a bearing failing in
plain sight.

Verify the window covers the event. If it does not, say so and do not reason
from adjacent data as if it were the event.
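
A minimal sketch of both checks, assuming readings arrive as time-sorted
`(timestamp, value)` pairs. The function names, the `max_gap` tolerance, the
least-squares slope as the trend measure and all sample values are
illustrative assumptions, not a prescribed method.

```python
from datetime import datetime, timedelta
from statistics import fmean

Reading = tuple[datetime, float]


def covers_event(readings: list[Reading], down_at: datetime,
                 lookback: timedelta, max_gap: timedelta) -> bool:
    """True when the lookback window has readings and no hole wider than max_gap."""
    start = down_at - lookback
    inside = sorted(t for t, _ in readings if start <= t <= down_at)
    marks = [start, *inside, down_at]
    return bool(inside) and all(b - a <= max_gap for a, b in zip(marks, marks[1:]))


def slope_per_hour(readings: list[Reading]) -> float:
    """Least-squares trend; needs at least two distinct timestamps."""
    t0 = readings[0][0]
    xs = [(t - t0).total_seconds() / 3600 for t, _ in readings]
    ys = [v for _, v in readings]
    mx, my = fmean(xs), fmean(ys)
    num = sum((x - mx) * (y - my) for x, y in zip(xs, ys))
    return num / sum((x - mx) ** 2 for x in xs)


def largest_step(readings: list[Reading]) -> float:
    """Biggest absolute jump between consecutive readings."""
    values = [v for _, v in readings]
    return max(abs(b - a) for a, b in zip(values, values[1:]))


# Made-up data: a six-hour climb that never reaches a made-up alarm limit.
down_at = datetime(2025, 1, 1, 12)
alarm_limit = 7.0
readings = [(down_at - timedelta(hours=6 - h), 2.0 + 0.5 * h) for h in range(7)]
print(max(v for _, v in readings) < alarm_limit, slope_per_hour(readings))
# prints: True 0.5
```

A threshold check passes this series; the slope is what shows the climb. When
`covers_event` is false, the trend is not computed at all.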

### Step 3 — Mine the maintenance history and close-out notes

Weight recency and symptom similarity. Search this asset, **then siblings of the
same model** — a new machine with no history is not a dead end.

**Run both searches as queries, in code, and keep what they returned.** One
filter on this asset's ID, one across every asset of the same model on the
symptom's own words. The work orders each query returned go into the figures
block (`../../shared/computed-figures.md`) by number. "This asset has eleven
prior records" and "the sister machine has no bearing history" are both claims
about a query result, and both have been wrong when written from memory: a
count is printed from the filter, and an absence names the filter that came
back empty.
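
A minimal sketch of the two queries, assuming the history is loaded as a list
of dicts. `work_order_id`, `asset_id` and `close_out_note` are the maintenance
export's field names; `model` is added to each row from the asset record, or
from the asset name where the record has no model column. The function names
and the case-insensitive substring match are the sketch's own.

```python
def query_history(work_orders: list[dict], asset_id: str, model: str,
                  symptom_words: list[str]) -> list[dict]:
    """Run both searches and keep each filter next to what it returned."""
    words = [w.lower() for w in symptom_words]
    # close_out_note is optional in the export, so it may be missing.
    own = [wo["work_order_id"] for wo in work_orders
           if wo["asset_id"] == asset_id]
    same_model = [
        wo["work_order_id"] for wo in work_orders
        if wo["model"] == model
        and any(w in (wo.get("close_out_note") or "").lower() for w in words)
    ]
    return [
        {"filter": f"asset_id == {asset_id!r}", "work_orders": own},
        {"filter": f"model == {model!r} and close_out_note has any of {words}",
         "work_orders": same_model},
    ]


def state_result(result: dict) -> str:
    """Print the count from the filter; name the filter when it is empty."""
    found = result["work_orders"]
    if not found:
        return f"no records returned by: {result['filter']}"
    return f"{len(found)} records ({', '.join(found)}) from: {result['filter']}"
```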

**Then run the template check, every time, before any note is cited.** Group
every close-out note in the history by its exact text, and for each group count
the distinct assets and the distinct makes and models it appears on. The model
comes from the asset name where the asset record has no model column, and the
output says so. The grouped result goes in the figures block. Then:

- **Same text on assets of different makes** is a template — a default the
  technician clicked, not an observation about this machine. It is **shown**,
  labelled *"same text on N assets — not specific to this machine"*, may be
  mentioned as a fleet-wide pattern, and is **never cited as this machine's
  evidence** for any candidate.
- **The same failure recurring on siblings of the same model** is exactly what
  the sibling search is for: cite it as a fleet pattern for that model, with
  the work orders named.
- A note that appears once is this asset's evidence, and is cited.

Skipping this check is how two runs on the same data cite two different sets
of work orders. With it, the cited set is a function of the data.
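
A minimal sketch of the template check, where each note row carries the
maintenance export's `work_order_id`, `close_out_note` and `asset_id` fields,
plus the asset's `make` and `model` added to the row. Groups the three rules do
not name, such as one make across several models, or one asset repeating its
own note, are left without a class.

```python
from collections import defaultdict


def template_check(notes: list[dict]) -> dict[str, dict]:
    """Group notes by exact text and classify each group."""
    groups = defaultdict(list)
    for note in notes:
        groups[note["close_out_note"]].append(note)

    result = {}
    for text, rows in groups.items():
        assets = {r["asset_id"] for r in rows}
        makes = {r["make"] for r in rows}
        models = {(r["make"], r["model"]) for r in rows}
        label = None
        if len(makes) > 1:
            kind = "template"  # shown, never cited as this machine's evidence
            label = (f"same text on {len(assets)} assets \u2014 "
                     "not specific to this machine")
        elif len(rows) == 1:
            kind = "asset evidence"
        elif len(models) == 1 and len(assets) > 1:
            kind = "model pattern"
        else:
            kind = None  # not covered by the three rules
        result[text] = {
            "kind": kind,
            "label": label,
            "assets": len(assets),
            "makes": len(makes),
            "models": len(models),
            "work_orders": sorted(r["work_order_id"] for r in rows),
        }
    return result
```

Exact-text grouping only catches siblings whose notes match word for word; the
same failure described differently still has to come from the symptom query.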

The free-text close-out notes are the highest-value input here and the least used
anywhere. Read `reference/evidence-sources.md` for how to mine them and how to
report their coverage honestly.

### Step 4 — Read the photos

Visible damage, leaks, wear, part numbers on the failed component, readings on
the machine's own display. Describe what is visible; **never assert a diagnosis
from an unclear image.**

### Step 5 — Consult the manual

Match the fault code and symptom to the manufacturer's troubleshooting tree, and
cite the page. A manufacturer's stated tolerance beats an inference.

### Step 6 — Rank candidate causes

Ordered by likelihood. Each one carries three things:

1. **The evidence supporting it**, from the sources above
2. **What to check first** — the cheapest and fastest test that would
   discriminate between this candidate and the next one
3. **The expected fix**, and the repair path

That second item is the one that saves time. Ranking three causes is useful;
naming the five-minute check that eliminates two of them is what shortens MTTR.

**Every candidate is written under the same three sub-headings, in this
order: Evidence / First check / Expected fix and repair path.** Fixed
headings, every candidate, including the leading one. A candidate whose
Expected fix is missing shows an empty heading, which a reader can see. A
rerun found the leading candidate silently lacking one while candidate 2 had
it; a fixed shape is what stops that.
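
A minimal sketch of the fixed shape. The `Candidate` class, its field names
and the title line are hypothetical; the three headings and their order are
from this step.

```python
from dataclasses import dataclass

HEADINGS = ("Evidence", "First check", "Expected fix and repair path")


@dataclass
class Candidate:
    """Hypothetical container for one ranked cause."""
    cause: str
    evidence: str = ""
    first_check: str = ""
    expected_fix: str = ""


def render(rank: int, candidate: Candidate) -> str:
    """Print all three headings, even when a body is empty."""
    bodies = (candidate.evidence, candidate.first_check, candidate.expected_fix)
    lines = [f"Candidate {rank}: {candidate.cause}"]
    for heading, body in zip(HEADINGS, bodies):
        lines += [f"**{heading}**", body]
    return "\n".join(lines)
```

The loop runs over the headings rather than over the fields that happen to be
filled, so a missing fix shows up as a heading with nothing under it.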

### Step 7 — Cite the specific prior work orders

Behind each candidate, the actual work order numbers and close-out notes, so the
technician can read what was done last time rather than taking a ranked list on
trust.

**A candidate with no citation is a guess and is labelled as one.** Not omitted —
an experienced hunch is worth stating — but marked as reasoning rather than
evidence.
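
A minimal sketch of the labelling rule, assuming work orders whose notes were
classed as templates in Step 3 are passed in as a set. The function name and
the label wording are hypothetical, and only work order citations are
considered; the full citation rule is in `reference/evidence-sources.md`.

```python
def citation_lines(cited: dict[str, str], template_orders: set[str]) -> list[str]:
    """Return one line per citable work order, or a guess label if none remain.

    cited maps work order number to its close-out note.
    """
    # Template notes are never this machine's evidence, so drop them first.
    usable = {n: note for n, note in cited.items() if n not in template_orders}
    if not usable:
        # Hypothetical wording; the candidate is kept, only labelled.
        return ["Guess: reasoning, not evidence (no citation)"]
    return [f"{number}: {note}" for number, note in sorted(usable.items())]
```

A candidate backed only by template notes ends up labelled as a guess too.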

### Step 8 — Propose the PM plan adjustment

Once a diagnosis lands, draft the specific interval or procedure change for
**that asset and that failure mode**, addressed to the maintenance planner.

If a bearing failed from misalignment at 1,400 hours, the interval or the
procedure should probably change. This almost never happens today, because the
person diagnosing is not the person who owns the PM schedule. Closing that loop
is the reactive-to-proactive step and it is core behaviour, not an extra.

**Without the current PM plan** this degrades to a recommendation that first asks
what today's interval is. The step stays either way.

**Pricing the stoppage.** Where someone asks what the downtime cost, resolve
the downtime cost per hour per `../../shared/secret-config.md`, *Resolving a
rate*: `MFG_DOWNTIME_COST_PER_HOUR` if set, then a confirmed rate in the plant
profile, then a placeholder there, labelled as one. Multiply the downtime hours
by that rate and show the result as an internal figure with its source. Where
neither the variable nor the profile holds a rate, report minutes and hours,
name the missing rate and both ways to set it, and stop (see Edge cases). Never
reach for an industry figure.
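
A minimal sketch of that resolution order.
`MFG_DOWNTIME_COST_PER_HOUR` is an environment variable; the confirmed and
placeholder values of the plant profile's **Downtime cost per hour** are passed
in as arguments. The function names are the sketch's own, and
`../../shared/secret-config.md` remains the authority.

```python
import os
from collections.abc import Mapping

RATE_VAR = "MFG_DOWNTIME_COST_PER_HOUR"


def resolve_rate(confirmed: float | None, placeholder: float | None,
                 env: Mapping[str, str] = os.environ):
    """Return (rate, source), or None. There is deliberately no default rate."""
    raw = env.get(RATE_VAR)
    if raw:
        return float(raw), RATE_VAR
    if confirmed is not None:
        return float(confirmed), "plant profile, confirmed"
    if placeholder is not None:
        return (float(placeholder),
                "plant profile, placeholder rate \u2014 not confirmed")
    return None


def price_stoppage(minutes: int, confirmed: float | None,
                   placeholder: float | None,
                   env: Mapping[str, str] = os.environ) -> str:
    """Cost the downtime with its source, or report duration only."""
    hours = minutes / 60
    duration = f"{minutes} min ({hours:.2f} h)"
    resolved = resolve_rate(confirmed, placeholder, env)
    if resolved is None:
        return f"{duration}. No rate set in {RATE_VAR} or the plant profile."
    rate, source = resolved
    return f"{duration}. Internal figure: {hours * rate:,.2f} (rate: {source})"
```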

### Step 9 — Batch mode: the bad actor ranking

Run across all assets instead of one incident, ranked by total downtime minutes
**and** by failure frequency. A different question from "what is wrong with this
machine right now," which is why it is a mode here rather than a separate report.

Read `reference/bad-actor-mode.md`.
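
A minimal sketch of the two rankings, assuming one record per stoppage with
the downtime record's `asset_id` and `duration_minutes` fields. Ongoing outages
are listed separately and left out of the minutes ranking, as the downtime
record contract does for a null duration; the coverage traps in the reference
file still apply.

```python
from collections import Counter


def bad_actors(records: list[dict]) -> dict[str, list[tuple[str, int]]]:
    """Rank assets by total downtime minutes and, separately, by frequency."""
    minutes, failures, ongoing = Counter(), Counter(), Counter()
    for record in records:
        asset = record["asset_id"]
        failures[asset] += 1
        if record["duration_minutes"] is None:
            ongoing[asset] += 1  # counts as a failure, adds no minutes yet
        else:
            minutes[asset] += record["duration_minutes"]

    def ranked(counts: Counter) -> list[tuple[str, int]]:
        # Highest first; asset ID only keeps equal values in a stable order.
        return sorted(counts.items(), key=lambda kv: (-kv[1], kv[0]))

    return {
        "by_minutes": ranked(minutes),
        "by_frequency": ranked(failures),
        "ongoing": ranked(ongoing),
    }
```

The lists stay separate because one long outage and many short ones can put
different assets on top.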

---

## Approval gates

**Everything this skill produces is a draft the technician or planner applies.**
Nothing is written back to any system of record.

A CMMS connector's write scope is not assumed (Limble's, the worked example, is
not confirmed in its public setup guide), so this skill is designed for
read-only access and treats write as an upgrade. Concretely:

- **Never update a maintenance ticket automatically.** The diagnosis is output
  the technician applies.
- **Asked to close out or update the ticket, write the close-out note as a
  labelled draft.** Say it never writes to a system of record — and, where
  no CMMS connector is live, say that too — then **produce the note itself**:
  what was found, what was done, what to watch, in the words a technician
  would put in the close-out field. "Paste it into the ticket if it is right"
  with nothing to paste hands the work back. Never offer to close it later.
  Per `../../shared/command-center.md`.
- **The PM adjustment is a draft for the planner**, who owns that schedule.
- **The diagnosis stays advisory** until a technician confirms it. Its downtime
  record carries that state explicitly, so the production report cannot present
  an unconfirmed cause as established.

---

## Output

**Every document this skill produces is printed in the reply, in full.**
Saving a copy to a file as well is fine (Word or Excel per
`../../shared/replies.md`, never `.txt`); a file *instead of* the reply is not.
The person reads the reply, and every delimited block and outbound check lives
in it — a document only on disk has been neither seen nor checked.
**A record handed to another skill is saved and summarised, never pasted as
raw YAML**; memory blocks are written where the plant's memory lives; and the
name on an approval is asked, never taken from the account. All three per
`../../shared/replies.md`.

**Ranked candidate causes** — evidence, what to check first, expected fix,
repair path.

**Cited history** — the specific prior work orders and close-out notes behind
each candidate.

**Sensor observation summary** — what the data showed in the failure window,
plainly stated, including when it showed nothing.

**The figures block** — required whenever the output states a count, a
duration, a ratio or an absence. Every record count, every "N of M notes were
usable," and every "no history found" appears here with the query behind it,
and the prose quotes it. Per `../../shared/computed-figures.md`. An absence
found by a document search is reported as *not found by search*, never as *does
not exist*.
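
A minimal sketch of two such figures, each kept next to its query. The dict
shape and function names are hypothetical rather than the format in
`computed-figures.md`, and the terse-note list is only the three examples from
Edge cases.

```python
# Assumption: only these notes, plus blank ones, count as unusable.
TERSE = {"", "fixed", "repaired", "ok now"}


def note_coverage(notes: dict[str, str]) -> dict:
    """Build the 'N of M notes were usable' figure from {number: note}."""
    usable = [
        number for number, text in notes.items()
        if text.strip().rstrip(".").lower() not in TERSE
    ]
    return {
        "query": f"notes not in {sorted(TERSE)}",
        "work_orders": usable,
        "statement": f"{len(usable)} of {len(notes)} notes were usable",
    }


def search_figure(term: str, hits: list[str]) -> dict:
    """State a document-search result without claiming nonexistence."""
    statement = f"{len(hits)} found" if hits else "not found by search"
    return {"query": f"document search: {term!r}", "statement": statement}
```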

**PM plan adjustment proposal** — drafted for the planner.

**The downtime record** — per `../../shared/contracts/downtime-record.md`, in
exactly the shape `daily-production-report` consumes with no transformation
between. Note in particular that an ongoing outage carries a null duration
rather than zero, and that `safety_flagged` travels with it.
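
A minimal sketch of those two rules plus the advisory state from Approval
gates. `duration_minutes`, `safety_flagged` and `diagnosis_state` are fields
the contract defines; the function name is the sketch's own.

```python
from datetime import datetime
from typing import Optional


def downtime_fields(down_at: datetime, up_at: Optional[datetime],
                    safety_flagged: bool, confirmed: bool = False) -> dict:
    """Return the duration, safety and status parts of a downtime record."""
    if up_at is None:
        duration = None  # still down: the length is unknown, not zero
    else:
        duration = round((up_at - down_at).total_seconds() / 60)
    return {
        "duration_minutes": duration,
        "safety_flagged": safety_flagged,
        "diagnosis_state": "technician_confirmed" if confirmed else "advisory",
    }
```

A zero would read downstream as a stoppage that cost no time; a null shows the
duration is not known yet.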

**Bad actor ranking** — in batch mode.

**The Operations command-center page, maintenance section** — the diagnosis
and its current status, produced as an artifact you place. Nothing is written
to a system. Read `../../shared/command-center.md`. Chain 4's other half,
folding the diagnosis into the next production report's downtime log, happens
on `daily-production-report`'s side of the handoff.

Rendered in the house artifact style (`../../shared/artifact-style.md`) when the
output is something the technician will refer back to.

---

## Edge cases and failure modes

- **No sensor data for this asset** — very common; most assets are not
  instrumented. Proceed on history, notes, photos and the manual, and say clearly
  that sensor evidence was unavailable. This is the normal run, not a degraded one.
- **The sensor export does not cover the failure window** — say so. Do not reason
  from adjacent data.
- **A new asset with no history** — fall back to the manual and to sibling assets
  of the same model. State which.
- **Close-out notes are terse or useless** — "fixed," "repaired," "OK now."
  Report the coverage honestly rather than over-reading them.
- **Photos are ambiguous** — describe what is visible and name what cannot be
  told apart from the image.
- **A safety-critical failure** — the safety implication leads, before any
  diagnosis.
- **Evidence supports two candidates equally** — present both. Do not break the
  tie artificially.
- **Asked what the downtime has cost, with no rate on file** — say the rate is
  not set in either route, name `MFG_DOWNTIME_COST_PER_HOUR` and the plant
  profile ("update our downtime cost"), and report the downtime in
  minutes and hours. **No dollar-per-hour figure of any kind appears**: not a
  typical one, not a range, not an example of what *not* to use. A benchmark
  named in order to reject it is still the number that gets used. Per
  `../../shared/secret-config.md`.

---

## Degradation

**If no CMMS connector is live** (the default: Limble and other CMMS
systems are added through `custom-connector`), the skill reads the maintenance
export instead. This is the skill most affected by that gap.

**What is lost:** live asset records, open maintenance work orders, and the
current PM plan.

**What survives, and it is the important part:** maintenance history including
the free-text close-out notes, because those are a field on the work order record
and export cleanly. The notes are the highest-value input in the skill, so its
core reasoning is intact.

**What actually changes is freshness.** A breakdown is a real-time event and a
nightly export is not. Diagnosing a machine that went down twenty minutes ago
means the most recent — and often most relevant — tickets are not in the data
yet. Say so rather than letting the history look current.
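
A minimal sketch of the freshness check, assuming the export's timestamp is
known. The function name and the wording of the note are hypothetical.

```python
from datetime import datetime
from typing import Optional


def freshness_note(export_at: datetime, down_at: datetime) -> Optional[str]:
    """Return a caveat when the export was taken before the breakdown."""
    if export_at >= down_at:
        return None
    gap_hours = (down_at - export_at).total_seconds() / 3600
    return (f"History export predates the breakdown by {gap_hours:.1f} h; "
            "tickets raised in that gap are not in the data.")
```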

**Three mitigations, all built, because any one recovers most of the value:**

1. An **on-demand export** the technician can trigger before the run.
2. **Pasted or uploaded work orders** for that asset.
3. A **spoken description of recent work** in conversation. "We were in there
   last Tuesday for the same thing" is real evidence.

The PM adjustment step degrades to a recommendation that first asks what the
current interval is. It stays in the skill either way.

---

## Chain position

**Chain 4, Breakdown to next report:** step 1, feeding
`daily-production-report`. The chain pauses at its own step 4 by nature, because
that step is a human working a physical machine, and the diagnosis is advisory
throughout.

**Metric.** Mean time to repair.

---

## Reference files

| File | Load when |
|---|---|
| `reference/evidence-sources.md` | Steps 2 to 5 — the five sources, how to read each, and the citation rule |
| `reference/bad-actor-mode.md` | Step 9 — the batch ranking and its coverage traps |
| `../../shared/computed-figures.md` | Step 3 and on emit — the figures block, and how to state an absence |
| `../../shared/contracts/downtime-record.md` | On emit — the exact shape `daily-production-report` consumes |
