# Batch mode — the bad actor ranking

Batch mode asks a different question from the rest of the skill about the same
machines, which is why it is a **mode of this skill rather than a separate report**.

| Normal mode asks | Batch mode asks |
|---|---|
| What is wrong with this machine, right now? | Which machines are hurting us most, over time? |
| One asset, deep | Every asset, ranked |
| Read by a technician holding a wrench | Read by a maintenance manager holding a budget |

**A "bad actor" is the asset causing the most downtime.** The ranked list of them
is what maintenance managers actually use to decide where to spend — on a rebuild,
a replacement, a PM overhaul, or a spare nobody currently stocks.

---

## Rank both ways, always

Rank exactly as `daily-production-report` ranks its downtime log, and for the same
reason: **once by total downtime minutes, and once by failure frequency.**

These identify different problems and the fixes are different:

- **High minutes, low frequency** — one or two catastrophic failures. Points at a
  major component, a rebuild, or a spare that should be on the shelf.
- **High frequency, low minutes** — chronic small stoppages. Usually the more
  fixable of the two, often a PM interval, an adjustment, or a design issue that
  everyone has learned to live with.
- **High on both** — the genuine bad actor, and the easy decision.
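
The three patterns above can be sketched as a small labeling rule. This is a
minimal sketch, assuming "high" means at or above a cut-off the plant chooses.
The function name, the labels, and the cut-off values are hypothetical.

```python
def failure_pattern(minutes: float, count: int,
                    high_minutes: float, high_count: int) -> str:
    """Hypothetical helper: label an asset by which axis it scores high on."""
    # Assumption: "high" means at or above a plant-chosen cut-off.
    heavy_downtime = minutes >= high_minutes
    frequent = count >= high_count
    if heavy_downtime and frequent:
        return "bad actor"
    if heavy_downtime:
        return "catastrophic"  # look at a component, rebuild, or spare
    if frequent:
        return "chronic"  # look at a PM interval, adjustment, or design issue
    return "below both cut-offs"


# Illustrative cut-offs only: 400 minutes and 10 failures.
print(failure_pattern(480, 1, high_minutes=400, high_count=10))   # catastrophic
print(failure_pattern(240, 40, high_minutes=400, high_count=10))  # chronic
```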

A single ranking hides whichever problem it does not sort by. Sorted by minutes
alone, the chronic problem is the one that hides: forty stoppages of six minutes
each (240 minutes) rank below one eight-hour outage (480 minutes).
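
A minimal sketch of ranking both ways, using that same pair of assets to show
the order flipping. It assumes each failure arrives as an `(asset, minutes)`
pair; the function name and asset names are hypothetical.

```python
from collections import defaultdict


def rank_both_ways(events: list[tuple[str, float]]) -> tuple[list[str], list[str]]:
    """Hypothetical helper: return (ranking by minutes, ranking by count)."""
    minutes: dict[str, float] = defaultdict(float)
    counts: dict[str, int] = defaultdict(int)
    # Assumption: one tuple per failure, already filtered to the stated window.
    for asset, duration in events:
        minutes[asset] += duration
        counts[asset] += 1
    # Worst first; ties fall back to asset name so the output is stable.
    by_minutes = sorted(minutes, key=lambda a: (-minutes[a], a))
    by_count = sorted(counts, key=lambda a: (-counts[a], a))
    return by_minutes, by_count


# Hypothetical assets: forty 6-minute stoppages versus one 480-minute outage.
events = [("asset-A", 6)] * 40 + [("asset-B", 480)]
by_minutes, by_count = rank_both_ways(events)
print(by_minutes)  # ['asset-B', 'asset-A']
print(by_count)    # ['asset-A', 'asset-B']
```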

---

## What each row carries

| Column | Notes |
|---|---|
| Asset, in the plant's own vocabulary | Per the `## Plant context` block |
| Total downtime minutes | Over a stated window |
| Failure count | Over the same window |
| MTTR (mean time to repair) | Mean time from down to running again, over the same window |
| Most common reason code | And the share of events it accounts for |
| Recurring theme from close-out notes | Only where the notes support one. This is the column that sets the report apart |
| History coverage | See "Coverage honesty" below |

That close-out-notes column is what makes this more than a pivot table. A
ranking that says "spindle motor, 412 minutes, 6 events" is a spreadsheet. One
that adds *"four of six close-out notes mention coupling alignment"* is a
recommendation.
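
One way to assemble such a row, as a minimal sketch. It assumes every event
stopped the machine (so MTTR is total minutes divided by event count) and stands
in plain substring matching for actually reading the notes. `Event`, `build_row`,
the two-mention threshold, and the per-event durations, codes, and notes are
hypothetical, chosen only to add up to the spindle motor figures above.

```python
from collections import Counter
from dataclasses import dataclass


@dataclass
class Event:  # hypothetical record shape
    minutes: float  # time from down to running again
    reason: str
    note: str


def build_row(asset: str, events: list[Event], themes: list[str]) -> dict:
    """Hypothetical helper: summarize one asset's events in the window."""
    if not events:
        raise ValueError("no events to summarize for this asset")
    total = sum(e.minutes for e in events)
    reason, hits = Counter(e.reason for e in events).most_common(1)[0]
    notes = [e.note.lower() for e in events if e.note]
    mentions = {t: sum(t.lower() in n for n in notes) for t in themes}
    best = max(mentions, key=mentions.get, default=None)
    theme = None
    # Assumption: a theme needs at least two mentions to count as recurring.
    if best is not None and mentions[best] >= 2:
        theme = f"{mentions[best]} of {len(notes)} close-out notes mention {best}"
    return {
        "asset": asset,
        "minutes": total,
        "failures": len(events),
        # Assumption: every event here stopped the machine.
        "mttr": round(total / len(events), 1),
        "top_reason": (reason, round(hits / len(events), 2)),
        "theme": theme,
    }


history = [  # illustrative data only
    Event(60, "Vibration", "Corrected coupling alignment"),
    Event(90, "Vibration", "Coupling alignment out again"),
    Event(45, "Overload", "Reset drive"),
    Event(72, "Vibration", "Shimmed motor, coupling alignment checked"),
    Event(80, "Overload", "Replaced fuse"),
    Event(65, "Other", "Suspect coupling alignment"),
]
row = build_row("spindle motor", history, ["coupling alignment", "bearing"])
print(row["minutes"], row["failures"], row["mttr"])  # 412 6 68.7
print(row["theme"])  # 4 of 6 close-out notes mention coupling alignment
```

Returning `None` for the theme leaves the column empty when the notes do not
support one, rather than forcing a story onto them.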

---

## Coverage honesty

This ranking lies in three ways if you let it.

**An asset with no history is not a good actor.** It is unreported. Do not let a
machine with no maintenance records sit at the bottom of the ranking implying
reliability. List unreported assets separately and say so, per
`../../../shared/absent-is-not-zero.md`.
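
A minimal sketch of that split, assuming the plant has an asset register that is
independent of the maintenance history. The function, asset names, and record
strings are hypothetical.

```python
def split_reported(register: list[str],
                   history: dict[str, list[str]]) -> tuple[list[str], list[str]]:
    """Hypothetical helper: return (assets to rank, unreported assets)."""
    # Assumption: history holds maintenance records of any kind, so an asset
    # with only PM records still counts as reported.
    reported = [a for a in register if history.get(a)]
    unreported = [a for a in register if not history.get(a)]
    return reported, unreported


register = ["press-1", "press-2", "lathe-1"]  # illustrative names
history = {"press-1": ["breakdown"], "press-2": ["pm"], "lathe-1": []}
reported, unreported = split_reported(register, history)
print(reported)    # ['press-1', 'press-2']
print(unreported)  # ['lathe-1']
```

Iterating over the register rather than the history is the point: an asset that
is missing from the history entirely still shows up, as unreported.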

**State the window, and check that every asset has data across all of it.** An
asset commissioned two months into a twelve-month window will look better than it
is, because its totals cover only ten months. Report its actual coverage rather
than its apparent total.
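
Coverage can be sketched as the overlap between the window and the asset's data.
This assumes end dates are exclusive and the data has no gaps in the middle; the
function name and the dates are hypothetical.

```python
from datetime import date


def coverage(window_start: date, window_end: date,
             data_start: date, data_end: date) -> float:
    """Hypothetical helper: fraction of the window the asset has data for."""
    # Assumptions: end dates are exclusive, the data is contiguous, and
    # window_end is later than window_start.
    window_days = (window_end - window_start).days
    overlap = (min(window_end, data_end) - max(window_start, data_start)).days
    # A negative overlap means the ranges do not meet at all.
    return max(overlap, 0) / window_days


# Illustrative: commissioned two months into a twelve-month window.
share = coverage(date(2023, 1, 1), date(2024, 1, 1),
                 date(2023, 3, 1), date(2024, 1, 1))
print(f"{share:.0%}")  # 84%
```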

**Reason code coverage is a finding of its own.** Where stoppages are heavily
coded "Other," the ranking by reason is not trustworthy and the report says so.
That gap is itself worth fixing and nobody has ever mentioned it to them.
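
A minimal sketch of that check. The 30% limit for "heavily coded", the choice to
treat blank codes like "Other", and the function name are all assumptions to be
replaced with whatever suits the plant.

```python
def reason_code_check(codes: list[str], limit: float = 0.30) -> tuple[float, bool]:
    """Hypothetical helper: return (uninformative share, trustworthy?)."""
    if not codes:
        return 1.0, False  # no codes at all is treated as fully uninformative
    # Assumption: blank codes say as little as "Other" does.
    vague = sum(code.strip().lower() in ("", "other") for code in codes)
    share = vague / len(codes)
    # Assumption: the default 30% limit is illustrative, not a standard.
    return share, share <= limit


codes = ["Other"] * 6 + ["Jam"] * 3 + ["Electrical"]  # illustrative data
print(reason_code_check(codes))  # (0.6, False)
```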

---

## Requirements and degradation

Batch mode needs maintenance history across the asset base, not just for one machine.

| Available | Behavior |
|---|---|
| Live maintenance history for all assets | Full ranking |
| Exported maintenance history | Full ranking, at the export's freshness, stated |
| Partial asset coverage | Rank what is covered, list what is not, never imply the uncovered are clean |
| No maintenance history | Say the ranking cannot be produced and what would be needed. Do not substitute the downtime log alone, which describes stoppages rather than assets |

That last row is worth holding to. Downtime events and maintenance history
answer different questions, and a ranking built only from stoppages misses every
failure that was caught before it stopped the machine. Those caught failures are
exactly the population a good PM program creates.
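
The degradation table can be sketched as one decision. This is a minimal sketch,
assuming the asset list and the set of assets with maintenance history are both
known; the function, its parameters, and the message wording are hypothetical.

```python
from datetime import date
from typing import Optional


def plan_ranking(assets: set[str], with_history: set[str],
                 exported_on: Optional[date] = None) -> dict:
    """Hypothetical helper: decide what can be ranked and what must be said."""
    ranked = sorted(assets & with_history)
    uncovered = sorted(assets - with_history)
    if not ranked:
        notes = ["Ranking cannot be produced: needs maintenance history."]
        return {"rank": [], "uncovered": uncovered, "notes": notes}
    notes = []
    # Assumption: exported_on=None means the history is live.
    if exported_on is not None:
        notes.append(f"History exported {exported_on.isoformat()}.")
    if uncovered:
        notes.append("Uncovered assets are unreported, not clean.")
    return {"rank": ranked, "uncovered": uncovered, "notes": notes}


# Illustrative: a partial export covering one of two assets.
plan = plan_ranking({"press-1", "lathe-1"}, {"press-1"}, date(2024, 1, 5))
print(plan["rank"], plan["uncovered"])  # ['press-1'] ['lathe-1']
```

The sketch deliberately takes no downtime log argument, so there is nothing to
fall back to when the maintenance history is missing.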
