# The five evidence sources, and how to read each

A technician standing at a stopped machine has all five of these available and
time to assemble none of them. Closing that gap is what this skill is for.

**The largest component of MTTR (mean time to repair) is usually not the
repair.** It is the diagnosis: working out what is actually wrong. Every minute
spent there is a minute the plant is not producing.

The sources are listed in order of value, which is not the order most people
expect.

---

## 1. Free-text close-out notes — the highest-value input in the plugin

When a technician closes a maintenance work order, they write what they found in
prose:

> *"Bearing was hot, replaced, coupling was misaligned again."*

That sentence contains a diagnosis, a repair, and a recurring root cause that
nobody has acted on. It is written by the person with their hands on the machine,
it is the most honest record in the plant, and **nobody has ever aggregated it.**
It sits in a text field on a work order and is read once, by the person who wrote
it, never again.

### How to mine it

**Search this asset first, then siblings of the same model.** A machine that is
new or has thin history is not a dead end: the same model in the next bay may
have been failing in the same ways for years.

**Weight by symptom similarity, then by recency.** A note describing this exact
symptom from two years ago beats a generic note from last month.

**Read what the words actually say, including the throwaway ones.** "Again" is
the single highest-signal word in a close-out note. So are "still," "same as
last time," "temporary fix," and "needs proper repair when we have time." Each
one is a technician telling you this is unresolved.
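
The three rules above can be sketched as a ranking pass. This is a minimal
sketch, assuming a hypothetical `Note` record and using plain word overlap as a
stand-in for symptom similarity; the function names, work order numbers and
sample notes are illustrative, not part of any real export.

```python
import re
from dataclasses import dataclass
from datetime import date

# Phrases that suggest the fault was left unresolved.
UNRESOLVED = ("again", "still", "same as last time", "temporary fix",
              "needs proper repair")


@dataclass(frozen=True)
class Note:
    """Hypothetical shape of one close-out note."""
    maintenance_wo: str
    asset: str
    model: str
    closed: date
    text: str


def words(text):
    """Return the set of lower-cased words in the text."""
    return set(re.findall(r"[a-z]+", text.lower()))


def similarity(symptom, text):
    """Assumed measure: fraction of the symptom's words found in the note."""
    wanted = words(symptom)
    return len(wanted & words(text)) / len(wanted) if wanted else 0.0


def unresolved_flags(text):
    """Return the high-signal phrases that appear as whole words."""
    lowered = text.lower()
    return [p for p in UNRESOLVED
            if re.search(rf"\b{re.escape(p)}\b", lowered)]


def rank_notes(notes, asset, model, symptom):
    """This asset first, then same-model siblings; other models are dropped."""
    def key(note):
        # Similarity first, then newest first, then work order as tie-break.
        return (-similarity(symptom, note.text),
                -note.closed.toordinal(), note.maintenance_wo)

    own = [n for n in notes if n.asset == asset]
    siblings = [n for n in notes if n.asset != asset and n.model == model]
    return sorted(own, key=key) + sorted(siblings, key=key)


# Hypothetical sample data.
notes = [
    Note("WO-A", "M1", "X", date(2023, 3, 1),
         "Bearing was hot, replaced, coupling was misaligned again."),
    Note("WO-B", "M1", "X", date(2025, 2, 1), "Fixed."),
    Note("WO-C", "M2", "X", date(2024, 6, 1), "Hot bearing, temporary fix."),
    Note("WO-D", "M3", "Y", date(2025, 1, 1), "Hot bearing."),
]
ranked = rank_notes(notes, asset="M1", model="X", symptom="bearing hot")
for note in ranked:
    print(note.maintenance_wo, unresolved_flags(note.text))
```

The older WO-A outranks the newer WO-B because it describes the symptom. Word
overlap misses synonyms ("warm" for "hot"), so treat the order as a reading
list rather than a verdict.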

### Check for templates before citing anything

A CMMS (computerised maintenance management system) lets a technician pick a
stock close-out phrase, and many do. "Spindle noise reported. Could not
reproduce. Monitored." on five machines of three different makes on the same day
is a default, not five observations. Group the notes by exact text and count the
makes and models each group spans (take the model from the asset name if the
record has no model column, and say so). Show text shared across makes, label it
"same text on N assets — not specific to this machine", and never cite it as
this asset's evidence. Do cite the same failure on same-model siblings, as a
fleet pattern. Do the grouping in code and print it, so the cited set is the
same on every run over the same data.
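
One way that grouping might look, as a sketch rather than the plugin's own
implementation. The record keys (`asset`, `make`, `model`, `text`) and the sample
rows are assumptions, and so is the choice to leave any group that includes
another model of the same make uncited until someone reviews it.

```python
from collections import defaultdict


def classify_notes(records, asset, model):
    """Group notes by exact text and decide which groups may be cited."""
    groups = defaultdict(list)
    for record in records:
        groups[record["text"]].append(record)

    result = []
    for text in sorted(groups):  # sorted, so every run prints the same order
        rows = groups[text]
        assets = {r["asset"] for r in rows}
        makes = {r["make"] for r in rows}
        models = {r["model"] for r in rows}
        if len(makes) > 1:
            label = (f"same text on {len(assets)} assets \u2014 "
                     "not specific to this machine")
            citable = False
        elif assets == {asset}:
            label, citable = "this asset", True
        elif models == {model}:
            label, citable = "fleet pattern", True
        else:
            # Assumption: one make but another model involved, so do not cite.
            label, citable = "other model involved, review", False
        result.append({"text": text, "assets": len(assets),
                       "makes": len(makes), "models": len(models),
                       "label": label, "citable": citable})
    return result


# Hypothetical sample data.
STOCK = "Spindle noise reported. Could not reproduce. Monitored."
records = [
    {"asset": "M1", "make": "A", "model": "X", "text": STOCK},
    {"asset": "M4", "make": "B", "model": "Z", "text": STOCK},
    {"asset": "M1", "make": "A", "model": "X", "text": "Coupling misaligned."},
    {"asset": "M2", "make": "A", "model": "X", "text": "Coupling misaligned."},
    {"asset": "M1", "make": "A", "model": "X", "text": "Belt tensioner seized."},
]
groups = classify_notes(records, asset="M1", model="X")
for group in groups:
    print(group)
```

Exact-text grouping only catches identical wording. The same failure described
in different words on a sibling still has to be found by reading the notes.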

### Report coverage honestly

Many notes are useless. "Fixed." "Repaired." "OK now." A field that exists is
not a field that says anything.

**State what fraction of the relevant history carried usable notes.** Do not
over-read a terse note into a pattern — per
`../../../shared/absent-is-not-zero.md`, an empty note is not evidence of a
simple repair.

> *"Nine prior work orders on this asset. Four have substantive close-out notes;
> five say only 'repaired' or similar. The pattern below rests on those four."*
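
A coverage statement like that one can be computed rather than estimated. A
minimal sketch, assuming notes arrive as a mapping from work order number to
text; the `FILLER` word list, the function names and the sample notes are
hypothetical and would need tuning to a site's own habits.

```python
import re

# Assumed list of words that carry no diagnostic content on their own.
FILLER = {"fixed", "repaired", "ok", "now", "done"}


def grade(note):
    """Return 'blank', 'terse' or 'substantive' for one close-out note."""
    found = re.findall(r"[a-z0-9]+", (note or "").lower())
    if not found:
        return "blank"
    return "terse" if set(found) <= FILLER else "substantive"


def coverage_report(notes):
    """Summarise how much of the history the pattern actually rests on."""
    grades = {wo: grade(text) for wo, text in notes.items()}
    usable = sorted(wo for wo, g in grades.items() if g == "substantive")
    terse = sum(g == "terse" for g in grades.values())
    blank = sum(g == "blank" for g in grades.values())
    basis = ", ".join(usable) if usable else "nothing"
    return (f"{len(notes)} prior work orders: {len(usable)} substantive, "
            f"{terse} terse, {blank} blank. Pattern rests on {basis}.")


# Hypothetical sample data.
report = coverage_report({
    "WO-1": "Bearing was hot, replaced.",
    "WO-2": "Fixed.",
    "WO-3": "OK now.",
    "WO-4": None,
})
print(report)
```

Terse and blank notes stay in the total. Dropping them would make thin history
look complete.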

---

## 2. The sensor window — read shapes, not thresholds

The historian (the plant's time-series data store) logs temperature, vibration,
pressure and spindle load at high frequency. Pull a configurable period
**leading up to** the failure.

**Look for excursions, trends and step changes, not just threshold breaches.**
This is the whole point. A vibration reading that climbed steadily for six hours
and never once crossed its alarm limit can be a bearing failing in plain sight,
yet a threshold check reports nothing at all. Three shapes are worth naming:

| Shape | Typically means |
|---|---|
| A steady climb | Progressive wear — bearing, tool, belt |
| A step change | Something discrete happened — a part let go, a setting changed, a fixture moved |
| An excursion that recovered | An intermittent fault, which is the hardest kind to catch and the most valuable to have caught |
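
A rough heuristic can tell these shapes apart without reference to an alarm
limit. This is a sketch, assuming evenly sampled readings from one sensor;
`band` (the smallest change worth noticing, in sensor units), `edge` and the
half-of-the-shift rule for a step are all illustrative choices, not established
settings.

```python
from statistics import median


def classify_shape(readings, band, edge=5):
    """Label a window by comparing its two ends and how it moved between them."""
    if len(readings) < 2 * edge:
        raise ValueError("window too short to classify")
    start = median(readings[:edge])   # level at the start of the window
    end = median(readings[-edge:])    # level just before the failure
    shift = end - start

    if abs(shift) <= band:
        # Ended where it began: either quiet, or it left and came back.
        peak = max(abs(x - start) for x in readings)
        return "excursion" if peak > band else "flat"

    # Assumption: one jump covering half the total shift counts as a step.
    jump = max(abs(b - a) for a, b in zip(readings, readings[1:]))
    if jump >= 0.5 * abs(shift):
        return "step change"
    return "climb" if shift > 0 else "fall"


# Synthetic windows, none of which reaches a hypothetical alarm limit of 7.0.
windows = {
    "climb": [2.0 + 0.1 * i for i in range(30)],
    "step change": [2.0] * 15 + [4.0] * 15,
    "excursion": [2.0] * 12 + [5.0] * 3 + [2.0] * 15,
}
for name, series in windows.items():
    print(name, classify_shape(series, band=0.5), max(series) >= 7.0)
```

All three windows get a label while the threshold check stays `False`. On noisy
data a single spike would read as an excursion or a step, so smooth first and
look at the plot before citing the label.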

**Verify the window actually covers the event.** If the export stops an hour
before the failure, say so and **do not reason from adjacent data as if it were
the event.** That is the highest-risk error with this source.
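
That check is cheap to run before any analysis. A minimal sketch, assuming the
export and the failure time share one clock and time zone; `lookback`, `max_gap`
and the function names are hypothetical.

```python
from datetime import datetime, timedelta


def uncovered_intervals(timestamps, failure_at, lookback, max_gap):
    """Return (from, to) spans in the window that have no samples."""
    start = failure_at - lookback
    inside = sorted(t for t in timestamps if start <= t <= failure_at)
    # Adding both window edges exposes a late start and an early stop.
    edges = [start, *inside, failure_at]
    return [(a, b) for a, b in zip(edges, edges[1:]) if b - a > max_gap]


def covers_event(gaps, failure_at):
    """False when a gap runs right up to the failure time."""
    return all(end != failure_at for _, end in gaps)


# Synthetic export: one sample a minute from 08:00, stopping at 13:00.
failure_at = datetime(2025, 1, 1, 14, 0)
samples = [datetime(2025, 1, 1, 8, 0) + timedelta(minutes=m)
           for m in range(301)]
gaps = uncovered_intervals(samples, failure_at, timedelta(hours=6),
                           timedelta(minutes=5))
print(gaps, covers_event(gaps, failure_at))
```

Here the only gap is 13:00 to 14:00, which is exactly the hour that matters, so
the window does not cover the event.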

**No sensor data at all is very common** — most assets in most plants are not
instrumented. Proceed on the other four sources and say plainly that sensor
evidence was unavailable. This is not a degraded run; it is the normal one.

---

## 3. Maintenance history

What has broken before, what fixed it, what has been replaced recently.

Weight **recency and symptom similarity** together. A part replaced last week is
relevant to a failure this week in a way a five-year-old record is not, both
because the new part may itself be faulty and because it may have been installed
incorrectly.
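
One simple way to combine the two is to multiply similarity by an exponential
decay on age. This is a sketch under stated assumptions: the 180-day half-life,
the 14-day "recent" cut-off, the record keys and the sample values are all
hypothetical.

```python
def weight(similarity, age_days, half_life_days=180):
    """Similarity in [0, 1], halved for every half-life of age (assumed)."""
    return similarity * 0.5 ** (age_days / half_life_days)


def rank_history(records, recent_days=14):
    """Sort by combined weight and list recent replacements separately."""
    ranked = sorted(records, reverse=True,
                    key=lambda r: weight(r["similarity"], r["age_days"]))
    recent = [r["wo"] for r in records
              if r["part_replaced"] and r["age_days"] <= recent_days]
    return [r["wo"] for r in ranked], recent


# Hypothetical sample data.
history = [
    {"wo": "WO-1", "similarity": 0.9, "age_days": 1825, "part_replaced": True},
    {"wo": "WO-2", "similarity": 0.6, "age_days": 7, "part_replaced": False},
    {"wo": "WO-3", "similarity": 0.0, "age_days": 5, "part_replaced": True},
]
order, recent = rank_history(history)
print(order, recent)
```

A product scores zero when the symptom text does not match, so recent
replacements are listed on their own: WO-3 ranks last but still surfaces.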

**A new asset with no history falls back to the manual and to sibling assets of
the same model.** State which you used.
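
The fallback is easier to report honestly if the selection step returns its own
provenance. A small sketch, assuming hypothetical record keys `asset` and
`model` and a `has_manual` flag supplied by the caller.

```python
def select_history(records, asset, model, has_manual):
    """Return the records to use and a list naming where they came from."""
    own = [r for r in records if r["asset"] == asset]
    if own:
        return own, ["this asset's history"]

    # No history of its own: fall back to the manual and same-model siblings.
    siblings = [r for r in records if r["model"] == model]
    used = ["manual"] if has_manual else []
    if siblings:
        count = len({r["asset"] for r in siblings})
        used.append(f"{count} sibling asset(s) of model {model}")
    return siblings, used


# Hypothetical sample data: M9 is new, M1 and M2 are the same model.
records = [
    {"wo": "WO-1", "asset": "M1", "model": "X"},
    {"wo": "WO-2", "asset": "M2", "model": "X"},
    {"wo": "WO-3", "asset": "M3", "model": "Y"},
]
chosen, used = select_history(records, "M9", "X", has_manual=True)
print([r["wo"] for r in chosen], used)
```

An empty `used` list means neither fallback was available, which is itself worth
stating.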

---

## 4. Photos — a genuine multimodal advantage

Technicians photograph what they see, and always have. Read them for:

- Visible damage, leaks, scoring, discolouration, wear patterns
- Part numbers on the failed component, which shortens the repair
- Display readings and fault codes on the machine's own panel

**Describe what is visible. Never assert a diagnosis from an unclear image.** A
blurry photo of a dark housing supports nothing, and saying so costs nothing.

> *"The photo shows fluid pooled below the left side of the housing and
> discolouration around the upper bearing cap. I can't tell from this image
> whether the fluid is coolant or hydraulic oil, and that distinction changes
> the diagnosis — worth a look."*

---

## 5. The manufacturer's manual

The manual is usually a PDF in a document library that nobody opens during a
breakdown, yet it contains exactly what is needed: troubleshooting trees keyed
to fault codes, tolerances, and specified procedures.

Match the fault code the machine is displaying to the manufacturer's own tree,
and **cite the page**. A manufacturer's stated tolerance beats an inference every
time.
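
The lookup can be sketched so that a match always carries its page and a miss is
reported as a miss. This assumes the troubleshooting tree has already been
extracted into an index keyed by upper-case fault code; the code `DEMO-1`, its
steps and its page number are placeholders, not from any real manual.

```python
from dataclasses import dataclass


@dataclass(frozen=True)
class ManualEntry:
    """Hypothetical extract of one branch of the troubleshooting tree."""
    page: int
    steps: tuple


def lookup_fault(index, displayed_code):
    """Match the code exactly; never substitute a similar-looking one."""
    code = displayed_code.strip().upper()
    entry = index.get(code)
    if entry is None:
        return f"{code}: not found in the manual index, no page to cite"
    steps = "; ".join(entry.steps)
    return f"{code}: {steps} (manual p. {entry.page})"


# Placeholder index entry.
index = {"DEMO-1": ManualEntry(12, ("check coupling", "check bearing"))}
print(lookup_fault(index, " demo-1 "))
print(lookup_fault(index, "DEMO-7"))
```

Exact matching is deliberate: a code misread from a photo or panel should fail
visibly rather than lead to the wrong branch of the tree.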

---

## The citation rule

Every candidate cause carries the evidence behind it, including the **specific
prior work order numbers**, so the technician can read what was actually done
last time rather than taking a ranked list on trust.

**A candidate with no citation is a guess, and is labelled as one.** It is not
omitted: an experienced hunch is worth stating. But it is marked as reasoning
rather than evidence, so the technician can see which of the five sources each
cited candidate came from, and that this one came from none of them.
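
The rule can be built into the data structure, so the label follows from the
citations instead of from memory. A minimal sketch; the class names, the short
source names, the label wording and the sample candidates are assumptions.

```python
from dataclasses import dataclass

# Assumed short names for the five evidence sources.
SOURCES = {"close-out note", "sensor", "history", "photo", "manual"}


@dataclass(frozen=True)
class Citation:
    source: str  # one of SOURCES
    ref: str     # work order number, manual page, sensor window, and so on

    def __post_init__(self):
        # Reject citations that point at nothing specific.
        if self.source not in SOURCES or not self.ref.strip():
            raise ValueError("a citation needs a known source and a reference")


@dataclass(frozen=True)
class Candidate:
    cause: str
    citations: tuple = ()

    def render(self):
        """Show the evidence, or label the candidate as a guess."""
        if not self.citations:
            return f"{self.cause} [GUESS: reasoning only, no evidence cited]"
        cited = "; ".join(f"{c.source} {c.ref}" for c in self.citations)
        return f"{self.cause} [{cited}]"


# Hypothetical candidates.
candidates = [
    Candidate("Coupling misalignment",
              (Citation("close-out note", "WO-A"), Citation("manual", "p. 12"))),
    Candidate("Loose mounting bolt"),
]
for candidate in candidates:
    print(candidate.render())
```

Both candidates reach the technician, and only one of them looks like evidence.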
