---
name: breakdown-to-next-report
description: "Runs the chain from a machine going down to the diagnosis landing in tomorrow's production report: reads the sensor window, the maintenance history and its free-text close-out notes, technician photographs and the manufacturer's manual together, ranks likely causes with the cheapest test that tells them apart, then folds the diagnosis and its downtime into the next morning's downtime log and exceptions. Use when someone says \"run the breakdown chain,\" \"a machine went down,\" \"diagnose this and get it into the report,\" or \"breakdown to next report.\""
compatibility: "Requires none. Chains breakdown-diagnosis and daily-production-report. Reads a CMMS connector (Limble is the worked example) for assets, history and PM plans when connected, plus a historian export and uploaded photos. Runs with no sensor data and no connector at all. Safety implications surface before any diagnosis. The diagnosis is advisory throughout and is never written back to a ticket."
---

# Breakdown to Next Report

Chain 4. `breakdown-diagnosis` → `daily-production-report`.

Every minute a machine is down, the plant is not producing. The largest
component of MTTR (mean time to repair) is usually not the repair; it is
working out what is actually wrong. This chain does that part, then makes sure
the answer does not evaporate before the morning meeting.

**Quick start**

```
→ Capture the event: asset, time down, symptom, fault codes
→ SAFETY FIRST. Any safety implication surfaces before any diagnosis. Always
→ Read sensor window, maintenance history, close-out notes, photos, the manual
→ Rank causes. Each CITES specific prior work orders. No citation means a guess
→ The technician works the list. The chain pauses here by nature
→ The diagnosis and its downtime land in the next report's log and exceptions
```

---

## Inputs

| Input | Source | Form |
|---|---|---|
| The breakdown event | A user report, or a maintenance work order | Conversation, CMMS connector or maintenance export |
| Sensor window around the failure | Historian export, scheduled or on demand | CSV |
| Technician photos | Uploaded, or read from M365 | Images |
| Everything else | Whatever the two member skills read | See each skill |

---

## The five steps

**1. A machine goes down.**

**2. Read the evidence together** — the recent sensor window, the maintenance
history including its free-text close-out notes, the technician's photographs,
and the manufacturer's manual. The close-out notes are the highest-signal input
and the least used: they hold the technician's own prose account of what they
found, and nobody ever aggregates them.

**3. Rank the likely causes**, each with the evidence supporting it, **the
cheapest and fastest test that tells it apart from the others**, and the
expected fix. Every candidate cites the specific prior work orders behind it,
so the technician can read what was actually done last time. A candidate with
no citation is a guess and is labelled as one.

**4. The technician works the list.** The chain pauses here by nature: this is
a person at a physical machine.

**5. The diagnosis and the resulting downtime feed into the next production
report's downtime log and exceptions**, through `daily-production-report`.
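
Step 3's citation rule can be sketched in a few lines. This is a minimal
sketch that uses the three sub-headings `breakdown-diagnosis` defines: the
`Candidate` class, its field names, `render_candidate` and the citation label
wording are hypothetical.

```python
from dataclasses import dataclass, field


@dataclass
class Candidate:
    """One candidate cause. Class and field names are hypothetical."""

    cause: str
    evidence: str
    test: str  # cheapest, fastest check that tells it apart from the others
    fix: str
    work_orders: list = field(default_factory=list)  # prior work order IDs


def render_candidate(rank, candidate):
    """Format one ranked candidate, labelling it a guess if nothing is cited."""
    if candidate.work_orders:
        basis = "cites " + ", ".join(candidate.work_orders)
    else:
        basis = "GUESS: no citation"  # assumed label wording
    return (
        f"{rank}. {candidate.cause} [{basis}]\n"
        f"   Evidence: {candidate.evidence}\n"
        f"   First check: {candidate.test}\n"
        f"   Expected fix and repair path: {candidate.fix}"
    )
```

Deriving the label from the citation list, rather than storing it separately,
means an uncited candidate cannot be printed without it.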

**State the match rule, and say the stoppage was counted once.** The
diagnosis record and the MES downtime row describe the same stoppage. The
chain matches them on **asset plus start time** (same `asset_id`, and
`started_at` within the same shift), and the report carries one row for the
stoppage, with the diagnosis fields attached to it. The output must contain two
lines: *"Matched the diagnosis record to MES row <asset, started_at> on asset
plus start time"* and *"counted once."* Where no MES row matches, say so; the
diagnosis record then stands alone as the row. Flagging the possible
double count without stating the rule leaves the reader to reconcile it.
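
A minimal sketch of the match rule. `asset_id` and `started_at` come from the
rule itself, and `shift` and `production_day` from the downtime record
contract; everything else is an assumption: the nearest start time winning
when an asset stopped twice in one shift, MES values taking priority on shared
fields, and the hypothetical names `shift_key` and `fold_in`.

```python
def shift_key(record):
    """Identify the shift from the record's production_day and shift fields."""
    return record["production_day"], record["shift"]


def fold_in(mes_rows, diagnosis):
    """Hypothetical helper: return (log rows, output lines)."""
    rows = [dict(row) for row in mes_rows]  # copy, so inputs stay untouched
    matches = [
        row for row in rows
        if row["asset_id"] == diagnosis["asset_id"]
        and shift_key(row) == shift_key(diagnosis)
    ]
    if not matches:
        # The diagnosis record becomes the row. The wording is assumed.
        note = "No MES row matched; the diagnosis record stands alone as the row."
        return rows + [dict(diagnosis)], [note]

    # Assumption: the closest start time wins if several rows share the shift.
    best = min(
        matches, key=lambda row: abs(row["started_at"] - diagnosis["started_at"])
    )
    for key, value in diagnosis.items():
        if best.get(key) is None:  # assumption: MES values are kept if present
            best[key] = value
    lines = [
        f"Matched the diagnosis record to MES row {best['asset_id']}, "
        f"{best['started_at'].isoformat()} on asset plus start time",
        "counted once.",
    ]
    return rows, lines
```

On a match the row count does not change, which is what "counted once" means in
practice.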

---

## Approval gates

**Step 4 is the pause, and it is not a gate the plugin enforces.** It is a
human working a machine, and the chain simply has nothing to do until that
person is done.

**Say whether step 4 happened.** The record carries `technician_step`:
`confirmed` when the technician came back with a confirmed or corrected cause,
`pending` while the chain waits, `skipped` when the record was folded in with
no technician step (a test, a demo, or "put it in the report now"). The output
states it in one line, and the report carries it beside the cause: *"cause
proposed, technician step skipped"* reads differently from *"cause proposed,
technician still working"*.
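
One way to keep the three states distinct is a lookup that refuses anything
else. In this sketch the `pending` and `skipped` wording is quoted from above;
the `confirmed` wording, the name `cause_status` and the choice to raise on a
missing value are assumptions.

```python
STEP_WORDING = {
    "confirmed": "cause confirmed or corrected by the technician",  # assumed
    "pending": "cause proposed, technician still working",
    "skipped": "cause proposed, technician step skipped",
}


def cause_status(record):
    """Hypothetical helper: the one-line status printed beside the cause."""
    step = record.get("technician_step")
    if step not in STEP_WORDING:
        # Assumption: fail loudly rather than default to any one state.
        raise ValueError(f"unrecognised technician_step: {step!r}")
    return STEP_WORDING[step]
```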

**The diagnosis is advisory throughout.** Whether a CMMS connector may close or
update work orders is unconfirmed (Limble's write scope is not public), so the
output is a draft the technician applies, never an automatic ticket update.
Nothing here writes to a system.

**Safety outranks the sequence.** Where a failure has a safety implication, it
surfaces **first**, before any diagnosis. Never let a diagnosis suggestion
precede a safety flag.
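
The ordering rule is checkable. A small sketch, assuming the draft reply is
held as `(kind, text)` pairs; that shape, the kind labels and the name
`safety_comes_first` are hypothetical.

```python
def safety_comes_first(sections):
    """True if every safety section precedes the first diagnosis section.

    Assumption: sections is a list of (kind, text) pairs, with kinds
    "safety" and "diagnosis" among the labels.
    """
    kinds = [kind for kind, _ in sections]
    if "safety" not in kinds or "diagnosis" not in kinds:
        return True  # only one kind present, so nothing can be out of order
    last_safety = max(i for i, kind in enumerate(kinds) if kind == "safety")
    return last_safety < kinds.index("diagnosis")
```

Comparing the *last* safety section with the *first* diagnosis section also
catches a second flag that slipped in lower down.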

---

## The handoff is the chain's whole risk

`breakdown-diagnosis` emits a downtime record in **exactly** the shape
`daily-production-report` consumes, with **no transformation step in between**.

The reason is specific: the report already reads downtime events from the MES
or historian export. A record arriving from a diagnosis is a **row in that same
log**, not a separate feed. If the two shapes differ, the report has to
reconcile them, and a reconciliation step between two sources of downtime is
exactly how a stoppage gets counted twice or dropped.

Read `../../shared/contracts/downtime-record.md`.

Two fields carry weight across the handoff. `safety_flagged` is required, and a
missing value is treated as unknown rather than false. `duration_minutes` is
null while the machine is still down and **never zero**, because a zero would
rank an ongoing outage last in a log sorted longest-first by minutes.
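
A minimal sketch of those two field rules, reading the record without reshaping
it. The field names are the ones above; the function names, the returned labels
and the `still_down` argument are hypothetical, and the contract file remains
the authority.

```python
def safety_state(record):
    """Hypothetical helper: a missing value is unknown, never false."""
    value = record.get("safety_flagged")
    if value is None:
        return "unknown"
    return "flagged" if value else "not flagged"


def check_duration(record, still_down):
    """Hypothetical helper: raise if duration_minutes breaks the rule."""
    minutes = record.get("duration_minutes")
    if still_down and minutes is not None:
        raise ValueError("duration_minutes must be null while the machine is down")
    if minutes == 0:
        raise ValueError("duration_minutes is never zero")
```

The explicit `is None` test matters: a plain truthiness check would treat a
missing flag and `False` as the same thing.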

---

## Output

**Every document this skill produces is printed in the reply, in full.**
Saving a copy to a file as well is fine (Word or Excel per
`../../shared/replies.md`, never `.txt`); a file *instead of* the reply is not.
The person reads the reply, and every delimited block and outbound check lives
in it. A document that exists only on disk has been neither seen nor checked.
**A record handed to another skill is saved and summarised, never pasted as
raw YAML**; memory blocks are written where the plant's memory lives; and the
name on an approval is asked, never taken from the account. All three per
`../../shared/replies.md`.

The chain produces the ranked candidate causes with their evidence and
discriminating tests, the cited history behind each, a plain statement of what
the sensor data showed, the PM plan adjustment drafted for the planner, and the
structured downtime record that flows into the next report.

**The figures block** — required. How many maintenance records the asset has,
how many carried usable notes, how many downtime events and minutes: each is
printed from a query run in this session, listed with that query, and quoted by
the prose rather than retyped. A chain summary is where a count most often
drifts from the step that produced it. Follow
`../../shared/computed-figures.md`.
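
As a sketch of the idea, assume the exports have been loaded into SQLite. The
table names, the `usable_note` column, the figure names and the line layout are
all hypothetical; the shared file sets the real format.

```python
import sqlite3

# Hypothetical schema: work_orders(asset_id, usable_note) and
# downtime(asset_id, duration_minutes).
QUERIES = {
    "maintenance_records":
        "SELECT COUNT(*) FROM work_orders WHERE asset_id = ?",
    "records_with_usable_notes":
        "SELECT COUNT(*) FROM work_orders WHERE asset_id = ? AND usable_note = 1",
    "downtime_events":
        "SELECT COUNT(*) FROM downtime WHERE asset_id = ?",
    # SUM skips NULL, so an ongoing stoppage adds an event but no minutes.
    "downtime_minutes":
        "SELECT SUM(duration_minutes) FROM downtime WHERE asset_id = ?",
}


def figures_block(conn: sqlite3.Connection, asset_id: str):
    """Run each query now; return the values and the printable block."""
    figures = {
        name: conn.execute(sql, (asset_id,)).fetchone()[0]
        for name, sql in QUERIES.items()
    }
    lines = [f"{name} = {figures[name]}  [{sql}]" for name, sql in QUERIES.items()]
    return figures, "\n".join(lines)
```

The prose then interpolates from `figures`, so the summary and the block cannot
disagree.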

**The Operations command-center page, maintenance section** — an artifact you
place. Read `../../shared/command-center.md`.

---

## Edge cases and failure modes

- **No sensor data for this asset:** very common, because most machines are not
  instrumented. Proceed on history, notes, photos and the manual, and say
  clearly that sensor evidence was unavailable.
- **A new machine with no history:** fall back to the manual and to sibling
  assets of the same model.
- **Close-out notes are terse or useless:** report the coverage honestly
  rather than over-reading "fixed."
- **Photos are ambiguous:** describe what is visible. Do not assert a
  diagnosis from an unclear image.
- **The machine is still down when the report runs:** the record carries a
  null duration, leads the exceptions, and is excluded from the minutes
  ranking, with that exclusion stated.
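
The still-down case can be sketched as a partition on the null duration. The
name `split_for_report` and the wording of the exclusion note are assumptions,
not what `daily-production-report` prescribes.

```python
def split_for_report(rows):
    """Hypothetical helper: return (ongoing, ranked, exclusion note)."""
    # Ongoing stoppages go to the top of the exceptions.
    ongoing = [row for row in rows if row["duration_minutes"] is None]
    # Only finished stoppages are ranked, longest first.
    ranked = sorted(
        (row for row in rows if row["duration_minutes"] is not None),
        key=lambda row: row["duration_minutes"],
        reverse=True,
    )
    note = None
    if ongoing:
        # Assumed wording for the stated exclusion.
        note = f"{len(ongoing)} ongoing stoppage(s) excluded from the minutes ranking."
    return ongoing, ranked, note
```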

---

## Degradation

| Not available | What happens |
|---|---|
| The historian export | Run on history, notes, photos and the manual. Say sensor evidence was unavailable |
| The current PM plan | The PM-plan-adjustment step degrades to a recommendation that first asks what today's interval is. **The step stays either way** |
| **A CMMS connector** (Limble or any other) | See below |

**Check the freshness of anything export-sourced, and say it.** A scheduled
export that silently stopped is the normal failure here, and a diagnosis built
on a stale sensor window or stale history reads exactly like one built on
current data. Name the age of each source in the output.
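
A minimal sketch of naming each source's age, assuming every export carries a
timestamp or none at all. The name `age_lines`, the `STALE` marker and the
26-hour default (a nightly export plus some slack) are hypothetical.

```python
from datetime import timedelta


def age_lines(exported_at, now, max_age=timedelta(hours=26)):
    """Hypothetical helper: one age line per source.

    exported_at maps a source name to its export datetime, or None if unknown.
    max_age is an assumed threshold, not a value from this skill.
    """
    lines = []
    for name, stamp in exported_at.items():
        if stamp is None:
            lines.append(f"{name}: age unknown")
            continue
        age = now - stamp
        marker = " (STALE)" if age > max_age else ""
        lines.append(f"{name}: {age.total_seconds() / 3600:.1f} h old{marker}")
    return lines
```

Fresh sources are printed too, so a missing line cannot be mistaken for a clean
check.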

**If Limble isn't included, or no CMMS connector is live** (the default), this
is the chain that changes most. It still runs end to end: step 2 reads
maintenance history from a scheduled export rather than live tickets, and
everything downstream is unchanged. What is lost is the chain's real-time
character. A breakdown is happening *now*, while a nightly export stops at last
night, so the tickets closest to the event are exactly the ones missing.

**Any of three mitigations satisfies step 2**, and all three are cheap: an
on-demand export the technician triggers, pasted or uploaded work orders for
that asset, or the technician simply describing recent work in conversation.
Build the chain so any one of them is enough.
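
"Any one is enough" can be sketched as a membership check rather than a
required sequence. The source labels, the name `recent_history_note` and the
wording are all hypothetical.

```python
# Hypothetical labels for the three mitigations.
MITIGATIONS = ("on_demand_export", "uploaded_work_orders", "technician_account")


def recent_history_note(available):
    """Hypothetical helper: say where the recent history came from."""
    if "cmms_live" in available:  # assumed label for a live connector
        return "Recent history: live CMMS tickets."
    found = [name for name in MITIGATIONS if name in available]
    if found:  # a single mitigation is sufficient
        return "Recent history: covered by " + ", ".join(found) + "."
    return (
        "Recent history: scheduled export only; "
        "tickets closest to the event may be missing."
    )
```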

---

## Chain position

**This is Chain 4 itself.** Members: `breakdown-diagnosis`,
`daily-production-report`.

**Metric.** MTTR, owned by `breakdown-diagnosis`. Downtime cost visibility,
owned by `daily-production-report`, which prices downtime against the
configured cost-per-hour on every run.
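
The pricing is presumably minutes converted to hours, times the configured
rate. A sketch under that assumption; the name `downtime_cost` and leaving an
ongoing stoppage unpriced are assumptions here, and `daily-production-report`
owns the actual calculation.

```python
def downtime_cost(duration_minutes, cost_per_hour):
    """Hypothetical helper: assumes a flat cost-per-hour rate."""
    if duration_minutes is None:
        return None  # assumption: still down, so no final cost yet
    return duration_minutes / 60 * cost_per_hour
```

With illustrative numbers only, 90 minutes at 1,000 per hour prices at 1,500.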

---

## Reference files

| File | Load when |
|---|---|
| `../breakdown-diagnosis/SKILL.md` | Steps 2 and 3, and the bad-actor batch mode |
| `../daily-production-report/SKILL.md` | Step 5 |
| `../../shared/contracts/downtime-record.md` | The handoff — the shape that must not be transformed |
| `../../shared/command-center.md` | The Operations page, and why it is never a write |
| `../../shared/computed-figures.md` | Before stating any count — the figures block |
