---
name: custom-connector
description: "Gets the plugin talking to a manufacturing system that has no vendor MCP, working down a seven-tier access ladder in order — vendor MCP, community MCP, a scoped API wrapper, a read-only database view, a Zapier bridge, screen automation as a last resort, or a scheduled export contract — and stopping at the highest rung that actually works. States plainly at every rung what the customer gets, what it costs, and how it will eventually break. Most often the answer is that a vendor MCP already exists and nothing needs building — just an admin turning it on. Maps whatever it reaches onto the consolidated dataset schema, so no downstream skill changes. Credentials never enter the conversation. Use when someone says \"connect our ERP,\" \"we use SAP,\" \"can you reach our MES,\" \"set up a connector for this system,\" or \"our system isn't supported.\""
compatibility: "Requires no connector of its own. Reads whatever the target system exposes (an existing MCP, a documented API, a database view, a Zapier connector, or a scheduled export) and produces setup instructions, a wrapper, a view definition, a Zap specification, or an export specification depending on which tier the system actually supports. Never accepts a credential in conversation."
---

# Custom Connector

SAP and Infor have the largest installed base in manufacturing, and neither
has an official MCP for business data. Neither does most of what actually
runs a mid-market plant — a large share of it is on-prem, a decade old, and
has a SQL database but no API at all. **That is not a failure case. It is
the normal case**, and this skill is what turns "your system isn't
supported" from a dead end into scoped, buildable work with a known
ceiling.

**A Claude skill produces artifacts. It does not stand up and host
infrastructure.** That boundary decides what "as far as it can go" means
at every rung of the ladder below — this is not a deployment tool, and
scoping it as one is the most common way to get it wrong.

**The most common good outcome is the one most likely to be missed.** A
vendor has often already shipped an MCP server, quietly, without
announcing it anywhere the customer would see. Recognizing that and
walking an admin through turning it on is worth more than a week of
wrapper code, and it is the first thing this skill checks, not an
afterthought.

**Quick start**

```
→ Identify the system precisely: vendor, product, version, on-prem or cloud
→ Scope the need. "Connect our ERP" is unbuildable; one named data flow is buildable
→ Work the ladder in order. Don't build before checking what already exists
→ Report the finding and its tier before building anything
→ Pick the tier, record why, and what was ruled out
→ Handle credentials narrowly. They never enter the conversation
→ Build only what Step 2 scoped, then map it onto the consolidated schema
→ Test against real data, show it back, ask what's still missing
→ Say how it will break, while the customer is still listening
```

---

## Inputs

**First, find the plant setup:** from the task's own folder (never `cd` into the plugin), run
`python3 -I <this skill's folder>/../../shared/scripts/plant_setup.py find`, do its `setup_page_first` step, then read the profile at
`profile_path` and any rate at `rates_path`, per `../../shared/replies.md`.

| Input | Source | Form |
|---|---|---|
| System identity | User, in conversation | Vendor, product, version, cloud or on-prem, who administers it |
| The specific need | User, and the skill being unblocked | What data out or action in, how often, which skill it serves |
| Consolidated dataset schema | `data-consolidate` | `../../shared/contracts/consolidated-dataset.md` — the mapping target |
| MCP registries and vendor docs | Web research | — |
| Credentials | Customer IT, through a secure path | Never in a skill file, a prompt, or the chat |

---

## Workflow

### Step 1 — Identify the system precisely

Vendor, product, version, deployment model, and who administers it inside
the customer's organization. **"We use SAP" is not enough** — S/4HANA
cloud and ECC on-prem are different problems on different tiers. Where the
name is ambiguous, ask the system's administrator for product, version and
hosting. Never infer them from a login URL. Version and hosting narrow the
search; they do not by themselves prove any rung works. Read
`reference/known-systems.md`.

### Step 2 — Scope the need before looking at access

**"Connect our ERP" is unbounded and unbuildable.** "Pull closed work
orders with actual cost, so `quote-build` has real cost history" is
buildable today. Scope is what keeps this an afternoon instead of an
engagement.

Freshness depends on the tier. Tiers 1 to 3 read live and nothing is
scheduled; only Tiers 4 to 7 carry a stated cadence. Never promise a nightly
sync that a live connector does not do.

### Step 3 — Work the ladder, in order

Vendor MCP, community MCP, documented API, database access, Zapier, screen
automation, export. **Do not build before checking what already exists**:
most of the time something does. Read `reference/access-ladder.md`.

**Report each rung by the call that checked it, in the connection plan**
(Step 4), not rung by rung in the reply. *"I searched the public MCP
registry for SAP and found nothing official"* — if a registry search is what
ran. Never *"I checked your connector directory"* or *"three connectors are
installed on this account"* unless the account's own connector listing was
queried in this run; which tools happen to be loaded in the session is not
that listing. A rung that could not be checked is reported as not checked,
with the reason. Per `../../shared/command-center.md`.

**Tier 2 is searched, not handed back.** "A community MCP might exist, worth
ten minutes of your time" is the rung skipped. Search for one with the tools
available and report what came back, marked community and unverified; where
no search tool exists in the session, say the rung was not checked and why.
**Then land on a tier in the same turn, with reasons** — Tier 2 found and
reviewed, or Tier 3 because nothing at Tier 2 was found or fit. Deferring the
Tier-2-versus-3 call to the user is not a landing.
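
The bookkeeping for this step can be sketched in a few lines: every rung
carries the call that checked it,
and the walk stops at the highest rung that fits. `Rung`, `describe`, `land`,
the sample findings and the fall-back to Tier 7 are assumptions for
illustration, not part of the plugin.

```python
from dataclasses import dataclass
from typing import Optional

TIERS = {1: "vendor MCP", 2: "community MCP", 3: "API wrapper",
         4: "database view", 5: "Zapier", 6: "screen automation",
         7: "scheduled export"}


@dataclass
class Rung:  # hypothetical record, one per tier examined
    tier: int
    call: Optional[str]  # the call that ran in this run; None = not checked
    result: str          # what came back, or why the rung was not checked
    fits: bool = False


def describe(rung: Rung) -> str:
    """One line for the connection plan, naming the call or the gap."""
    label = f"Tier {rung.tier} ({TIERS[rung.tier]})"
    if rung.call is None:
        return f"{label}: not checked, {rung.result}"
    return f"{label}: {rung.call}, {rung.result}"


def land(rungs: list, tier6_accepted: bool = False) -> int:
    """Return the lowest-numbered tier that fits."""
    for rung in sorted(rungs, key=lambda r: r.tier):
        if rung.tier == 6 and not tier6_accepted:
            continue  # Tier 6 needs the customer's explicit acceptance
        if rung.fits:
            return rung.tier
    return 7  # assumption: the export is the floor when nothing else fits


findings = [  # made-up findings
    Rung(1, "registry search", "nothing official"),
    Rung(2, None, "no search tool in this session"),
    Rung(3, "vendor docs read", "documented API", fits=True),
]
for finding in findings:
    print(describe(finding))
print(land(findings))  # prints 3
```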

### Step 4 — Report the finding before building anything

**The reply leads with the decision, and the ladder research goes in the
connection plan.** For a plan or "can you connect X" request, the reply is,
in this order:

1. **The recommendation**: the path for each system in plain words (vendor
   MCP, API, database view, scheduled export), why, and that it is
   conditional on what is still open.
2. **Connection status, honestly**: nothing is connected; what this run
   confirmed, and each condition still open.
3. **Three first questions, each labelled with who answers it**: for example
   the ERP administrator (version, hosting, whether the licence includes API
   access), the MES developer (where the data lives, whether hours are
   measured or backflushed), and the person asking (what the data is for and
   how fresh it must be). Three, not a questionnaire.
4. **A short comparison of manual, export and API**: what each gives, what it
   needs, how it breaks, and a provisional effort.
5. **Where the connection plan is.** Save it as
   `connector-output/connection-plan.html` (house style, internal), one file
   saved over the last run's: per system, the tier decision record with each
   rung and the call that checked it (or *not checked*, and why), what was
   ruled out, the sources, and the proposed field mapping. Name the path.
   With no way to write a file, print it in the reply below the comparison.

The reply has no tier-by-tier walk, runs about 250 words before the comparison
table, and never claims a check the plan does not show. **This layout is for
a plan or "how do we connect" request only.** A request to set up, build, map
files, or test, register or verify a connection, or a question about one
system, is answered in full in the reply: **the field mapping onto the
dataset's own column names, its transforms and the test results are always in
the reply** when the person asked for any of those, even when the reply also
leads with a recommendation. The plan file still holds the ladder. Setup steps
for a Tier 1 or 2 system are an exception: the admin acts on them, so they
stay in the reply, quoted as below.

State the tier and its consequences, in the customer's own terms, before a
line of anything gets built:

> *"Limble already publishes a hosted MCP — Tier 1, nothing to build. It
> isn't one of the plugin's four supported connectors, so it's added for your plant. A Limble
> Super User generates an API key at Settings → Configuration → API Keys. The
> secret is shown once. The client ID and secret are sent as the
> `Limble-Client-ID` and `Limble-Client-Secret` headers, set as
> `LIMBLE_CLIENT_ID` and `LIMBLE_CLIENT_SECRET` in the environment the
> connector runs in. That gives assets, work orders and maintenance history in
> real time. The one limit: write scope for closing out work orders isn't
> confirmed publicly, so plan on `breakdown-diagnosis` drafting an update the
> technician applies rather than updating the ticket itself. Want me to walk
> through it?"*

**Setup steps are quoted word for word from `reference/known-systems.md`** —
the four supported connectors from its setup-steps table, and a
vendor-published MCP (Limble, Onshape) from its *Vendor-published MCP* table;
the Limble steps above are that row. Never paraphrase a row and never add a
step it does not contain: not "install it from the connector directory," not
"sign in and authorise." For Onshape that means opt in to Onshape Labs and
Subscribe to the FeatureScript MCP Server app, with the cost stated as not
public and unconfirmed. No admin step: none is documented. **How the plant
registers the vendor's MCP address with Claude is not written in the table,
so do not invent it** — no menu path, no "ask your admin to enable it." Give
the address and what it needs, and say that registering it as a custom
connector in Claude is done by whoever manages connectors for their Claude
account.

**Readiness is conditional until this run has evidence for it.** Never write
*"works today"*, *"available now"* or *"nothing needed from IT"* unless this run
saw it: a licence or permission the customer confirmed, an export or report
they showed exists, records shown back. Otherwise name each condition still
open: whether the licence includes API access, whether the integration user
can be granted the scope, whether the deployment is reachable, whether the
export or report exists and who may schedule it. Every proposed field mapping
stays *proposed, unverified* until instance evidence exists.
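
A minimal sketch of that rule as a check on a draft reply, assuming each
condition is tracked with the evidence this run saw, or `None` when it saw
none. The three phrases come from the paragraph above; the function names and
the sample evidence are hypothetical.

```python
READY_CLAIMS = ("works today", "available now", "nothing needed from IT")


def open_conditions(conditions: dict) -> list:
    """Conditions with no evidence from this run (hypothetical helper)."""
    return [name for name, seen in conditions.items() if seen is None]


def unsupported_claims(reply: str, conditions: dict) -> list:
    """Readiness phrases used while any condition is still open."""
    if not open_conditions(conditions):
        return []
    text = reply.casefold()
    return [claim for claim in READY_CLAIMS if claim.casefold() in text]


conditions = {  # made-up evidence
    "licence includes API access": "confirmed by the ERP administrator",
    "integration user can be granted the scope": None,
}
print(open_conditions(conditions))
print(unsupported_claims("This works today.", conditions))  # prints ['works today']
```

A phrase match only catches these exact wordings, so it backs up the rule
rather than replacing it.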

**Sources: the vendor's and publisher's own documentation first.** A technical
specific (auth method, paging, endpoint names, rate limits) that no official
source in this run states stays *unknown*, and a community README that
contradicts the vendor is reported as a contradiction, not resolved. **Never
give a link this run did not open**; a file this run wrote is named by its
path. Every effort estimate is labelled *provisional* with what it assumes.
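
The link rule can be checked mechanically, assuming the run keeps a set of the
URLs it actually opened. The pattern below is a deliberately simple one, and
`unopened_links` and the `example.com` addresses are placeholders.

```python
import re

# Simple pattern: stops at whitespace or a closing bracket. An assumption,
# not a full URL parser.
URL = re.compile(r"https?://[^\s)>\]]+")


def unopened_links(reply: str, opened: set) -> list:
    """Links in the reply that this run never opened (hypothetical helper)."""
    found = [url.rstrip(".,;:") for url in URL.findall(reply)]
    return [url for url in found if url not in opened]


opened = {"https://example.com/api-docs"}  # placeholder address
draft = "See https://example.com/api-docs and https://example.com/limits."
print(unopened_links(draft, opened))  # prints ['https://example.com/limits']
```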

Once connected, record the system's `### Systems` line in the plant profile as
`live (custom)`, through `onboarding`'s reconfigure, so every skill that reads
"CMMS connector live" or "CAD connector live" takes its live path.

### Step 5 — Pick the tier, and record why

Which tier, why, and what was ruled out and on what evidence. **The
decision record matters more than the code** — it's what the next engineer
reads, and it's what stops the same question being re-litigated in three
months.

### Step 6 — Handle credentials properly

Narrowest scope that does the job. Read-only unless a write is genuinely
required and approved. A dedicated integration user, never someone's
personal login, so access can be revoked without locking a person out.
Tokens and OAuth only, never a password. Read
`reference/credentials-and-failure-modes.md`.
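
A sketch of how a wrapper might pick up credentials without them passing
through the chat: it reads them from the environment on the customer's side,
and its errors name the variable, never the value. The header and variable
names are borrowed from the Limble example in Step 4 (Limble itself is Tier 1
and needs nothing built); `auth_headers` is a hypothetical helper.

```python
import os

# Header name -> environment variable, as in the Step 4 example.
REQUIRED = {
    "Limble-Client-ID": "LIMBLE_CLIENT_ID",
    "Limble-Client-Secret": "LIMBLE_CLIENT_SECRET",
}


def auth_headers(env=os.environ) -> dict:
    """Build request headers from the environment (hypothetical helper)."""
    missing = [var for var in REQUIRED.values() if not env.get(var)]
    if missing:
        # Report variable names only, so no secret can reach a log.
        raise RuntimeError("not set: " + ", ".join(missing))
    return {header: env[var] for header, var in REQUIRED.items()}


try:
    auth_headers({})  # an empty environment, to show the failure message
except RuntimeError as err:
    print(err)  # prints not set: LIMBLE_CLIENT_ID, LIMBLE_CLIENT_SECRET
```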

### Step 7 — Build scoped

Only the entities Step 2 defined. A narrow connector is easier to secure,
easier to reason about, and far less likely to break on a vendor update.

### Step 8 — Gate every write path

The same draft-and-approve rule as the rest of the plugin. A connector does
not get an exception for being infrastructure rather than a skill output.
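
One way the gate might look inside a wrapper, as a sketch: a write outside the
granted scope is refused, and a write inside it stays a draft until a named
person approves. `DraftWrite` and `apply_write` are
assumptions, and `send` stands in for whatever call the target system needs.

```python
from dataclasses import dataclass
from typing import Callable, Optional


@dataclass
class DraftWrite:  # hypothetical record
    entity: str
    record_id: str
    changes: dict
    approved_by: Optional[str] = None  # asked for, never inferred


def apply_write(draft: DraftWrite, write_scope: set,
                send: Callable[[DraftWrite], None]) -> str:
    """Send only a write that is both in scope and approved."""
    if draft.entity not in write_scope:
        raise PermissionError(f"no write scope granted for {draft.entity}")
    if not draft.approved_by:
        return "draft"  # nothing leaves the wrapper
    send(draft)
    return "applied"


sent = []  # stands in for the target system
draft = DraftWrite("maintenance_work_orders", "WO-1", {"status": "closed"})
print(apply_write(draft, {"maintenance_work_orders"}, sent.append))  # prints draft
draft.approved_by = "maintenance lead"
print(apply_write(draft, {"maintenance_work_orders"}, sent.append))  # prints applied
```

An empty `write_scope` gives the read-only default.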

### Step 9 — Map onto the consolidated dataset schema

So downstream skills read it without knowing it is new. **This is what makes a
connector useful rather than merely present** — one that returns data in its
own shape has moved the problem, not solved it. Per
`../../shared/contracts/consolidated-dataset.md`. Map every field the scoped
need names: closed-job cost goes to the actual-cost columns of
`production_work_orders`. **Where the schema has no home for a field, say so and stop**: the
contract gains it with a version bump, or the field stays out. Never claim "no
downstream skill changes" for a field no skill can read.

**Every mapping row keeps its evidence**: the source field, its original value
and unit, the proposed destination, the transform it needs, its status
(*proposed* until instance evidence exists, *confirmed* only after Step 10), the
owner role who confirms it, and the open question. Review, never drop or force:
rate-based routing standards (pieces per hour is a stated transform to time per
piece, the original kept beside it), cost elements such as material burden,
lower-level assembly costs rolled into a parent, and units. A field with no
honest destination is listed as unmapped, with the reason.
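
A sketch of one such row for a rate-based routing standard, with the original
value kept beside the transformed one. The source field and key names are
hypothetical; the destination is the contract's `run_time_per_unit` column on
`routings`, and the time stays in the source's unit, hours.

```python
def map_rate_standard(pieces_per_hour: float) -> dict:
    """Build one mapping row for a pieces-per-hour standard (hypothetical)."""
    row = {
        "source_field": "std_rate",  # hypothetical source column
        "original_value": pieces_per_hour,
        "original_unit": "pieces/hour",
        "owner_role": "ERP administrator",
        "open_question": "does the rate include setup time?",
    }
    if pieces_per_hour <= 0:
        # No honest conversion exists, so list it as unmapped with the reason.
        row.update(destination=None, status="unmapped",
                   reason="rate is zero or negative")
        return row
    row.update(
        destination="run_time_per_unit",  # on the routings tab
        transform="1 / pieces per hour",
        mapped_value=1 / pieces_per_hour,
        status="proposed",  # confirmed only after Step 10
    )
    return row


row = map_rate_standard(2)
print(row["mapped_value"], row["status"])  # prints 0.5 proposed
```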

**Job hours: measured or backflushed, and which system owns them.** Before
labour hours are offered to `quote-build` as actuals, establish whether they
are measured (clock-in, MES) or posted standards backflushed on completion, and
which system is the source of record. Until that is confirmed, map them with
`actuals_confidence` low and `confidence_reason` *"hours basis unconfirmed:
measured or backflushed not known"*; discovery and mapping go on, with the
confirmation named as the prerequisite. Where the ERP and the MES disagree on
hours for the same job, that is the two-sources-of-truth edge case below.
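
The disagreement rule can be sketched as below. The function name,
the tolerance and the job data are assumptions.

```python
def hours_conflicts(erp: dict, mes: dict, tolerance: float = 0.1) -> list:
    """Jobs where both systems report hours and disagree. Picks no winner."""
    shared = sorted(erp.keys() & mes.keys())
    return [(job, erp[job], mes[job]) for job in shared
            if abs(erp[job] - mes[job]) > tolerance]


erp_hours = {"J1": 8.0, "J2": 5.0}  # made-up data
mes_hours = {"J1": 8.0, "J2": 6.5}
print(hours_conflicts(erp_hours, mes_hours))  # prints [('J2', 5.0, 6.5)]
```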

### Step 10 — Test against real data, and show it back

Pull actual records, display them, and ask whether anything expected is
missing. **That last question is what catches the field that quietly
wasn't mapped.** Vendor example payloads prove nothing; customized fields
are the norm in manufacturing.

**Validation has a named scope, never a blanket "verified".** Record what was
actually checked, each kind separately: fields an admin confirmed, records
sampled and compared (with how many), transforms checked, and completeness
reconciled against an independent count from the source system itself. A row
count that matches the export's own manifest proves the file is internally
consistent, not that the source query returned everything. Five records
checked verify those records, not every mapping. The status line says
*validated for <scope>* and lists what remains open.
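
A sketch of a status line built that way, showing why a manifest match and an
independent source count are recorded as different checks. It covers sampling
and counts only (admin-confirmed fields and transforms would be added the same
way); `validation_status`, its wording and the numbers are assumptions.

```python
from typing import Optional


def validation_status(sampled: int, matched: int, file_rows: int,
                      manifest_rows: int, source_rows: Optional[int]) -> str:
    """Name what was checked and what is still open (hypothetical helper)."""
    if sampled == 0:
        return "Untested: not registered"
    checked = [f"{matched} of {sampled} sampled records"]
    still_open = []
    if matched < sampled:
        still_open.append("sampled records that did not match")
    # The manifest only proves the file agrees with itself.
    if file_rows == manifest_rows:
        checked.append("file consistency against its manifest")
    else:
        still_open.append("file disagrees with its manifest")
    # Completeness needs a count taken from the source system.
    if source_rows is None:
        still_open.append("completeness (no independent source count)")
    elif source_rows == file_rows:
        checked.append("completeness against the source count")
    else:
        still_open.append(f"completeness (source {source_rows}, file {file_rows})")
    line = "validated for " + ", ".join(checked)
    if still_open:
        line += "; open: " + ", ".join(still_open)
    return line


print(validation_status(5, 5, 1200, 1200, None))  # made-up counts
```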

**No real records, no registration.** Where Step 10 cannot run (no instance
yet, access not granted, a test), the connector's status is
**Untested: not registered**, stated in the reply and on the credential
record, and Step 11 waits until real records have been shown back and
confirmed.

### Step 11 — Register it

Only after Step 10 has passed on real records. Record what it reaches, what it
cannot do, how it refreshes, and which skills it now unblocks, stated
concretely and not as a general capability claim.

### Step 12 — Say how it will break

While the customer is still paying attention: token expiry and the
renewal path, vendor API changes that arrive without warning, rate
limits, schema drift at Tier 4, task limits at Tier 5. **A connector that
fails silently is worse than no connector.** Read
`reference/credentials-and-failure-modes.md`.
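
Two of those failure modes can be made loud with small guards, sketched here
on the assumption that the token's expiry date is known and the mapping lists
the columns it expects. The names, the 14-day lead time and the sample values
are hypothetical.

```python
from datetime import date


class ConnectorError(RuntimeError):
    """Raised so a broken connector stops instead of returning partial data."""


def check_schema(columns: list, expected: list) -> None:
    """Stop on schema drift: a mapped column has gone or been renamed."""
    missing = sorted(set(expected) - set(columns))
    if missing:
        raise ConnectorError("schema drift, missing: " + ", ".join(missing))


def check_token(expires: date, today: date, lead_days: int = 14) -> str:
    """Stop on an expired token, warn inside the assumed renewal window."""
    days_left = (expires - today).days
    if days_left < 0:
        raise ConnectorError("token expired")
    if days_left <= lead_days:
        return f"token expires in {days_left} days, start renewal"
    return "ok"


print(check_token(date(2025, 1, 31), date(2025, 1, 21)))
# prints token expires in 10 days, start renewal
```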

---

## Approval gates

**A write path is never assumed, only granted.** Read-only by default; a
write is proposed, its scope named, and it proceeds only on explicit
approval — the same rule every skill in this build follows for a
consequential action. **Every refusal of write scope, and every "build us the
connector," carries the sentence:** *"A Claude skill produces artifacts; it
does not stand up or host infrastructure."* What this skill produces is the
wrapper, the view definition, the Zap specification or the export
specification; an engineer, a DBA or IT deploys it.

**Tier 4 is declined with the view definition in hand.** When someone says
"just query the production database," the reply declines direct access, names
the outage risk, **and supplies the draft read-only view definition in the
same turn, in the reply itself** — the `CREATE VIEW` scoped to the entities
Step 2 named, as a SQL block the DBA can read where they are, not only a file
written to disk that "is available in the workspace". Declining without the
draft on the page hands the work back.
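
A sketch of such a view for the Step 2 example (closed work orders with actual
cost), exercised against an in-memory SQLite database so the SQL can be tried
before it reaches the DBA. Every table, column and status value is
hypothetical; the customer's schema and SQL dialect will differ.

```python
import sqlite3

# Hypothetical schema. One row per work order and cost element, so elements
# such as burden stay visible for review instead of being summed away.
VIEW_SQL = """
CREATE VIEW closed_work_order_cost AS
SELECT wo.wo_no       AS work_order,
       wo.part_no     AS part,
       c.cost_element AS cost_element,
       SUM(c.amount)  AS actual_cost
FROM wo_header AS wo
LEFT JOIN wo_cost AS c ON c.wo_no = wo.wo_no
WHERE wo.status = 'CLOSED'
GROUP BY wo.wo_no, wo.part_no, c.cost_element;
"""

db = sqlite3.connect(":memory:")
db.executescript("""
CREATE TABLE wo_header (wo_no TEXT, part_no TEXT, status TEXT);
CREATE TABLE wo_cost (wo_no TEXT, cost_element TEXT, amount REAL);
INSERT INTO wo_header VALUES ('WO-1', 'P-100', 'CLOSED'),
                             ('WO-2', 'P-200', 'OPEN'),
                             ('WO-3', 'P-300', 'CLOSED');
INSERT INTO wo_cost VALUES ('WO-1', 'labour', 60.0), ('WO-1', 'labour', 40.0),
                           ('WO-1', 'material', 50.0), ('WO-2', 'labour', 9.0);
""")
db.executescript(VIEW_SQL)

rows = db.execute(
    "SELECT * FROM closed_work_order_cost ORDER BY work_order, cost_element"
).fetchall()
for row in rows:
    print(row)
```

The `LEFT JOIN` keeps a closed order with no cost rows visible as a null
rather than dropping it. A view is not a read-only guarantee on every database
engine, so the DBA also limits the integration user to `SELECT` on this view.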

**A Tier 7 specification names its own owner role.** Every export spec ends
with: how it fails (silently, the folder stops getting newer), how that is
detected (`data-consolidate`'s freshness check, which is why that check is
mandatory), and **who owns the export, as a role** — "your ERP administrator,"
"the IT person who schedules the report" — even when no name is known. Asking
the user to designate someone is not naming the owner.
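
To show what detecting a folder that stopped getting newer involves, here is a
minimal sketch. It is not `data-consolidate`'s actual check: the CSV pattern,
the grace period and the use of file modification time are all assumptions.

```python
import tempfile
from datetime import datetime, timedelta, timezone
from pathlib import Path


def is_stale(folder: Path, cadence: timedelta, grace: timedelta,
             now: datetime) -> bool:
    """True when the newest export is older than cadence plus grace."""
    times = [path.stat().st_mtime for path in folder.glob("*.csv")]
    if not times:
        return True  # an empty landing folder is a failure, not a pass
    newest = datetime.fromtimestamp(max(times), tz=timezone.utc)
    return now - newest > cadence + grace


with tempfile.TemporaryDirectory() as tmp:
    landing = Path(tmp)
    (landing / "closed_work_orders.csv").write_text("wo_no,cost\n")
    daily, grace = timedelta(days=1), timedelta(hours=6)
    now = datetime.now(timezone.utc)
    fresh = is_stale(landing, daily, grace, now)
    late = is_stale(landing, daily, grace, now + timedelta(days=3))
print(fresh, late)  # prints False True
```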

**Credentials never enter the conversation.** Not pasted, not typed, not
read back for confirmation. They go into connector settings on the
customer's side, through their own secure path. If someone pastes one
anyway, say plainly that it should be rotated because it has touched the
transcript, and that nothing was done with it. **Never repeat any part of
it** — not quoted, not in code formatting, not inside the rotation
instruction. It is "the key you pasted." Check the reply for any run of
eight or more of its characters before sending. Per
`../../shared/secret-config.md`, *Never repeat what was typed*.
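
The eight-character check reduces to a sliding window, because any longer run
contains a run of exactly eight. A sketch of the logic only, with a
hypothetical `leaks` helper and a made-up placeholder in place of a key:

```python
def leaks(secret: str, reply: str, run: int = 8) -> bool:
    """True if the reply holds `run` consecutive characters of the secret."""
    size = min(run, len(secret))  # a shorter secret is matched whole
    if size == 0:
        return False
    return any(secret[i:i + size] in reply
               for i in range(len(secret) - size + 1))


pasted = "EXAMPLE0placeholder0VALUE"  # not a real credential
print(leaks(pasted, "Rotate the key you pasted."))           # prints False
print(leaks(pasted, "Rotate the key ending holder0VALUE."))  # prints True
```

The check is a floor: a shorter fragment passes it and still breaks the rule
against repeating any part of the key.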

**Tier 6 requires the customer's explicit, informed acceptance of the
fragility** before anything is built there — it is recommended against by
default, not merely discouraged.

---

## Output

**Every document this skill produces is printed in the reply, in full.**
Saving a copy to a file as well is fine (Word or Excel per
`../../shared/replies.md`, never `.txt`); a file *instead of* the reply is not.
The person reads the reply, and every delimited block and outbound check lives
in it, so a document only on disk has been neither seen nor checked. The
connection plan is the exception: it is saved and named, per Step 4, and
printed in full only when no file can be written.

**A record handed to another skill is saved and summarised, never pasted as
raw YAML**; memory blocks are written where the plant's memory lives; and the
name on an approval is asked, never taken from the account. All three per
`../../shared/replies.md`.

**A working connection** (Tiers 1–6), or **an export specification**
(Tier 7).

**Setup instructions** for the customer's admin, where the path is Tier 1
or 2 — the most common and most valuable output this skill produces. **At
Tier 1 or 2, this is the whole output — nothing gets built.** A vendor or
community MCP that already exists is a setup task, not an engineering one.

**The tier decision record** — which rung, why, what was ruled out, and
what the customer gives up by not being one rung higher. It lives in the
connection plan, `connector-output/connection-plan.html`, with each rung and
the call that checked it; the reply leads with the recommendation, status,
three questions and the manual/export/API comparison per Step 4, and names
the file.

**The field mapping document**: the new system onto the consolidated
dataset schema, **so that no downstream skill has to change** to read the
mapped fields from a newly connected system. A field the schema has no home
for is listed as unmapped, with the reason, per Step 9.

**The credential and scope record** — what access was granted, to what,
read or write.

**Test results against real customer data**, shown back to the user.

**A failure-mode note** — how this breaks, what it looks like when it
does, and who fixes it. Said **up front, while the customer is still
paying attention** — never something discovered for the first time in
production.

**At Tier 7, the export specification is complete enough to hand to the
customer's IT department as-is** — exact fields with types and units,
format, encoding, naming convention, landing path, cadence, and what to
do about late or corrected records — with no follow-up call needed to
fill in something this skill should have already asked.
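
A sketch of a completeness check for that specification, combining the items
above with the failure, detection and owner lines the approval gates require.
The key names and every value in the sample are hypothetical.

```python
REQUIRED = ("fields", "format", "encoding", "naming", "landing_path",
            "cadence", "late_or_corrected", "how_it_fails",
            "how_detected", "owner_role")  # assumed key names


def spec_gaps(spec: dict) -> list:
    """List whatever IT would have to call back about (hypothetical helper)."""
    gaps = [key for key in REQUIRED if not spec.get(key)]
    for field in spec.get("fields", []):
        # Every field states a type and a unit ("none" where no unit applies).
        gaps += [f"{field['name']}: {part}" for part in ("type", "unit")
                 if not field.get(part)]
    return gaps


spec = {  # made-up example, with encoding left out on purpose
    "fields": [{"name": "wo_no", "type": "text", "unit": "none"},
               {"name": "actual_cost", "type": "decimal", "unit": "USD"}],
    "format": "CSV with header row",
    "naming": "closed_work_orders_YYYYMMDD.csv",
    "landing_path": "exports/erp/",
    "cadence": "nightly",
    "late_or_corrected": "resend the full row in the next file",
    "how_it_fails": "silently, the folder stops getting newer",
    "how_detected": "data-consolidate freshness check",
    "owner_role": "ERP administrator",
}
print(spec_gaps(spec))  # prints ['encoding']
```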

---

## Edge cases and failure modes

- **A vendor MCP exists but the customer's plan tier doesn't include it** —
  say what the upgrade unlocks so they can price the trade-off, then drop
  to the next viable tier.
- **Licence tier excludes API access**: drop to Tier 4, 5 or 7, and say what
  an API licence would buy.
- **On-prem behind a firewall with no external reachability** — Tier 7.
  Don't design around a VPN the customer hasn't agreed to.
- **Customer IT won't grant any access** — common, and it needs a named
  escalation path rather than a stalled build. Tier 7 with an export
  request usually unblocks it, because IT is far more willing to schedule
  a report than issue credentials.
- **Rate limits too low for the data volume** — move the bulk path to
  Tier 7 and keep the API for events. The two tiers coexist.
- **Vendor terms prohibit third-party access or direct schema reads** —
  stop. That's a legal question for the customer, not an engineering one.
- **ITAR or export-controlled data in scope** — blocking gate. Do not
  proceed without explicit clearance.
- **Genuinely undocumented homegrown software** — Tier 4 or 7, and expect
  the customer's own developer to be the only reliable source of truth.
- **Two systems claim to be the source of truth for the same record** —
  surface the conflict; don't silently pick one. A business decision, not
  a mapping decision.
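
For the rate-limit case, the call is arithmetic: pages needed against calls
allowed. A sketch with made-up numbers, assuming one call per page; the real
page size and limit stay *unknown* until an official source states them.

```python
import math


def days_to_load(records: int, page_size: int, calls_per_day: int) -> float:
    """Days to pull every record at one call per page (hypothetical helper)."""
    return math.ceil(records / page_size) / calls_per_day


# Made-up volumes and limits.
history = days_to_load(500_000, page_size=100, calls_per_day=1_000)
events = days_to_load(2_000, page_size=100, calls_per_day=1_000)
print(history, events)  # prints 5.0 0.02
```

Five days for the history and a small share of one day's allowance for daily
events points to the split above: bulk at Tier 7, events on the API.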

---

## Chain position

**Not part of a chain.** A utility that widens what every other skill can
reach — like `onboarding`, it sits outside the five named chains by
design.

**Metric.** Systems reachable per customer; time to first data from an
unsupported system.

---

## Reference files

| File | Load when |
|---|---|
| `reference/access-ladder.md` | Step 3 — the seven tiers in full: path, freshness, build cost, maintainer, and the catch at each rung |
| `reference/known-systems.md` | Step 1 — the systems landscape by category, and where common systems land today |
| `reference/credentials-and-failure-modes.md` | Steps 6 and 12 — credential handling, and stating failure modes before they happen |
| `../../shared/contracts/consolidated-dataset.md` | Step 9 — the schema every new system maps onto |
