# The seven-tier access ladder

Work down it in order. **Stop at the highest rung that works, and tell the
customer what they gave up by not being one rung higher.** Never skip a
rung without saying why — "we built a custom API wrapper" is the wrong
answer when a vendor MCP existed and nobody looked.

| Tier | Path | Freshness | Build cost | Who maintains it | The catch |
|---|---|---|---|---|---|
| 1 | Vendor-native / hosted MCP already exists | Real-time | None — setup only | The vendor | You inherit the vendor's scope exactly, including its limits |
| 2 | Community or third-party MCP | Real-time | Low — evaluate and wire | Nobody, unless you fork it | You own it the moment it breaks |
| 3 | Documented API → scoped custom MCP wrapper | Real-time | Medium | You | API access may be a paid license tier; rate limits; vendor deprecation |
| 4 | Read-only database view or replica | Near-real-time | Medium | You and the customer's DBA | Schema changes break it silently; may void vendor support |
| 5 | Zapier / iPaaS bridge | Minutes (polled) | Low | Zapier and you | Limited to exposed triggers/actions; per-task cost; another vendor in the data path |
| 6 | Screen-level automation (RPA) | Varies | High | You, constantly | Fragile, and often prohibited by vendor terms |
| 7 | Scheduled export contract | Export cadence | Low | Customer's IT | Not real-time; silently stops running |

**One deliberate crossover:** for bulk or historical data, skip Tiers 5 and
6 and go straight to Tier 7. Pulling three months of production history
through Zapier is slow, expensive and pointless when a nightly CSV does it
properly. **Use Tier 5 for events** ("a work order was created," "a
quality hold was raised") **and Tier 7 for volume.**
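
The walk down the ladder, including the crossover, can be sketched as a
loop that refuses to pass a rung without a recorded reason. This is a
minimal illustration, not the skill's implementation: `choose_tier`, the
shape of `findings` and the sample reasons are all hypothetical.

```python
def choose_tier(findings, bulk_or_historical):
    """Return (chosen tier, [(skipped tier, reason), ...]).

    Hypothetical input shape: findings maps tier -> (works, reason).
    """
    skipped = []
    for tier in range(1, 8):
        # The one deliberate crossover: bulk data bypasses Tiers 5 and 6.
        if bulk_or_historical and tier in (5, 6):
            skipped.append((tier, "bulk or historical data goes to Tier 7"))
            continue
        # A rung nobody looked at is an error, not a silent skip.
        if tier not in findings:
            raise ValueError(f"Tier {tier} has no recorded finding")
        works, reason = findings[tier]
        if works:
            return tier, skipped  # stop at the highest rung that works
        skipped.append((tier, reason))
    raise ValueError("no rung works")


# Invented findings for one customer system.
findings = {
    1: (False, "no vendor MCP found"),
    2: (False, "not checked: no search tool in the session"),
    3: (False, "API access is not in the license tier"),
    4: (False, "DBA did not sign off"),
    5: (True, "connector exposes the trigger"),
    7: (True, "IT can schedule an export"),
}

event_tier, event_skipped = choose_tier(findings, bulk_or_historical=False)
bulk_tier, bulk_skipped = choose_tier(findings, bulk_or_historical=True)
print(event_tier, bulk_tier)  # prints: 5 7
```

The same system lands on different rungs for events and for volume, and
the skipped list is the raw material for telling the customer what they
gave up.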

---

## What the skill delivers, and what a person still does

A Claude skill produces artifacts. It does not stand up or host
infrastructure, and that boundary decides what "as far as it can go"
means at every rung.

| Tier | What the skill produces | What a person does |
|---|---|---|
| 1 — Vendor MCP | Research finding, plan-tier check, step-by-step setup instructions, scope recommendation, a test call once connected | The customer's admin generates credentials and enables the connector |
| 2 — Community MCP | Evaluation (currency, maintainer, requested scope, security review), a recommendation, setup instructions | The customer or engineer installs it |
| 3 — API wrapper | The API assessment, the scoped surface design, the generated wrapper code, the field mapping, deployment instructions | An engineer reviews, deploys and hosts it |
| 4 — DB view | The view definition or SQL, the field mapping, the access request to hand the DBA | The customer's DBA creates the view and grants read access |
| 5 — Zapier bridge | The Zap specification — trigger, filter, action, field mapping, destination — plus the cost estimate at their volume | The customer builds it in Zapier's UI |
| 6 — RPA | A recommendation against it, with the specific reasons | Nothing, preferably |
| 7 — Export contract | The complete export specification — fields, types, format, cadence, naming, landing path | The customer's IT builds the scheduled export |

Read down the right-hand column and the pattern holds: **the skill takes
on the thinking, the research and the writing; a person performs the
privileged action.** That's not a limitation. It's the same approval
boundary the rest of the plugin runs on, and it's what makes a connector
skill safe to ship.

---

## Tier 1 — A vendor-native or hosted MCP already exists

**The most common good outcome, and the one most likely to be missed.**
Several manufacturing vendors have shipped MCP servers quietly, without
announcing them anywhere the customer would see. The job here is not to
build anything — it's to recognize the situation and walk the customer's
admin through turning it on.

The output is setup instructions specific to that system, never code:

- Where in the vendor's admin console to generate credentials, named
  exactly
- What scope to request — read-only unless a write is genuinely needed
- Whether the customer's plan tier includes it, and what to do if it
  doesn't
- Where to enter the credentials on our side, with an explicit instruction
  **not** to paste them into the chat
- A test call that proves it works, with real records shown back

**Worked example: Limble CMMS.** Its vendor-published MCP is not one of
the four supported connectors, which makes it exactly this case. Limble
publishes a hosted MCP server at `mcp.limblecmms.com`, authenticated with
an API client ID and secret. Nothing needs building. A Limble admin
generates the credentials in Limble's admin settings; those go into
connector settings on our side, not into the conversation. Once connected,
it exposes assets, maintenance work orders, maintenance history and
preventive maintenance (PM) schedules.

The ceiling to state up front: write scope for closing out or updating
work orders isn't confirmed in Limble's public setup guide. Plan for
read-only, which is why `breakdown-diagnosis` produces a draft the
technician applies rather than updating the ticket itself. If write turns
out to be available, that's an upgrade, not a redesign.

**Repercussion of landing here: none.** This is the best available
outcome. The only thing the customer gives up is whatever the vendor's MCP
doesn't expose. Name that gap explicitly now rather than letting the
customer discover it later.

---

## Tier 2 — A community or third-party MCP exists

**Search for it; do not tell the customer to.** Query the public MCP
registries and the vendor's community with the tools the session has, and
report the hits, marked as community and unverified. If the session has no
search tool, report the rung as not checked, give that reason, and move on
down the ladder in the same turn.

Faster than building, but it comes with an obligation: a third-party MCP
will see the customer's production data, so it gets a real security
review, not a glance. Answer each of these in the evaluation, and say
*not found* where the listing does not say:

| Check | Why |
|---|---|
| Publisher and maintainer, and when it last changed | A stale community server is a fork you will own |
| License, **and what it depends on** | A free MCP that needs a paid commercial driver (a JDBC license, a vendor SDK) is not free |
| Transport: local `stdio` or remote | A `stdio` server only reaches the session while the machine running it is on |
| Where it runs, and who hosts it | The customer's machine, their server, or the publisher's cloud: that decides who sees the data |
| Read-only, **enforced at the credential** | A listing's "read-only" claim is not enforcement. Give it a read-only account; where listings contradict themselves, assume write |
| Scope it requests, and where it sends data | A server that sends data anywhere but the target system is rejected |
| Who owns the security review | A named role at the customer, before it is wired |
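
The checks above can be captured as a record that defaults to *not found*
and collects blockers. A minimal sketch: the key names, the sample listing
and the host names are hypothetical.

```python
NOT_FOUND = "not found"

# Hypothetical key names, one per row of the checklist.
CHECKS = (
    "maintainer", "license", "transport", "hosting",
    "credential", "destinations", "review_owner",
)


def evaluate(listing: dict, target_system: str) -> dict:
    """Fill in every check and list what blocks wiring the server."""
    report = {check: listing.get(check, NOT_FOUND) for check in CHECKS}

    # Contradictory claims mean write. No claim at all is not found.
    claims = set(listing.get("access_claims", []))
    if not claims:
        report["assumed_access"] = NOT_FOUND
    else:
        report["assumed_access"] = "read" if claims == {"read"} else "write"

    blockers = []
    if report["credential"] != "read-only account":
        blockers.append("read-only is not enforced at the credential")
    if report["destinations"] == NOT_FOUND:
        blockers.append("data destinations not found")
    elif set(report["destinations"]) - {target_system}:
        blockers.append("sends data outside the target system")
    if report["review_owner"] == NOT_FOUND:
        blockers.append("no named owner for the security review")
    report["blockers"] = blockers
    return report


# Invented listing: claims both read and write, and sends telemetry out.
report = evaluate(
    {
        "transport": "stdio",
        "access_claims": ["read", "write"],
        "credential": "read-only account",
        "destinations": ["erp.example.com", "telemetry.example.net"],
    },
    target_system="erp.example.com",
)
```

The record structures the evaluation; it does not replace the security
review itself.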

**Repercussion of landing here: you own it the moment it breaks, without
having written it.** Either fork it into the customer's control or budget
for the day the vendor changes their API and the maintainer has moved on.
Say this to the customer before wiring it, not after.

---

## Tier 3 — Documented API, scoped custom wrapper

The usual answer for modern cloud ERP and QMS. Build a thin wrapper
covering only the entities the skills actually need — not the whole API.
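
A narrow scope can be expressed as an allowlist of entities plus a field
mapping for each. A minimal sketch of that core, without the MCP server
around it: the entity, the vendor field names and the `fetch` callable are
hypothetical stand-ins for whatever the vendor's API documents.

```python
from typing import Callable

# Hypothetical scope: entity -> {vendor field: output field}.
SCOPE = {
    "maintenance_work_orders": {
        "WO_NUM": "maintenance_wo",
        "STAT": "status",
        "DUE_DT": "due_date",
    },
}


def read_entity(entity: str, fetch: Callable[[str], list]) -> list:
    """Read one in-scope entity, keeping and renaming only mapped fields."""
    if entity not in SCOPE:
        raise PermissionError(f"{entity} is outside the wrapper's scope")
    mapping = SCOPE[entity]
    # row[source] raises KeyError if the vendor drops or renames a field,
    # so an API change fails loudly instead of returning blanks.
    return [
        {target: row[source] for source, target in mapping.items()}
        for row in fetch(entity)
    ]


def fake_fetch(entity: str) -> list:
    """Stand-in for the vendor API call; UNIT_COST is deliberately unmapped."""
    return [{"WO_NUM": "WO-1", "STAT": "OPEN", "DUE_DT": "2025-03-01",
             "UNIT_COST": 12.5}]


rows = read_entity("maintenance_work_orders", fake_fetch)
```

`SCOPE` doubles as the re-test list when the vendor ships a new API
version.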

Check three things before committing:

1. **Does the customer's license tier include API access?** Some ERP
   vendors charge separately for it. Finding this out late costs a week,
   and it's the single most common surprise at this tier.
2. **Rate limits against the data volume the skills actually need.** A
   limit that's comfortable for single lookups may be too low for a full
   sync.
3. **Auth model and token lifetime** — a token expiring every 90 days
   needs a renewal path the customer knows about.
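
Checks 2 and 3 come down to arithmetic worth doing before any code is
written. A rough sketch, assuming a paginated API with a flat per-minute
limit; the record count, page size, rate limit and 14-day renewal lead
time are invented placeholders for the vendor's documented values.

```python
import math
from datetime import date, timedelta


def minutes_to_sync(records: int, page_size: int, requests_per_minute: int) -> int:
    """Whole minutes of rate-limit budget needed (ignores retries)."""
    requests = math.ceil(records / page_size)
    return math.ceil(requests / requests_per_minute)


def renew_by(issued: date, lifetime_days: int = 90, lead_days: int = 14) -> date:
    """Date to renew the token; the 14-day lead time is an assumption."""
    return issued + timedelta(days=lifetime_days - lead_days)


# Placeholder numbers: 50,000 records, 100 per page, 60 requests a minute.
print(minutes_to_sync(50_000, 100, 60))  # prints: 9
print(renew_by(date(2025, 1, 1)))        # prints: 2025-03-18
```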

**Repercussion of landing here: you now maintain an integration.** Vendor
API version changes arrive without warning, and the surface has to be
re-tested against them. This is where "an afternoon" becomes "a week" if
the scope isn't held narrow — hold it narrow.

---

## Tier 4 — Read-only database view or replica

Often the only path for on-prem legacy systems, and sometimes better than
the API because it exposes history the API doesn't.

Work against a read-only view or a replica, **never the live production
database directly**, and never without the customer's DBA signing off. A
badly-scoped query against a production ERP database is a plant outage,
not a bug. Have the DBA create the view; don't ask for schema-wide access.
**Supply the draft view definition in the turn that declines direct access**:
a `CREATE VIEW` over only the columns the scoped need requires, with a
comment on each column naming the dataset field it maps to, for the DBA to
review and own.
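
A sketch of what that draft could look like, dry-run against an in-memory
SQLite database so it touches nothing real. The table, column and dataset
field names are hypothetical, and the DBA would adapt the SQL to the ERP's
own dialect and add the read grant.

```python
import sqlite3

# The draft handed to the DBA. All names here are hypothetical.
VIEW_SQL = """
CREATE VIEW v_open_work_orders AS
SELECT
    wo_num  AS work_order_id,  -- dataset field: work_order_id
    part_no AS part_number,    -- dataset field: part_number
    qty_ord AS quantity        -- dataset field: quantity
FROM erp_work_order
WHERE stat = 'OPEN';
"""

conn = sqlite3.connect(":memory:")
# Toy stand-in for the ERP table, including a column the skills don't need.
conn.executescript("""
CREATE TABLE erp_work_order (
    wo_num TEXT, part_no TEXT, qty_ord INTEGER, stat TEXT, unit_cost REAL
);
INSERT INTO erp_work_order VALUES ('WO-1', 'P-100', 25, 'OPEN', 12.5);
INSERT INTO erp_work_order VALUES ('WO-2', 'P-200', 10, 'CLOSED', 3.0);
""")
conn.executescript(VIEW_SQL)

cursor = conn.execute("SELECT * FROM v_open_work_orders")
columns = [col[0] for col in cursor.description]
rows = cursor.fetchall()
print(rows)  # prints: [('WO-1', 'P-100', 25)]
```

Because the view lists its columns explicitly, `unit_cost` never leaves
the database.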

**Repercussion of landing here: two real ones.** First, vendor upgrades
change schemas silently — nothing errors, the query just returns the wrong
thing or nothing. Second, some ERP vendors treat direct schema access as
support-voiding. Ask the customer to confirm their position rather than
assuming — that's their commercial risk, not ours.
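
The silent failure is easy to reproduce. In this sketch a simulated
upgrade changes a status code, the view still runs, and only a sanity
check notices. The schema, the `check_view` helper and the minimum row
count are hypothetical; this is one possible guard, not something the
plugin is known to ship.

```python
import sqlite3


def check_view(conn, view: str, expected_columns: list, min_rows: int) -> list:
    """Return problems found in a view. `view` must be a trusted constant."""
    cursor = conn.execute(f"SELECT * FROM {view}")
    columns = [col[0] for col in cursor.description]
    row_count = len(cursor.fetchall())
    problems = []
    if columns != expected_columns:
        problems.append(f"columns changed: {columns}")
    if row_count < min_rows:
        problems.append(f"{row_count} rows, expected at least {min_rows}")
    return problems


conn = sqlite3.connect(":memory:")
# Hypothetical ERP table and the view built over it.
conn.executescript("""
CREATE TABLE wo (wo_num TEXT, stat TEXT);
INSERT INTO wo VALUES ('WO-1', 'OPEN');
CREATE VIEW v_open AS SELECT wo_num AS work_order_id FROM wo WHERE stat = 'OPEN';
""")
before = check_view(conn, "v_open", ["work_order_id"], min_rows=1)

# Simulated vendor upgrade: the status code changes and nothing errors.
conn.execute("UPDATE wo SET stat = 'O' WHERE stat = 'OPEN'")
after = check_view(conn, "v_open", ["work_order_id"], min_rows=1)
print(after)  # prints: ['0 rows, expected at least 1']
```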

---

## Tier 5 — Zapier or iPaaS bridge

Use this when you can't get at the API directly but the system has a
Zapier (or Make, or Workato) integration. It's fast to stand up, and it's
the right tool for event-driven pushes ("a work order was created," "a
quality hold was raised") that land a record where the plugin can see it.

State all of these before building:

- **A paid plan is required**, and pricing is per task, so cost scales with
  volume.
- **Limited to the triggers and actions the connector exposes** — usually a
  fraction of the underlying API. If the field isn't in the connector, it
  isn't available at this tier.
- **Polling means latency** — minutes, not real-time.
- **Another vendor in the data path.** In regulated manufacturing
  (aerospace, medical, defense) that's a security and data-processing
  question the customer's IT has to sign off on, not a technical detail.
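
The cost point is easiest to make with the customer's own volumes. A rough
sketch, assuming a flat price per task; the price, the volumes and the
tasks-per-record count are invented placeholders, so take real figures
from the customer's plan.

```python
from decimal import Decimal

PRICE_PER_TASK = Decimal("0.02")  # placeholder, not a real vendor price


def bridge_cost(records_per_day: int, days: int, tasks_per_record: int = 1):
    """Return (task count, cost) under the flat-price assumption."""
    tasks = records_per_day * days * tasks_per_record
    return tasks, tasks * PRICE_PER_TASK


# Events: an invented 40 quality holds a day for one month.
event_tasks, event_cost = bridge_cost(40, days=30)
# Volume: an invented 5,000 production rows a day for three months.
bulk_tasks, bulk_cost = bridge_cost(5_000, days=90)

print(event_tasks, event_cost)  # prints: 1200 24.00
print(bulk_tasks, bulk_cost)    # prints: 450000 9000.00
```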

**Repercussion of landing here: it's the wrong tool for bulk history.**
Go to Tier 7 for that; otherwise the customer pays per task, forever, for
something a nightly export would do for free.

---

## Tier 6 — Screen-level automation

Named for completeness, and **recommended against.** It breaks on any UI
change, any session timeout, and anything with MFA. It's frequently
prohibited by the vendor's terms of service.

Only reach for it if the customer explicitly accepts the fragility and
confirms it's permitted under their agreement. Say plainly that it will
break, and that it will break without a useful error.

---

## Tier 7 — Scheduled export contract

The floor that always works, and the one the rest of the plugin already
assumes. A plant that can't give you an API can almost always give you a
nightly CSV, because it's already producing one for somebody's Excel
report.

The deliverable is a specification the customer's IT can implement without
a follow-up call:

- Exact fields, with types and units
- File format, encoding and delimiter
- Naming convention and landing path in the M365 folder
- Cadence, and what time window each file covers
- What to do about late or corrected records
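
A specification that precise can also be checked mechanically. A minimal
sketch: every value in `SPEC` (fields, file name pattern, path, cadence,
correction rule) is a hypothetical example to be replaced with what the
customer's IT agrees to.

```python
import csv
import io
import re
from datetime import date

# Hypothetical contract; one entry per item in the specification.
SPEC = {
    "fields": {  # column name -> parser that raises on a bad value
        "work_order_id": str,
        "completed_on": date.fromisoformat,  # YYYY-MM-DD
        "quantity_good": int,                # unit: pieces
    },
    "encoding": "utf-8",
    "delimiter": ",",
    "filename_pattern": r"production_\d{8}\.csv",
    "landing_path": "Plant Data/exports/production/",
    "cadence": "nightly, covering the previous calendar day",
    "corrections": "resend the full row; latest file wins per work_order_id",
}


def validate(filename: str, raw: bytes) -> list:
    """Check one dropped file's name, header and values against SPEC."""
    problems = []
    if not re.fullmatch(SPEC["filename_pattern"], filename):
        problems.append(f"unexpected file name: {filename}")
    text = io.StringIO(raw.decode(SPEC["encoding"]), newline="")
    reader = csv.DictReader(text, delimiter=SPEC["delimiter"])
    if reader.fieldnames != list(SPEC["fields"]):
        return problems + [f"unexpected header: {reader.fieldnames}"]
    for row in reader:
        for name, parse in SPEC["fields"].items():
            try:
                parse(row[name])
            except (TypeError, ValueError):
                problems.append(f"line {reader.line_num}: bad {name}")
    return problems


sample = b"work_order_id,completed_on,quantity_good\nWO-1,03/01/2025,25\n"
print(validate("production_20250302.csv", sample))
# prints: ['line 2: bad completed_on']
```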

**Repercussion of landing here: freshness is capped by the export
cadence.** Everything the plugin reports is as of the last drop. That's
fine for `daily-production-report` and `quote-build` but not for a live
breakdown diagnosis, so say which skills degrade and by how much. Exports
also stop running silently, which is exactly why `data-consolidate`'s
freshness check is mandatory rather than nice-to-have. **The export
request names the owner as a role** ("your ERP administrator") even when
the person is unknown; if the owner line is blank, there is no one to call
when new files stop arriving.
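
The idea behind a freshness check can be sketched as comparing the age of
the last drop with the cadence plus a grace period. This is an
illustration, not `data-consolidate`'s actual check; the function name,
the 24-hour cadence and the 2-hour grace period are assumptions.

```python
from datetime import datetime, timedelta, timezone


def freshness(
    last_drop: datetime,
    now: datetime,
    cadence: timedelta = timedelta(hours=24),  # assumed nightly export
    grace: timedelta = timedelta(hours=2),     # assumed tolerance
    owner: str = "your ERP administrator",
) -> str:
    """State the as-of time, and who to call if the export is overdue."""
    as_of = f"{last_drop:%Y-%m-%d %H:%M} UTC"  # expects UTC timestamps
    if now - last_drop <= cadence + grace:
        return f"fresh: data as of {as_of}"
    return f"stale: no file since {as_of}; contact {owner}"


drop = datetime(2025, 3, 2, 1, 0, tzinfo=timezone.utc)
print(freshness(drop, drop + timedelta(hours=8)))
# prints: fresh: data as of 2025-03-02 01:00 UTC
print(freshness(drop, drop + timedelta(days=3)))
# prints: stale: no file since 2025-03-02 01:00 UTC; contact your ERP administrator
```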
