# Handling credentials, and saying how it will break

---

## Credentials

**Narrowest scope that does the job.** Read-only unless a write is
genuinely required and has been approved for a stated, current need.
"Might be useful later" does not count.
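
One way to make this rule checkable is a minimal sketch like the one here.
It assumes scopes are named `<entity>:<action>`, which varies by vendor;
`WriteApproval` and `unapproved_scopes` are hypothetical names.

```python
from dataclasses import dataclass


@dataclass(frozen=True)
class WriteApproval:
    """Hypothetical record of an approved write: who, and for what need."""
    scope: str
    approved_by: str
    current_need: str


def unapproved_scopes(requested, approvals):
    """Return requested scopes that are neither read-only nor approved."""
    # An approval counts only if it names an approver and a current need.
    approved = {
        a.scope for a in approvals
        if a.approved_by.strip() and a.current_need.strip()
    }
    # Assumption: a scope ending in ":read" grants no write access.
    return sorted(
        s for s in requested
        if not s.endswith(":read") and s not in approved
    )
```

This catches unapproved writes, not over-broad reads; whether each read
scope is actually needed is still a judgment call.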

**A dedicated integration user, never someone's personal login.** Access
tied to a person breaks the day they change roles or leave, usually at the
worst possible moment, and it can't be revoked without locking that person
out of everything else they use the same login for.

**Tokens and OAuth only. Never a password.** A password is a standing
secret with no expiry and no scope; a token can be scoped, rotated, and
revoked without touching anything else the account can do.
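
The integration-user and token-only rules can be checked together before
a connector is set up. A minimal sketch, assuming the setup is described
by a plain dictionary; the keys `account_type`, `auth_method`, and
`password`, their values, and the name `credential_problems` are all
hypothetical.

```python
# Assumed labels for the two permitted authentication methods.
ALLOWED_AUTH = {"token", "oauth"}


def credential_problems(config):
    """List every credential rule a (hypothetical) config breaks."""
    problems = []
    # A missing key fails the check, the same as a wrong value.
    if config.get("account_type") != "integration":
        problems.append("account is not a dedicated integration user")
    if config.get("auth_method") not in ALLOWED_AUTH:
        problems.append("auth method must be a token or OAuth")
    # A password field is rejected even when a token is also configured.
    if "password" in config:
        problems.append("config contains a password field")
    return problems
```

Returning every problem at once lets the admin fix the setup in one pass.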

**Say plainly what the connector will be able to reach before it's
created.** Not after. The customer's admin grants access based on
what they're told, and finding out afterward that the scope was broader
than expected is how a plant stops trusting the next connector request.
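
One way to keep the statement honest is to generate it from the same scope
list that goes into the access request, so the two cannot drift apart. A
minimal sketch, assuming `<entity>:<action>` scope names; the function
name and the wording are hypothetical.

```python
def access_statement(system, scopes):
    """Render a plain-language summary of the requested access."""
    by_action = {}
    for scope in sorted(scopes):
        # Assumption: scopes look like "<entity>:<action>".
        entity, action = scope.rsplit(":", 1)
        by_action.setdefault(action, []).append(entity)

    lines = [f"This connector will be able to reach, in {system}:"]
    for action in sorted(by_action):
        lines.append(f"- {action}: {', '.join(by_action[action])}")
    # State the boundary explicitly when only reads are requested.
    if set(by_action) <= {"read"}:
        lines.append("No write access is requested.")
    return "\n".join(lines)
```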

**Never accept a credential in conversation.** Not pasted, not typed, not
read back to confirm it was copied correctly. If someone pastes one
anyway, say plainly that it should be rotated: a credential that has
touched a chat transcript is not clean again just because nobody used it.
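
A rough sketch of responding to a pasted credential without repeating it.
The patterns are illustrative assumptions that will miss some formats and
over-match others, and `rotation_notice` is a hypothetical name.

```python
import re

# Assumed heuristics, not a complete secret scanner.
SUSPECT_PATTERNS = [
    # An HTTP bearer token.
    re.compile(r"\bbearer\s+[\w.~+/-]{20,}", re.IGNORECASE),
    # A key/value pair such as client_secret=... or password: ...
    re.compile(r"(password|secret|token|api[_-]?key)\s*[:=]\s*\S{8,}",
               re.IGNORECASE),
    # Three dot-separated segments starting with "eyJ", as JWTs usually do.
    re.compile(r"\beyJ[\w-]+\.[\w-]+\.[\w-]+"),
]

ROTATE_NOTICE = (
    "That looks like a credential. It is in the transcript now, "
    "so it should be rotated."
)


def rotation_notice(message):
    """Return a fixed notice if the message looks like it holds a secret."""
    if any(p.search(message) for p in SUSPECT_PATTERNS):
        # The notice is a constant, so the secret is never echoed back.
        return ROTATE_NOTICE
    return None
```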

---

## Registering what was built

Once a connector is working, record the following concretely, not as a
general capability claim:

- **What it reaches.** The specific entities and fields, not "NetSuite
  data."
- **What it cannot do.** The boundary is as important as the capability;
  a downstream skill needs to know what to ask for elsewhere.
- **How it refreshes.** Real-time, polled at an interval, or on an export
  cadence, plus what that means for anything time-sensitive that reads it.
- **Which skills it now unblocks.** Named specifically, so the person who
  requested it can see the actual payoff.
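
These four items can be sketched as a record that reports its own gaps.
The class, its field names, and every example value are hypothetical,
including the NetSuite entity and fields and the skill listed as unblocked.

```python
from dataclasses import dataclass
from typing import Optional


@dataclass(frozen=True)
class ConnectorRecord:
    """Hypothetical registration entry for a finished connector."""
    reaches: dict            # entity name -> list of field names
    cannot_do: list          # explicit boundaries
    refresh: str             # "real-time", "polled", or "export"
    interval_minutes: Optional[int]  # needed unless real-time
    staleness_note: str      # effect on time-sensitive readers
    unblocks: list           # skill names

    def gaps(self):
        """Name each item that is missing or too general to be useful."""
        found = []
        # An entity with no fields listed is a general capability claim.
        if not self.reaches or not all(self.reaches.values()):
            found.append("reaches")
        if not self.cannot_do:
            found.append("cannot_do")
        if self.refresh != "real-time" and not self.interval_minutes:
            found.append("interval_minutes")
        if not self.staleness_note.strip():
            found.append("staleness_note")
        if not self.unblocks:
            found.append("unblocks")
        return found


# Illustrative values only.
record = ConnectorRecord(
    reaches={"sales_order": ["id", "status", "ship_date"]},
    cannot_do=["write to any record", "read pricing"],
    refresh="polled",
    interval_minutes=60,
    staleness_note="status can be up to an hour old",
    unblocks=["data-consolidate"],
)
```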

---

## Say how it will break, while the customer is still listening

**A connector that fails silently is worse than no connector.** Having no
connector leaves an obvious gap; a silently failing one produces
confident, wrong output that looks exactly like a working connection.
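
A minimal sketch of turning one silent failure into an obvious gap,
assuming an unexpectedly small result is a sign of breakage.
`ConnectorError`, `fetch_or_fail`, and `min_rows` are hypothetical names.

```python
class ConnectorError(RuntimeError):
    """Raised so a broken read surfaces instead of passing as real data."""


def fetch_or_fail(fetch, min_rows=1):
    """Call fetch() and refuse to return a suspiciously small result."""
    # Exceptions from fetch() propagate; nothing is swallowed here.
    rows = list(fetch())
    # Assumption: fewer than min_rows rows means the source is broken.
    if len(rows) < min_rows:
        raise ConnectorError(
            f"expected at least {min_rows} rows, got {len(rows)}"
        )
    return rows
```

Set `min_rows` per entity; where an empty result is legitimate, pass `0`
and rely on a different check.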

State the specific failure mode for the tier that was built, before
handing it over:

| Tier | How it fails |
|---|---|
| 1, 2, 3 | Token expiry: name the renewal path. Vendor API version changes can arrive with no warning; re-test the surface when they do |
| 3 | Rate limits, hit under real load rather than in testing |
| 4 | Schema drift: a vendor upgrade changes the underlying table with no error, and the view returns the wrong thing or nothing |
| 5 | Task limits on the subscription plan, and per-task cost that scales with volume nobody budgeted for |
| 7 | An export that stops landing with no error anywhere, which is exactly why `data-consolidate`'s freshness check exists |
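
Several of these can be detected before a downstream skill trips over
them. A sketch under stated assumptions: the function names, the 14-day
warning window, the 30-day month, and the two-hour grace period are all
hypothetical, and `export_is_stale` illustrates the idea of a freshness
check rather than `data-consolidate`'s own logic.

```python
from datetime import datetime, timedelta
from typing import Optional


def token_expiring(expires_at: datetime, now: datetime,
                   warn_before: timedelta = timedelta(days=14)) -> bool:
    """Tiers 1, 2, 3: true once expiry is inside the assumed window."""
    return expires_at - now <= warn_before


def schema_drift(expected: dict, actual: dict) -> dict:
    """Tier 4: compare column -> type maps from handover and from now."""
    shared = expected.keys() & actual.keys()
    return {
        "missing": sorted(expected.keys() - actual.keys()),
        "added": sorted(actual.keys() - expected.keys()),
        "retyped": sorted(c for c in shared if expected[c] != actual[c]),
    }


def tasks_over_limit(records_per_day: int, tasks_per_record: int,
                     plan_limit: int, days: int = 30) -> int:
    """Tier 5: projected tasks beyond the plan limit (assumed 30 days)."""
    return max(0, records_per_day * tasks_per_record * days - plan_limit)


def export_is_stale(last_landed: Optional[datetime], now: datetime,
                    cadence: timedelta,
                    grace: timedelta = timedelta(hours=2)) -> bool:
    """Tier 7: true if no export landed within cadence plus grace."""
    # An export that has never landed counts as stale.
    return last_landed is None or now - last_landed > cadence + grace
```

`schema_drift` sees only names and types. A column whose meaning changed
while both stayed the same still needs a spot check against known values.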

**Name who fixes it, too.** A failure mode with no owner is a failure mode
nobody responds to until a downstream skill reports something wrong and
someone traces it back here.
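
A minimal sketch of a handover check for this, assuming each failure mode
is recorded with an owner; the keys, the roles, and the name `unowned` are
hypothetical.

```python
def unowned(failure_modes):
    """Return the failure modes that have no named owner."""
    # A missing, None, or blank owner all count as unowned.
    return [
        fm["mode"] for fm in failure_modes
        if not (fm.get("owner") or "").strip()
    ]


# Illustrative entries only.
handover = [
    {"mode": "token expiry", "owner": "customer's admin"},
    {"mode": "rate limits", "owner": ""},
]
```

Hold the handover until `unowned(handover)` comes back empty.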
