# The systems landscape, and where common systems land today

Use this page to give the engineer a head start, but **re-verify at build
time**: this landscape moves quickly, and a system that was Tier 3 last
quarter may be Tier 1 now.

---

## What plants actually run, by category

| Category | What plants actually run | Access reality |
|---|---|---|
| ERP | SAP S/4HANA and ECC, Infor M3, Infor CloudSuite/LN, Epicor Kinetic, Plex, Global Shop, JobBoss, E2 | Most have REST or OData APIs. SAP exposes OData services and the BTP layer. API access is sometimes a separately priced license tier |
| MES | Tulip, Plex MES, Aegis, Critical Manufacturing, plus many homegrown systems | Cloud ones have APIs; homegrown usually means a database or an export |
| Historian / SCADA | AVEVA/OSIsoft PI, Ignition, Wonderware, Kepware | PI has a Web API; Ignition has a web API and SQL access. Usually on-prem and firewalled |
| Quality / QMS | ETQ, MasterControl, Greenlight Guru, IQS | Mostly REST |
| PLM | Windchill, Teamcenter, Arena, Autodesk Vault | Varies widely; Vault is on-prem |

**A large share of what's running in mid-market plants is on-prem and a
decade old, with a SQL database but no API at all.** That's not a failure
case. It's the normal case, and the access ladder has an answer for it at
Tier 4 or Tier 7.
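
A minimal sketch of that no-API case, assuming Tier 4 means a read-only
database view and Tier 7 means a file export (`access-ladder.md` has the
actual definitions). SQLite stands in for the plant's database, and the
function, the view `v_open_orders` and its columns are hypothetical.

```python
import csv
import sqlite3
from pathlib import Path


def read_open_orders(db_path, export_path):
    """Return (source, rows), preferring the database over the export file."""
    try:
        # Assumption: SQLite stands in for the plant's real database.
        # mode=ro refuses writes and fails if the file does not exist.
        uri = Path(db_path).resolve().as_uri() + "?mode=ro"
        conn = sqlite3.connect(uri, uri=True)
        try:
            conn.row_factory = sqlite3.Row
            # Hypothetical view and column names.
            cursor = conn.execute("SELECT order_id, part FROM v_open_orders")
            return "sql", [dict(row) for row in cursor.fetchall()]
        finally:
            conn.close()
    except sqlite3.Error:
        # Database missing or unreadable: use the exported CSV instead.
        with open(export_path, newline="") as handle:
            return "export", list(csv.DictReader(handle))
```

Returning the source alongside the rows lets the caller tell the user when
the data came from an export, which may be older than the live database.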

---

## Known-systems registry

**This table is a starting point, not an answer.** It never replaces the
Tier 1 and 2 search in `access-ladder.md`: a vendor or community MCP the
search finds outranks the tier written here. "Tier 2 seen" names candidates
to evaluate, not to trust.

| System | Tier today | Notes |
|---|---|---|
| Oracle NetSuite | 1 — supported | Vendor-native read-write MCP. Heavily customized per account — expect custom fields |
| Infor M3 | 1 — supported | The company's own M3 MCP server, one per M3 tenant. Read only in this plugin, though the server exposes writes. If an Infor M3 tool call returns an error, tell the user and fall back to a file export. |
| Microsoft 365 | 1 — supported | Anthropic connector. Read-only by default, write is admin opt-in, no Teams write path |
| Autodesk Fusion | 1 — supported | First-party integration. Desktop app only |
| Limble CMMS | 1 — vendor MCP, added via custom-connector | See *Vendor-published MCP — add via custom-connector* below |
| Onshape | 1 — vendor MCP, added via custom-connector | See *Vendor-published MCP — add via custom-connector* below |
| SAP S/4HANA | 3 | OData services / BTP. No official MCP for business data. API access may need a license tier |
| SAP ECC (on-prem) | 3 or 4 | Older estate — RFC/BAPI, or a read-only DB view. Expect a project, not an afternoon |
| Infor CloudSuite / LN | 3 | REST APIs via Infor ION. Not the M3 connector |
| Epicor Kinetic | 3 | REST API. Tier 2 seen: a CData community MCP (needs a paid CData JDBC driver, local `stdio`; evaluate per the Tier 2 checklist) |
| Plex (ERP + MES) | 3 | REST API; cloud-native, so usually straightforward |
| Global Shop / JobBoss / E2 | 4 or 7 | Typically on-prem SQL. Export is often the pragmatic answer |
| Tulip | 3 | API available |
| AVEVA / OSIsoft PI | 3 in theory, 7 in practice | PI Web API exists, but the historian is usually firewalled with no external route |
| Ignition | 3 or 4 | Web API, or direct SQL against its database |
| ETQ / MasterControl | 3 | REST |
| Windchill / Teamcenter | 3 or 4 | Heavy enterprise PLM. Scope tightly or it becomes its own engagement |
| Homegrown MES | 4 or 7 | The customer's own developer is the only reliable source of truth |
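
One way to sketch the precedence rule (search first, registry second). It
assumes Tier 1 is a vendor MCP, Tier 2 is a community MCP, and a Tier 2
candidate counts only after it passes the Tier 2 checklist. `Finding` and
`candidate_tiers` are hypothetical names.

```python
from dataclasses import dataclass

# A few registry rows; a tuple holds every tier the row lists.
REGISTRY = {
    "SAP S/4HANA": (3,),
    "Epicor Kinetic": (3,),
    "Ignition": (3, 4),
}


@dataclass
class Finding:
    """Hypothetical result of the Tier 1 and 2 search."""
    tier: int  # assumption: 1 = vendor MCP, 2 = community MCP
    passed_checklist: bool = False


def candidate_tiers(system, finding=None):
    """Return the tiers to start from for this system."""
    # Assumption: a vendor MCP, or a community MCP that passed evaluation,
    # outranks the tier written in the registry.
    if finding is not None and (finding.tier == 1 or finding.passed_checklist):
        return (finding.tier,)
    # Otherwise use the registry; an unlisted system yields an empty tuple.
    return REGISTRY.get(system, ())
```

Under these assumptions, Epicor Kinetic stays at Tier 3 while the CData
community MCP is unevaluated, and moves to Tier 2 only if it passes.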

**The plugin works with four systems once they are connected: Microsoft 365,
Oracle NetSuite, Infor M3 and Autodesk Fusion. These are the supported
connectors; only Fusion is declared in the plugin's `.mcp.json`.** Every
other row is a `custom-connector` engagement. That includes the two with a
vendor-published MCP (Limble CMMS and Onshape), which are Tier 1 in reach but
are not among the four.

The "3 or 4", "4 or 7" and "3 in theory, 7 in practice" rows are not
indecision. They're the honest answer for systems where the real tier depends
on the specific customer's deployment, license, and network posture, which is
exactly what Step 1's precise identification is for.
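
A rough sketch of how customer-specific facts could narrow a multi-tier row
to one tier. Tier 3 needs a licensed and reachable API, Tier 4
needs a reachable database, and Tier 7 needs an export. The
function and its four flags are hypothetical and simplify what Step 1
gathers.

```python
def narrow_tier(candidates, api_licensed, api_reachable, db_reachable,
                export_available):
    """Pick the best workable tier among a registry row's candidates."""
    # Preconditions per tier; access-ladder.md is the authority.
    workable = {
        3: api_licensed and api_reachable,
        4: db_reachable,
        7: export_available,
    }
    # Lower tier numbers are tried first.
    for tier in sorted(candidates):
        if workable.get(tier, False):
            return tier
    # None of the listed tiers fits this deployment.
    return None


# A firewalled PI historian: the API exists but has no external route.
pi_tier = narrow_tier((3, 7), True, False, False, True)  # 7
```

A `None` result means the row's tiers don't fit this customer, so the
engineer goes back to the full access ladder instead of forcing a match.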

---

## Vendor-published MCP — add via custom-connector

These systems have a vendor-published MCP server but are **not among the four
supported connectors**: `onboarding` Step 12 reports them as an option, and
`custom-connector` adds one when the plant chooses to. These rows are not
setup steps for `onboarding` to quote; they are what `custom-connector` works
from.

| System | Vendor MCP | What adding it takes | Notes |
|---|---|---|---|
| **Limble CMMS** | `https://mcp.limblecmms.com/mcp` | A Limble **Super User** generates an API key at *Settings → Configuration → API Keys*. The secret is shown once. The client ID and secret are sent as the `Limble-Client-ID` and `Limble-Client-Secret` headers, set as `LIMBLE_CLIENT_ID` and `LIMBLE_CLIENT_SECRET` in the environment the connector runs in | Write scope unconfirmed. Credentials never enter the conversation |
| **Onshape** | `https://fs-mcp.labs.onshape.app/mcp` | Opt in to Onshape Labs, then open the Onshape App Store, find **FeatureScript MCP Server** and click **Subscribe**. Sign-in is automatic — there is nothing to generate | An Onshape Labs app. Whether the subscription costs anything is not stated publicly, so it is unconfirmed. **No skill in this plugin uses it:** `design-space-explore` and `rfq-to-quote` are built on Fusion, so connecting Onshape enables nothing today — say so |
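
A minimal sketch of the Limble mapping from environment variables to request
headers. The header and variable names come from the Limble row; the helper
`limble_headers` is hypothetical and is an illustration, not a setup step.

```python
import os

# Header name -> environment variable, as listed in the Limble row.
LIMBLE_HEADERS = {
    "Limble-Client-ID": "LIMBLE_CLIENT_ID",
    "Limble-Client-Secret": "LIMBLE_CLIENT_SECRET",
}


def limble_headers(env=os.environ):
    """Hypothetical helper: build auth headers from the connector's environment."""
    missing = [name for name in LIMBLE_HEADERS.values() if not env.get(name)]
    if missing:
        # Report variable names only, so no credential value reaches the output.
        raise RuntimeError("Not set in the environment: " + ", ".join(missing))
    return {header: env[name] for header, name in LIMBLE_HEADERS.items()}
```

Reading from the environment and naming only the missing variables keeps the
credentials out of the conversation, even when the lookup fails.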

---

## Setup steps for the four supported connectors, word for word

**This table is the single source for these steps.** `onboarding`,
`custom-connector`, `design-space-explore`, `rfq-to-quote` and any answer to
"which systems can you reach" **quote the matching row below exactly**. The
plugin's README carries the same text.

**Never describe a setup step that is not in this table.** Not "install it
from the connector directory," not "sign in and authorize," not a service name
that does not appear here. Where a row says something is unconfirmed, say it is
unconfirmed. If a customer needs a step this table does not have, say the step
is not documented here and point them to the vendor's own setup guide.

| System | What to do |
|---|---|
| **Microsoft 365** | Enable the Microsoft 365 connector in Claude's connector settings. Documents, mail and the export folder |
| **Oracle NetSuite** | Enable the Oracle NetSuite connector in Claude's connector settings. Read and write; the sign-in picks your account, so there is no account ID to enter here |
| **Infor M3** | Add your company's Infor M3 MCP server as a custom connector in Claude's connector settings, using the server address your Infor administrator gives you. The plugin only reads from it |
| **Autodesk Fusion** | In the Fusion **desktop** app: *Preferences → General → API* → enable **Fusion MCP Server**. It runs locally on your machine and needs Fusion open with a document. If you changed the port from 27182, set `FUSION_MCP_PORT` |
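
The quote-exactly rule can be sketched as a lookup that reads the table
itself, so the steps are never retyped. The functions and the fallback
wording are hypothetical, and the parser assumes the two-column layout and
header row used here.

```python
# Hypothetical wording for a step the table does not have.
NOT_DOCUMENTED = "That step is not documented here; see the vendor's own setup guide."


def setup_steps(markdown):
    """Map each system name to its 'What to do' cell, text unchanged."""
    steps = {}
    in_table = False
    for line in markdown.splitlines():
        if not in_table:
            # Assumption: the table starts with this exact header row.
            in_table = line.startswith("| System | What to do |")
            continue
        if not line.startswith("|"):
            break  # first non-row line ends the table
        if line.startswith("|---"):
            continue  # skip the separator row
        name, text = line.strip().strip("|").split("|", 1)
        steps[name.strip().strip("*")] = text.strip()
    return steps


def quote_step(markdown, system):
    """Return the row verbatim, or say the step is not documented."""
    return setup_steps(markdown).get(system, NOT_DOCUMENTED)
```

If the README uses the same table layout, comparing `setup_steps` for both
files would also catch the two copies drifting apart.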

**Connector auth is always owner-initiated.** The plugin never attempts a
connection on anyone's behalf, so "did you try connecting it?" has one answer:
no, and here are the steps for the person who can.

**Report a connector as live only when its tools exist in the session.** A
connector is live when its tools are present and return results for this
account. Being declared in `.mcp.json` does not make it live, and neither
does the customer saying it is set up.
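
A minimal sketch of the liveness test, assuming the session's tools can be
modeled as a mapping from name to callable and that each connector has a
read-only tool that is safe to call. `is_live` and its parameters are
hypothetical.

```python
def is_live(session_tools, read_only_probe):
    """True only if the probe tool is in the session and returns without error."""
    # Assumption: session_tools maps tool names to zero-argument callables.
    tool = session_tools.get(read_only_probe)
    if tool is None:
        return False  # tool absent from the session
    try:
        tool()  # assumption: read-only, so probing changes nothing
    except Exception:
        return False  # present, but not returning for this account
    return True
```

The sketch takes no `.mcp.json` entry or customer claim as input, and it only
calls a tool that is already in the session, so it never attempts a
connection.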
