---
name: customer-inquiry-intake
description: "Reads a customer RFQ in whatever shape it arrived — a PDF drawing package, a 40-line spreadsheet, a portal export, a phone photo of a marked-up print, or a forwarded thread where the real requirement is four messages down — and pulls specifications, quantities and dates into one consistent intake form with every field traceable to the file and page it came from. Records how each tolerance was read and which geometry path each line takes. Reports what was never stated separately from what was stated two different ways. Checks the request against what the plant can actually build before asking the customer anything, drafts the questions back as sendable text, and returns a provisional bid/no-bid that names which unanswered question would change it. Use when someone says \"an RFQ came in,\" \"can we quote this,\" \"should we bid this job,\" \"read this inquiry,\" or \"what's missing from this RFQ?\""
compatibility: "Requires none. Reads Microsoft 365 mail, attachments and document libraries, and the ERP (Oracle NetSuite or Infor M3) for closed-work-order actual cost and quote history. Runs on a pasted email or an uploaded PDF with no connector. Never infers a tolerance from a drawing, never computes machine hours, never asserts a no-bid as a decision, and never closes an inquiry because a customer went quiet."
---

# Customer Inquiry Intake

An RFQ is a customer asking *what would this cost, and when could I have it?*

In make-to-order manufacturing there is **no standard format**, and the
estimator's first job is always the same one: extract the specs, quantities,
dates and terms into a consistent shape, and work out what is missing. That
extraction is mechanical, high-volume, and currently done by the most expensive
person in the department.

**Quick start**

```
→ Ingest everything as ONE inquiry, however many attachments arrived
→ Extract into the intake form; every field cites its file and page
→ Per line: what geometry arrived, and its path (C2 drawing, C1 STEP, B prior part, A text, none). A text-only line is a ROM at most
→ Per tolerance: how it was read. A general note applied to a feature is reading, and cites the note
→ Split what was never stated from what was stated two ways. Two registers
→ Check manufacturability FIRST. A hard disqualifier stops here, before we ask the customer anything
→ Draft the questions back as a sendable email, not a checklist
→ Recommend bid or no-bid PROVISIONALLY — never wait for answers; name which answer would change it
→ Answers re-enter at extract, not at scoring. Re-score and say what moved
→ No reply? Surface as stale. Stale never cancels, declines or closes
→ Never infer a tolerance. Never decide. Recommend
→ Stop at the registers, the questions and the bid/no-bid. No hours, no cycle times, no costing — that is quote-build's
```

---

## Inputs

**First, find the plant setup.** From the task's own folder (never `cd` into
the plugin), run
`python3 -I <this skill's folder>/../../shared/scripts/plant_setup.py find`,
carry out its `setup_page_first` step, then read the profile at `profile_path`
and any rate at `rates_path`, per `../../shared/replies.md`.

| Input | Source | Form |
|---|---|---|
| The RFQ itself | M365 Outlook mail and attachments, or a SharePoint folder | PDF, XLSX, DOCX, image, email body |
| Prior quotes for similar parts | M365 documents and NetSuite quote history. Infor M3 supplies no quote history (`../../shared/erp-connectors.md`), so use documents only | Documents and connector |
| Plant capability profile | `## Plant context`, captured during `onboarding` | Config |
| Plant constraint set | `## Plant context` | Config |
| Actual cost on comparable prior jobs | `production_work_orders` actual-cost columns in the dataset, from NetSuite, Infor M3, or any ERP that `custom-connector` has mapped | Dataset |

---

## Workflow

### Step 1 — Ingest

**First, check the Open work page.** Before building a form, look for the RFQ
reference (or the customer and part) in `## Open inquiries`
(`../../shared/replies.md`, *The open work*). If it is there, resume that form
from the page at its `paused_at_step` rather than starting a new one. **The
reply's first line says so:** *"Picking up EH-RFQ-0912 from your Open work
page, paused at step 5."* An answer pasted into a new chat with nothing
attached is enough to resume.
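
A minimal sketch of that lookup, assuming the `## Open inquiries` rows have
already been parsed. `Inquiry`, `find_open`, `first_line` and the sample
customer and part are hypothetical; only `paused_at_step`, `rfq_reference`
and the reply wording come from this skill and its intake-form contract.

```python
from dataclasses import dataclass
from typing import Optional


@dataclass
class Inquiry:
    """Hypothetical parsed row of the Open work page, plus its form's parts."""
    rfq_reference: str
    customer: str
    parts: frozenset
    paused_at_step: int


def find_open(rows, rfq_reference, customer, parts) -> Optional[Inquiry]:
    # Look for the RFQ reference, or else the customer and part.
    for row in rows:
        if rfq_reference and row.rfq_reference == rfq_reference:
            return row
    for row in rows:
        if row.customer == customer and row.parts & set(parts):
            return row
    return None  # nothing open, so a new form is started


def first_line(row: Inquiry) -> str:
    return (f"Picking up {row.rfq_reference} from your Open work page, "
            f"paused at step {row.paused_at_step}.")


# Hypothetical customer and part number.
open_rows = [Inquiry("EH-RFQ-0912", "Example Co", frozenset({"P-100"}), 5)]
resumed = find_open(open_rows, None, "Example Co", ["P-100"])
```

The second pass is what lets a pasted answer that quotes no RFQ reference still
land on the existing form.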

Accept an email with attachments, a folder, or a pasted document.

**A multi-attachment RFQ is one inquiry with several line items, never several
inquiries.** Different parts in one package legitimately carry different dates
and quantities; the form holds those per line.

Detect whether this revises an earlier RFQ and **link rather than duplicate**.
Read `reference/arrival-formats.md`.

### Step 2 — Extract into the intake form

Extract the header, line items, quantities (as a structure), specs, dates and
commercial terms.

**Every extracted field carries its source — which file, which page** — so the
estimator can verify without re-reading the package. An estimator who cannot
trace a number will re-derive all of them, and the skill has saved nobody
anything.

**Never average a quantity range or a set of price breaks.** Setup amortizes
across quantity, which is the whole reason unit price drops with volume.
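
A small illustration of what averaging destroys: with one setup spread over
`q` units, each unit carries `1/q` of it. The breaks are hypothetical, the
shape follows `../../shared/contracts/intake-form.md`, and the arithmetic is
for the reader only; this skill records the breaks and prices nothing.

```python
from fractions import Fraction

# Hypothetical values for one line's quantities.
quantities = [
    {"qty": 10, "uom": "each"},
    {"qty": 50, "uom": "each"},
    {"qty": 240, "uom": "each"},
]


def setup_share(qty: int) -> Fraction:
    """Fraction of a single setup that each unit carries at this quantity."""
    return Fraction(1, qty)


per_break = {q["qty"]: setup_share(q["qty"]) for q in quantities}

# What not to store: a quantity the customer never asked for.
averaged = sum(q["qty"] for q in quantities) // len(quantities)  # 100
```

At the 10-piece break each unit carries ten times the setup share of the
averaged quantity, so a single averaged figure matches none of the three
requests.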

**Read the drawing fully, callout by callout.** Capture every dimension and
tolerance with its view and zone, the datums as the drawing identifies them,
and every key characteristic by its label. **Each `specs` entry records its
`reading_basis`**: `printed_callout`, `general_note`, `from_text` or
`unreadable_flagged`. **Applying the drawing's stated general tolerance to a
feature that carries no callout is reading, not inferring**; cite the note
beside the feature. Never assign a tolerance because it is typical.
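
One way to express those rules, as a sketch. The four `reading_basis` values
and `source_ref` are this skill's, and the other entry keys follow
`../../shared/contracts/intake-form.md`, where an unreadable callout keeps
`nominal` and `tolerance` null; `Reading`, `spec_entries` and the sample
sources are hypothetical.

```python
from dataclasses import dataclass
from typing import Optional


@dataclass(frozen=True)
class Reading:
    """nominal and tolerance are None when the mark exists but cannot be read."""
    nominal: Optional[str]
    tolerance: Optional[str]
    source_ref: str


def spec_entries(characteristic, callout=None, general_note=None, text=None):
    entries = []

    def add(reading, basis):
        entries.append({"characteristic": characteristic,
                        "nominal": reading.nominal,
                        "tolerance": reading.tolerance,
                        "reading_basis": basis,
                        "source_ref": reading.source_ref})

    if callout is not None:
        # An unreadable callout is flagged, never replaced by the general note.
        readable = callout.nominal is not None or callout.tolerance is not None
        add(callout, "printed_callout" if readable else "unreadable_flagged")
    elif general_note is not None:
        add(general_note, "general_note")  # cites the note as well as the feature
    if text is not None:
        add(text, "from_text")  # kept alongside, so a conflict stays visible
    return entries  # empty means nothing stated; there is no typical fallback


note = Reading("0.500 in", "+/-0.005 in",
               "drawing.pdf:p1, view A, zone B2; general note 1")  # hypothetical
bore = spec_entries("bore", general_note=note)
```

Returning every reading, rather than picking one, leaves conflicts for the
ambiguous register and empty results for the missing register.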

**Per line, record the geometry that arrived and classify its path.** List each
file or statement the part's shape can be read from in `geometry_inputs` —
name, type, revision, source — and set `geometry_path`:

| Path | The package holds | What it means downstream |
|---|---|---|
| `C2` | A drawing — PDF, image or text extract | The normal case |
| `C1` | A STEP or 3D file and no drawing | Imported and read, nothing generated. STEP import is unverified |
| `B` | A drawing plus a **different** prior part's model named as the starting point | That model is adapted and saved as new; without it, C2 |
| `A` | Written specifications, no drawing | Built from the text. A ROM (rough order of magnitude) at most, never a firm quote |
| `none` | A part number only — a repeat part | Priced from its routing after Gate 3, or a question |

Classifying only reads the package; it never builds anything, and **a line is
never relabelled to a path it is not**. **A new revision of a part we have run
before is `C2`**: the drawing is the geometry, and the earlier revision's
routing and actuals are history for `quote-build`, not a model to adapt. Do not
tell the estimator that pricing will start from the old routing, because a
routing for another revision is superseded.
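
The path table can be sketched as a classifier over `geometry_inputs`. The
path labels are this skill's and the `type` values come from
`../../shared/contracts/intake-form.md`; the `start_part` argument, the file
names and the part numbers are hypothetical.

```python
DRAWINGS = {"drawing_pdf", "drawing_image", "drawing_text"}
MODELS = {"step", "other_3d"}


def classify_path(part_number: str, geometry_inputs: list,
                  start_part=None) -> str:
    """Return geometry_path for one line. start_part is the part whose model
    is named as the starting point, if any."""
    types = {g["type"] for g in geometry_inputs}

    if types & DRAWINGS:
        # B needs a model of a *different* part, named as the starting point.
        other_part_start = start_part is not None and start_part != part_number
        return "B" if other_part_start else "C2"
    if types & MODELS:
        return "C1"
    if "text_spec" in types:
        return "A"
    return "none"


# Hypothetical: a new revision of P-100 arriving with the old revision's model.
new_revision = classify_path("P-100", [
    {"name": "P-100-revB.pdf", "type": "drawing_pdf"},
    {"name": "P-100-revA.step", "type": "step"},
], start_part="P-100")  # "C2"
```

Comparing part numbers, not revisions, is what keeps a new revision on `C2`.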

### Step 3 — Flag missing and ambiguous, separately

**Never stated** is a different problem from **stated two different ways.** The
first needs a question to the customer; the second needs a decision. Each
register carries why it matters, and the ambiguous one carries every value found
with its source.

Never silently resolve an ambiguity — not to the later value, not to the
stricter one. Read `reference/registers.md`.

**Two drawing facts always reach the missing register.** The first is a drawing
(or a part) with no revision stated: the quote must say which revision it is
priced to, and nobody can say that yet. The second is **a change the customer
mentions as pending** ("engineering may change the port thread"): it is a risk
to the revision being quoted, with the customer's own words as its source. Both
become questions in step 5.
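
A minimal sketch of the split, assuming each field's statements were collected
as `(value, source)` pairs during extraction. The entry keys follow
`../../shared/contracts/intake-form.md` (`line_no` and `should_have_come_from`
are left out here). The function name and the sample data are hypothetical;
`reference/registers.md` remains the authority on the registers.

```python
def build_registers(required, statements, pending_changes=()):
    """required: field -> why it matters. The input shapes are hypothetical."""
    missing, ambiguous = [], []
    for name, why in required.items():
        found = statements.get(name, [])
        if not found:
            missing.append({"field": name, "why_it_matters": why})
        elif len({value for value, _ in found}) > 1:
            # Keep every value with its source; choose none of them.
            ambiguous.append({"field": name, "why_it_matters": why,
                              "values_found": [{"value": v, "source_ref": s}
                                               for v, s in found]})
    for quote, source in pending_changes:
        missing.append({"field": "pending change",
                        "why_it_matters": "risk to the revision being quoted: "
                                          f"'{quote}' ({source})"})
    return missing, ambiguous


missing, ambiguous = build_registers(
    required={"revision": "the quote must name it",
              "material": "can change the bid"},
    statements={"material": [("4140", "drawing.pdf p.1"),
                             ("4130", "email body")]},
    pending_changes=[("engineering may change the port thread", "email body")],
)
```

The comparison is plain string equality, so two spellings of the same value are
flagged as ambiguous. That errs toward showing the estimator too much rather
than resolving something silently.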

### Step 4 — Check manufacturability, before anything goes to the customer

Check the request against the plant's known constraints — materials, processes,
size envelope, demonstrated tolerance capability, certifications held — on
whatever is stated so far. **The envelope and the tolerances read off the
drawing count as stated**, with their source: a 0.002 in true position read
from KC-2 is checked against demonstrated capability like any other stated
requirement.

**Report each violated constraint specifically**, never as a general fail.
"0.0005 in true position is below this plant's demonstrated capability on this
process" is actionable; "does not meet plant capability" is not.

**A hard disqualifier stops the sequence here.** If the part needs the wrong
process entirely, falls outside the size envelope, or requires a certification
the plant does not hold, return a no-bid recommendation with its specific
reason before any questions go out. There is no point asking a customer five
questions about a part the plant physically cannot make.

Two limits on that stop, and both matter:

- **It stops the automated sequence, not the inquiry.** The estimator can
  override and proceed. The inquiry stays open.
- **Only violations determinable from stated facts qualify.** Anything resting
  on a field that is missing is a *scoring input* for step 6, not a stop. A
  disqualifier inferred from a blank is a guess.

Softer concerns — tight but achievable tolerances, an awkward material, a date
that looks difficult — carry forward to step 6 as scoring input rather than
stopping the flow.
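
A sketch of how stated violations and blanks separate, with `None` standing for
"not stated". The field names and plant values are hypothetical. Two choices
are assumptions: the part may be oriented along any axis of the envelope, and a
tolerance below demonstrated capability is reported as scoring input because it
is not among the hard disqualifiers named above.

```python
def check_line(line: dict, plant: dict):
    """Return (hard, scoring). All keys and values are hypothetical."""
    hard, scoring = [], []

    if line["process"] is None:
        scoring.append("process not stated")
    elif line["process"] not in plant["processes"]:
        hard.append(f"process not run here: {line['process']}")

    if line["envelope_in"] is None:
        scoring.append("envelope not stated")
    # Assumption: any orientation is allowed, so compare sorted dimensions.
    elif any(need > have for need, have in
             zip(sorted(line["envelope_in"]), sorted(plant["envelope_in"]))):
        hard.append(f"outside size envelope: {line['envelope_in']} in")

    if line["certs"] is None:
        scoring.append("certifications not stated")
    else:
        for cert in sorted(line["certs"] - plant["certs"]):
            hard.append(f"certification not held: {cert}")

    need, have = line["true_position_in"], plant["true_position_in"]
    if need is None:
        scoring.append("true position not stated")
    elif need < have:
        # Assumption: reported specifically, but scored rather than stopping.
        scoring.append(f"{need} in true position is below demonstrated "
                       f"capability ({have} in)")
    return hard, scoring


plant = {"processes": {"milling", "turning"}, "envelope_in": (20, 16, 12),
         "certs": {"ISO 9001"}, "true_position_in": 0.001}
hard, scoring = check_line(
    {"process": "milling", "envelope_in": None,
     "certs": {"AS9100"}, "true_position_in": 0.0005}, plant)
```

A non-empty `hard` list stops the sequence; a `None` can only ever reach
`scoring`.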

### Step 5 — Draft the questions back

Write one clear list **as an email the estimator can send**, in the order a
person would ask, with enough context that the customer can answer without
reopening the file.

A bulleted list of field names is a to-do list. A short note is what gets the
answer back today.

**Keep the email word for word in the form's `open_questions`, numbered as
sent**, so a later chat matches each answer to its question without guessing.
If the estimator says they changed it before sending, store their version.
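
A sketch of why the numbering matters, assuming each question and each answer
fits on one line that starts with its number. The helper names and both
messages are hypothetical; real replies are often unnumbered and need reading.

```python
import re

# Assumption: lines look like "1. text" or "1) text".
NUMBERED = re.compile(r"^[ \t]*(\d+)[.)][ \t]+(.+)$", re.MULTILINE)


def numbered(text: str) -> dict:
    return {int(n): body.strip() for n, body in NUMBERED.findall(text)}


def match_answers(sent_email: str, reply: str):
    questions, answers = numbered(sent_email), numbered(reply)
    matched = {n: (q, answers[n]) for n, q in questions.items() if n in answers}
    still_open = [n for n in questions if n not in answers]
    # Answers to a number that was never sent are surfaced, not guessed at.
    unmatched = {n: a for n, a in answers.items() if n not in questions}
    return matched, still_open, unmatched


sent = ("Hello,\n"
        "1. Which drawing revision should we quote to?\n"
        "2. Is the material 4140 or 4130?\n")
matched, still_open, unmatched = match_answers(sent, "2) It is 4130.\n")
```

The index is derived from the stored email each time, so storing the
estimator's edited version keeps the numbers aligned with what was sent.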

### Step 6 — Score the provisional bid/no-bid recommendation

Score against capability, against the constraint check above, and against
**actual cost on comparable closed work orders** rather than standard cost,
because actual cost is the number that says whether the last job of this kind
made money.

Cite each comparable as of the date its work order closed, and say how old it
is. A comparable from two years ago was priced in a different material market,
and an estimator weighing it needs to know that without going to look.
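
A minimal sketch of such a citation, assuming age is given in whole months.
The function, the wording, the work order number and the dates are
hypothetical.

```python
from datetime import date


def cite_comparable(work_order: str, closed_on: date, outcome: str,
                    today: date) -> str:
    """Work order, close date, age and outcome only. Format is an assumption."""
    months = (today.year - closed_on.year) * 12 + today.month - closed_on.month
    if today.day < closed_on.day:
        months -= 1  # the latest month is not yet complete
    return (f"{work_order}, closed {closed_on.isoformat()} "
            f"({months} months ago): {outcome}")


# Hypothetical work order and dates.
citation = cite_comparable("WO-0001", date(2023, 3, 20), "closed at a loss",
                           today=date(2025, 3, 10))
```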

**Score each line, then roll up.** Each line gets its own
`line_recommendation`; the inquiry-level recommendation is `bid`, `no_bid` or
`partial`, and each entry in `would_change_recommendation` names the line it
moves. "No-bid line 1" lives in those fields, never only in prose, because
`quote-build` reads the fields to decide which lines to quote.

**This runs immediately on what is known. It never waits for the customer's
answers.** Most RFQs arrive with at least one gap, so a recommendation that
blocked on answers would stall on nearly all of them — which defeats the point
of the skill.

**While questions are open the recommendation is marked provisional, and it
names which specific unanswered questions would change it**: *"if the material
is 4140 rather than 4130 this becomes a no-bid."* That tells the estimator which
answer to chase first instead of chasing all of them equally, and it is the
difference between a recommendation and a guess dressed up as one.
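
A sketch of the roll-up, where each line scores `bid` or `no_bid` and any
mix of the two is `partial`. `would_change_recommendation` and the three
inquiry values are this skill's, and the other output keys follow
`../../shared/contracts/intake-form.md`; the arguments and the sample data are
hypothetical.

```python
def roll_up(line_recommendations: dict, would_change: list,
            unanswered: set) -> dict:
    """line_recommendations maps line number -> 'bid' or 'no_bid'."""
    if not line_recommendations:
        raise ValueError("an inquiry has at least one line")
    values = set(line_recommendations.values())
    overall = values.pop() if len(values) == 1 else "partial"
    return {
        "recommendation": overall,
        "recommendation_provisional": bool(unanswered),  # scored now, never blocked
        # Only questions that are still unanswered can change the call.
        "would_change_recommendation": [
            entry for entry in would_change
            if entry["question"] in unanswered
        ],
    }


result = roll_up(
    {1: "no_bid", 2: "bid"},
    [{"question": "Is the material 4130 or 4140?", "line": 2,
      "becomes": "no_bid if 4140"}],
    unanswered={"Is there a packaging spec?", "Is the material 4130 or 4140?"},
)
```

The packaging question is open but appears in no entry, so the estimator can
see that the material question is the answer to chase.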

**Recommend with reasoning. Never decide.** The skill does not know about the
customer relationship or the strategic reason to take a marginal job. Read
`reference/bid-no-bid.md`.

**This skill stops at the registers, the questions and the bid/no-bid.** The
actual-cost evidence the score rests on is cited — work order, date, outcome —
and that is all. **No machine hours, no setup or cycle times, no per-operation
work content, no comparables analysis and no costing**: those are
`quote-build`'s, derived from the ladder after Gate 3. An hours figure written
here would be a second, unlabelled estimate of the same job, and the quote
would have to pick between them.

### Step 7 — Fold in the answers, and handle the ones that never come

**An answer is new source material, so it re-enters at step 2, not here.** It is
extracted like anything else, with its own source reference; the gaps register
shrinks; and step 6 re-scores on the fuller picture. It is a **revision of the
existing inquiry, never a new one** — the same mechanism a revised RFQ uses.

**Where an answer flips the recommendation, say plainly that it changed and
why.** A recommendation that silently reverses between two readings is worse
than either version of it.
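
One way to make a silent reversal impossible, as a sketch: compare the
per-line scores before and after, and refuse to report a flip that has no
reason attached. The function, the wording and the sample reason are
hypothetical.

```python
def describe_changes(before: dict, after: dict, reasons: dict) -> list:
    """Each dict is keyed by line number (hypothetical shape)."""
    statements = []
    for line in sorted(after):
        old, new = before.get(line), after[line]
        if old is None or old == new:
            continue  # a new line or an unchanged score is not a flip
        if line not in reasons:
            raise ValueError(f"line {line} flipped with no stated reason")
        statements.append(
            f"Line {line} changed from {old} to {new}: {reasons[line]}")
    return statements


changes = describe_changes(
    before={1: "bid", 2: "bid"},
    after={1: "bid", 2: "no_bid"},
    reasons={2: "material confirmed as 4140 (customer reply)"},
)
```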

**After a configurable interval with no reply, surface the inquiry as stale**,
with its provisional recommendation and its still-open questions attached, so
the estimator either quotes it with exclusions or drops it deliberately. The
interval is `MFG_RFQ_STALE_DAYS`, else the profile's *RFQ stale after* line,
else **5 business days, stated as the default, not plant-set**. There is always
an interval: at an unconfigured plant, inquiries that never go stale become the
unbid book this rule exists to prevent.

Check staleness every time this skill or `rfq-to-quote` runs, reading
`stale_after` from the Open work page, so a new chat surfaces stale inquiries
with nothing attached. The clock starts at `questions_sent_at`; with no send
recorded, it starts at `received_at`, and the reply says so. An inquiry already
declined is never surfaced as stale.

**Stale is a visibility change, never a status change.** The skill does not
cancel, decline, close or no-bid an inquiry because a customer went quiet. It
stays open, with its provisional score and open questions intact, and the
decision stays the estimator's.
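
A minimal sketch of the interval and the clock. `MFG_RFQ_STALE_DAYS`,
`questions_sent_at`, `received_at` and `bid_decision_state` are this skill's
names; the helpers and dates are hypothetical. It assumes all three intervals
count business days, ignores plant holidays, and treats the `stale_after` date
itself as stale.

```python
from datetime import date, timedelta


def stale_interval(env: dict, profile_days=None):
    """Return (days, origin): environment, then profile, then the default."""
    if env.get("MFG_RFQ_STALE_DAYS"):
        return int(env["MFG_RFQ_STALE_DAYS"]), "MFG_RFQ_STALE_DAYS"
    if profile_days is not None:
        return profile_days, "profile"
    return 5, "default, not plant-set"


def add_business_days(start: date, days: int) -> date:
    # Assumption: Monday to Friday only, no holiday calendar.
    current = start
    while days > 0:
        current += timedelta(days=1)
        if current.weekday() < 5:
            days -= 1
    return current


def staleness(inquiry: dict, today: date, env: dict, profile_days=None) -> dict:
    """Read-only: reports visibility and never changes the inquiry."""
    days, origin = stale_interval(env, profile_days)
    sent = inquiry.get("questions_sent_at")
    clock = "questions_sent_at" if sent else "received_at"
    stale_after = add_business_days(inquiry[clock], days)
    stale = (inquiry["bid_decision_state"] != "declined"
             and bool(inquiry["open_questions"])
             and today >= stale_after)
    return {"stale": stale, "stale_after": stale_after,
            "interval_from": origin, "clock_from": clock}


inquiry = {"received_at": date(2025, 3, 4),
           "questions_sent_at": date(2025, 3, 6),  # a Thursday
           "bid_decision_state": "draft",
           "open_questions": "1. Which revision? 2. Which material?"}
report = staleness(inquiry, today=date(2025, 3, 13), env={})
```

Returning `interval_from` and `clock_from` gives the reply what it needs to say
that the default interval or `received_at` was used.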

This step is not optional. Silently aging out is the single most common way an
RFQ joins the unbid book — the number this skill exists to reduce.

---

## Approval gates

**Nothing goes to the customer.** The open questions are drafted as sendable
text and **the estimator sends them — that is Chain 1's first gate.** Microsoft
365 is read-only by default and no mail is sent on anyone's behalf.

**The bid/no-bid is a recommendation the estimator confirms** — Chain 1's second
gate, and what makes the chain valuable rather than merely fast. It sits after
the questions rather than at the very front because a sound call often needs
those questions already in flight, but it is still ahead of every costing step.
`quote-build` proceeds on a `no_bid` if the estimator says to, because a
`no_bid` is a recommendation and not a verdict.

The intake form leaves this skill with `bid_decision_state: draft` every time.
Only an estimator moves it to `confirmed` or `declined`, and the form records
who and when. Never emit a state other than `draft` — the gate is theirs to
pass, and a form that arrives at `quote-build` already marked confirmed by the
skill that wrote it is not a gate at all.
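
A sketch of that gate as two separate operations. The three states are this
skill's, and `bid_decision_by` and `bid_decision_at` come from
`../../shared/contracts/intake-form.md`; `emit_form`, `record_decision` and the
sample name are hypothetical.

```python
from datetime import datetime


def emit_form(form: dict) -> dict:
    """What this skill hands on: always draft, with no decision attached."""
    return {**form, "bid_decision_state": "draft",
            "bid_decision_by": None, "bid_decision_at": None}


def record_decision(form: dict, state: str, estimator: str,
                    when: datetime) -> dict:
    """Applied only on the estimator's word, with the name they gave."""
    if state not in ("confirmed", "declined"):
        raise ValueError("an estimator confirms or declines")
    if not estimator.strip():
        raise ValueError("ask for the estimator's name")
    return {**form, "bid_decision_state": state,
            "bid_decision_by": estimator, "bid_decision_at": when.isoformat()}


emitted = emit_form({"recommendation": "bid",
                     "bid_decision_state": "confirmed"})
decided = record_decision(emitted, "confirmed", "A. Example",
                          datetime(2025, 3, 14, 9, 0))
```

`quote-build` reads this state rather than inferring approval from context, and
proceeds on a `no_bid` only if the estimator says to.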

Nothing is written back to the ERP.

---

## Output

**Every document this skill produces is printed in the reply, in full.** Saving
a copy to a file as well is fine (Word or Excel per `../../shared/replies.md`,
never `.txt`); a file *instead of* the reply is not. The person reads the reply,
and every delimited block and outbound check lives in it, so a document only on
disk has been neither seen nor checked. **A record handed to another skill is
saved and summarised, never pasted as raw YAML**; memory blocks are written
where the plant's memory lives; and the name on an approval is asked for, never
taken from the account. All three follow `../../shared/replies.md`.

**The intake form** — per `../../shared/contracts/intake-form.md`, in exactly
the shape `quote-build` consumes. Customer and contact, RFQ reference, dates
received and due, commercial terms as stated (payment, freight, packaging,
liability), and per line: part and description, revision, quantities with their
breaks, material, key specs and tolerances each with its reading basis, finish,
certifications, per-line delivery date, estimated annual usage for a repeat
part, and the line's geometry inputs and geometry path.

**Print the form itself, with its field names**, after the summary and not in
place of it. Use a field table (field, value, source, reading basis), not a
YAML block, showing entries such as `geometry_path: C2` and each tolerance with
its `reading_basis` and `source_ref`. A summary that says "line 1 is C2" is not
the form: `quote-build` and the estimator check the fields, and a field nobody
printed is a field nobody checked.
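
A sketch of that field table rendered as Markdown, assuming the form has been
flattened into four-column rows. The row labels, values and file names are
hypothetical; the real field names come from
`../../shared/contracts/intake-form.md`.

```python
def field_table(rows) -> str:
    """rows: (field, value, source, reading basis) tuples (assumed shape)."""
    def cell(value) -> str:
        # Escape pipes so a value cannot split a column; None prints empty.
        return "" if value is None else str(value).replace("|", "\\|")

    lines = ["| Field | Value | Source | Reading basis |", "|---|---|---|---|"]
    for row in rows:
        lines.append("| " + " | ".join(cell(v) for v in row) + " |")
    return "\n".join(lines)


table = field_table([
    ("line 1 geometry_path", "C2", "drawing.pdf", None),
    ("line 1 specs KC-2", "0.002 in true position", "drawing.pdf p.1",
     "printed_callout"),
])
```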

Flag a customer term that clashes with the plant's standard. Do not silently
accept it.

**Open questions** — drafted as sendable email text.

**Missing register** — never stated: the field, why it matters, where it should
have come from.

**Ambiguous register** — stated more than once: every value with its source, and
why the difference matters.

**Bid/no-bid recommendation** — with reasoning and the specific constraint
violations behind it. Marked **provisional** while questions are open, naming
which unanswered questions would change it, and re-scored when answers land with
a plain statement of what moved.

**Staleness** — where the configured interval has passed with no reply, the
inquiry is surfaced as stale with its provisional recommendation and open
questions attached. It remains open.

The intake summary renders in the house artifact style
(`../../shared/artifact-style.md`); the questions to the customer are plain
sendable text.

---

## Edge cases and failure modes

- **The drawing is an image with no dimensions in text** — extract what is
  visible and mark the line for human review. **Never infer a tolerance from a
  drawing.**
- **A feature with no callout, under a general tolerance note** — apply the
  note, `reading_basis: general_note`, citing the note. That is reading.
- **No drawing revision, or a change the customer says is coming** — both on
  the missing register, both as questions.
- **Asked for hours or a price at intake** — say that is `quote-build`'s step,
  after the bid is confirmed. Do not estimate them here.
- **Quantity given as a range or with price breaks** — capture the structure.
  Never average.
- **This RFQ revises an earlier one** — detect and link. Do not create a
  duplicate inquiry. **Customer answers to open questions use the same
  mechanism** — they revise the existing inquiry, they do not start a new one.
- **The customer never answers** — after the configured interval, surface as
  stale with the provisional recommendation and open questions attached. The
  inquiry stays open; **a timeout is never a decline.** Never let it go quiet
  either — that is how the unbid book grows.
- **Answers arrive that flip the recommendation** — re-score and **say plainly
  that it changed and why.** A recommendation that silently reverses between
  readings is worse than either version.
- **A hard disqualifier is only arguable from a missing field** — that is not a
  disqualifier. It is a scoring input. Never stop the sequence on a blank.
- **Multiple parts with different dates** — one inquiry, multiple line items,
  per-line dates.
- **Customer terms conflict with our standard terms** — flag it. Do not silently
  accept.

---

## Degradation

Runs on a pasted email and an uploaded PDF with no connector at all.

| Not available | What happens |
|---|---|
| M365 | Accept the RFQ pasted or uploaded. Extraction is unchanged |
| Capability profile | The recommendation is **made without a constraint check, and says so.** Manufacturability cannot be checked against a profile the skill did not have |
| ERP closed-work-order cost | Score on capability and dates alone, **and say so.** No actual-cost comparable is available |
| Prior quote history | No precedent to compare against. State that, rather than treating the missing history as evidence of a new part |

A recommendation that does not name what it could not check reads exactly like
one that checked everything — which is the failure
`../../shared/absent-is-not-zero.md` exists to prevent.
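
A sketch of deriving those statements from what was actually available, so an
absent source cannot be left unmentioned. The source keys, the function and the
exact wording are hypothetical paraphrases of the table.

```python
# Hypothetical keys. M365 is omitted because extraction is unchanged without it.
NOT_CHECKED = {
    "capability_profile": "Manufacturability was not checked: no capability profile.",
    "erp_actual_cost": "Scored on capability and dates alone: no actual-cost comparable.",
    "quote_history": "No precedent to compare against: quote history unavailable.",
}


def caveats(available: set) -> list:
    """One statement per source the recommendation could not use."""
    return [text for source, text in NOT_CHECKED.items()
            if source not in available]


notes = caveats({"capability_profile"})
```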

---

## Chain position

**Chain 1, RFQ to quote** — step 1, feeding `data-consolidate` and then
`quote-build`. The front door of the clearest revenue story in the plugin.

**The chain does not run in one sitting.** This skill's steps 1–6 happen on
arrival, then the inquiry pauses while the customer's answers are pending. That
wait is often days, and usually the longest single stretch in quote turnaround.
Treat the inquiry as resumable state, not one pass: answers re-enter at step 2
and the recommendation re-scores.

**Metric.** Quote turnaround.

---

## Reference files

| File | Load when |
|---|---|
| `reference/arrival-formats.md` | Steps 1 and 2 — the five formats, multi-attachment handling, and revisions |
| `reference/registers.md` | Step 3 — missing versus ambiguous, and quantity structure |
| `reference/bid-no-bid.md` | Steps 4, 6 and 7 — the constraint check and its hard-disqualifier stop, actual-cost comparables, the provisional recommendation, staleness, and the two stated degradations |
| `../../shared/contracts/intake-form.md` | On emit — the exact shape `quote-build` consumes |
