# How an RFQ actually arrives

**There is no standard format for a request for quotation (RFQ), and that is
exactly the problem this skill exists to solve.** In one week an estimator might
receive all five of the formats below.

Extracting the requirements is mechanical, high-volume work, and it is currently
done by the most expensive person in the department.

---

## The five formats

### 1. A PDF drawing package with "can you do this?" in the email body

The commercial terms are often in the email and the technical content in the
attachments. Treat the email body as an input to extract from, not as a covering
note.

### 2. A spreadsheet with 40 line items and no drawings

The column headers are the customer's. Extract what is there. Do not invent
drawings that did not arrive.
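
A minimal sketch of that rule, assuming the spreadsheet has been saved as CSV.
The field names `part_number`, `quantities`, `required_delivery` and
`geometry_inputs` come from the intake form; the alias table, the `unmapped` key
and `extract_rows` are the sketch's own.

```python
import csv
import io

# A hand-kept table from customer headers to intake form names.
HEADER_ALIASES = {
    "p/n": "part_number",
    "part no": "part_number",
    "qty": "quantities",
    "need by": "required_delivery",
}


def extract_rows(csv_text: str) -> list[dict]:
    """Return one dict per spreadsheet row, keeping every column that arrived."""
    lines = []
    # restkey collects cells beyond the last header instead of keying them to None.
    for row in csv.DictReader(io.StringIO(csv_text), restkey="extra cells"):
        # No drawing came with the spreadsheet, so none is recorded.
        line = {"geometry_inputs": [], "unmapped": {}}
        for header, value in row.items():
            field = HEADER_ALIASES.get(header.strip().lower())
            if field == "quantities":
                # The intake form holds quantities as a list of entries.
                line[field] = [{"qty": value}]
            elif field is not None:
                line[field] = value
            else:
                # Keep unrecognised columns under the customer's own header.
                line["unmapped"][header] = value
        lines.append(line)
    return lines


rows = extract_rows("Qty,P/N,Finish\n250,BR-100,Anodize\n")
```

Columns are matched by name, so their order does not matter, and a column nobody
recognises is kept for the estimator rather than dropped or guessed at.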

### 3. A customer portal export with fields in an unfamiliar order

The field names are the portal's, not yours. Map them onto the intake form's
fields anyway.

Portal exports carry a generation timestamp. **Note it.** An export pulled a
week ago may no longer match what the portal says today, and the response
deadline is usually counted from the portal's date rather than from the day the
file reached you.
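
The date arithmetic can be sketched as follows. It assumes the generation
timestamp is the portal date the deadline runs from, that the response window is
in calendar days, and that a week counts as stale. `portal_timing`,
`STALE_AFTER` and the sample dates are hypothetical.

```python
from datetime import date, timedelta

# Assumption: an export a week old or older should be rechecked against the portal.
STALE_AFTER = timedelta(days=7)


def portal_timing(generated_on: date, today: date, response_days: int) -> dict:
    """Hypothetical helper: count the deadline from the portal's date."""
    # Assumption: calendar days, not business days.
    due = generated_on + timedelta(days=response_days)
    return {
        "due": due,
        "days_left": (due - today).days,
        "stale": today - generated_on >= STALE_AFTER,
    }


# Generated on 3 March with a 10-day window, but it reached you on 10 March.
timing = portal_timing(date(2025, 3, 3), date(2025, 3, 10), response_days=10)
```

In this example the response is due on 13 March, so three days remain, not the
ten you would get by counting from arrival.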

### 4. A phone photo of a marked-up print

Extract what is visible and **mark the line for human review**.

**Never infer a tolerance from a drawing**, and never from a photograph of one.
A `specs` entry with no source reference is not permitted.
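
One way to enforce the source and review rules at the point of entry, as a
sketch. `specs` and the keys on each entry come from the intake form; `add_spec`,
`from_photo` and `needs_review` are the sketch's own.

```python
def add_spec(line: dict, characteristic: str, nominal: str, tolerance: str,
             reading_basis: str, source_ref: str, from_photo: bool = False) -> None:
    """Hypothetical helper: append a spec only if it cites where it came from."""
    # A source reference is a string that names the file and the page.
    if not source_ref:
        raise ValueError(f"spec {characteristic!r} has no source reference")
    line.setdefault("specs", []).append(
        {
            "characteristic": characteristic,
            "nominal": nominal,
            "tolerance": tolerance,
            "reading_basis": reading_basis,
            "source_ref": source_ref,
        }
    )
    # Anything read from a photo sends the whole line to a human.
    if from_photo:
        line["needs_review"] = True


line = {}
add_spec(line, "flange thickness", "0.250 in", "±0.005 in",
         "printed_callout", "print.jpg:p1", from_photo=True)
```

A check like this proves only that a source was cited. It cannot tell a stated
value from an inferred one, so the tolerance rule still has to be applied during
extraction.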

### 5. A forwarded thread where the requirement is in the fourth message down

Read the thread. Cite the message each field came from. Do not treat the latest
message as the requirement just because it is latest.
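
A minimal sketch, assuming each message has already been reduced to a dict of
the fields it states. `cite_fields` and its output keys are hypothetical, and
sending disagreements to human review is an assumed policy rather than one this
document sets.

```python
from collections import defaultdict


def cite_fields(messages: list[dict]) -> dict:
    """Hypothetical helper: record which messages state each field."""
    mentions = defaultdict(list)
    # Messages are numbered from 1, in the order they appear in the thread.
    for number, fields in enumerate(messages, start=1):
        for name, value in fields.items():
            mentions[name].append((number, value))

    cited = {}
    for name, found in mentions.items():
        agreed = len({value for _, value in found}) == 1
        cited[name] = {
            # Assumption: on disagreement, pick nothing and flag the field.
            "value": found[0][1] if agreed else None,
            "mentions": found,
            "needs_review": not agreed,
        }
    return cited


thread = [{"quantity": 500}, {}, {}, {"quantity": 250, "material": "304 SS"}]
cited = cite_fields(thread)
```

Here `material` is cited to message 4, while `quantity` is left open with both
mentions attached, so neither message wins on position alone.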

---

## One inquiry, several line items

**A multi-attachment RFQ is one inquiry with several line items, never several
inquiries.**

Different parts in one package can carry different delivery dates, quantities
and certifications. That is normal, and it is why the contract holds dates per
line. Splitting the package into separate inquiries loses the fact that the
customer is asking for the parts together, which is often the whole commercial
point.
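
The shape this implies might look like the sketch below. The class names and
sample values are hypothetical, and the field names are a subset of the
contract's; the point is which level each value lives at.

```python
from dataclasses import dataclass, field
from datetime import date


@dataclass
class LineItem:
    """Hypothetical line: values that can differ from part to part."""
    part_number: str
    quantities: list[dict]
    required_delivery: date
    certifications_required: list[str] = field(default_factory=list)


@dataclass
class Inquiry:
    """Hypothetical inquiry: values shared by the whole package."""
    customer: str
    source_documents: list[dict]
    line_items: list[LineItem] = field(default_factory=list)


# Two attachments and two delivery dates, but still one inquiry.
inquiry = Inquiry(
    customer="Example Customer",
    source_documents=[
        {"name": "bracket.pdf", "type": "pdf", "pages": 1},
        {"name": "housing.pdf", "type": "pdf", "pages": 1},
    ],
    line_items=[
        LineItem("BR-100", [{"qty": 250, "uom": "each"}], date(2025, 5, 1), ["material cert"]),
        LineItem("HS-200", [{"qty": 40, "uom": "each"}], date(2025, 6, 15)),
    ],
)
```

Because the date sits on the line, differing dates never force a split.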

---

## Revisions of an earlier RFQ

Detect the revision and **link** it to the earlier RFQ rather than creating a
duplicate. Set `supersedes_rfq`.

A revised RFQ that quietly becomes a second inquiry is how a plant ends up
quoting the same job twice against different requirements, then sending both.

Signals worth checking:

- the customer's own reference reappearing
- the same part and customer within a short window
- "revised," "updated," or "rev 2" in a filename or subject line
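
Those three signals can be sketched as a comparison of a new RFQ against one
earlier RFQ. `customer`, `rfq_reference` and `received_at` come from the intake
form; the regular expression, `revision_signals` and the other record keys are
the sketch's own, and the caller passes in the length of the window.

```python
import re
from datetime import datetime, timedelta, timezone

# The lookbehind matches "bracket_rev2" but skips words such as "prev2".
REVISION_WORDING = re.compile(
    r"(?<![a-z])(revised|updated|rev[\s._-]*\d+)", re.IGNORECASE
)


def revision_signals(new: dict, old: dict, window: timedelta) -> list[str]:
    """Hypothetical helper: list reasons `new` may revise `old`."""
    if new["customer"] != old["customer"]:
        return []
    signals = []
    if new.get("rfq_reference") and new["rfq_reference"] == old.get("rfq_reference"):
        signals.append("customer reference")
    gap = new["received_at"] - old["received_at"]
    if set(new["parts"]) & set(old["parts"]) and timedelta(0) <= gap <= window:
        signals.append("same part in window")
    if any(REVISION_WORDING.search(t) for t in [new["subject"], *new["filenames"]]):
        signals.append("revision wording")
    return signals


old = {"customer": "Example", "rfq_reference": "Q-7", "parts": ["BR-100"],
       "received_at": datetime(2025, 3, 3, tzinfo=timezone.utc)}
new = {"customer": "Example", "rfq_reference": "Q-7", "parts": ["BR-100"],
       "received_at": datetime(2025, 3, 12, tzinfo=timezone.utc), "subject": "RFQ Q-7",
       "filenames": ["bracket_rev2.pdf"]}
signals = revision_signals(new, old, window=timedelta(days=14))
```

The sketch returns reasons instead of setting `supersedes_rfq` itself, because
revision wording alone does not say which earlier RFQ is being replaced.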

---

## Provenance on every field

Every extracted field carries **which file and which page it came from**, so the
estimator can verify without re-reading the package.

Provenance is what separates a useful extraction from one that has to be checked
from scratch, and it is why `field_sources` is required and the consumer blocks
when it is missing. An estimator who cannot trace one number will re-derive all
of them, and then the skill has saved nobody any time.
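
A sketch of such a blocking check. In the intake form, `field_sources` maps each
field name to a string naming the file and the page, such as `package.pdf:p2`.
The `fields` key and `untraceable_fields` are hypothetical; the real consumer may
check differently.

```python
import re

FILE_AND_PAGE = re.compile(r".+:p\d+")


def untraceable_fields(record: dict) -> list[str]:
    """Hypothetical check: names of extracted fields lacking a file or page."""
    # A missing field_sources leaves every extracted field untraceable.
    sources = record.get("field_sources") or {}
    missing = []
    for name in record["fields"]:
        source = sources.get(name) or ""
        if not FILE_AND_PAGE.match(source):
            missing.append(name)
    return sorted(missing)


record = {
    "fields": {"quantities": [{"qty": 250, "uom": "each"}], "material": "6061-T6"},
    "field_sources": {"quantities": "package.pdf:p2"},
}
blocked_on = untraceable_fields(record)  # ["material"]
```

Returning the names, not just a pass or fail, tells the extractor exactly which
fields to go back and cite.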
