# The manufacturability check, then the recommendation

**The ordering is the point, twice over.** The constraint check runs *before*
the questions go out and *before* the bid/no-bid call. A job that cannot be
built as specified is caught at intake rather than after somebody has spent
hours pricing it, and the plant never asks a customer five questions about a
part it physically cannot make.

---

## Why a no-bid is a win

Quoting is expensive: it often takes hours from the most senior person in the
department.
**Quoting a job you will lose, or one you should not want, is pure cost.**

Wrong material, a tolerance the plant has never held, a size outside the
envelope, an impossible date: each of those marks a job that is either not won,
or won and then run at a loss. A defensible no-bid returns those hours to the
RFQs that can be won.

---

## Step 1 — Check the request against what the plant can actually build

Compare the request with the capability profile captured during `onboarding`:
materials, processes, size envelope, demonstrated tolerance capability,
certifications held.

**Report each violated constraint specifically**, never as a general fail:

> *"True position of 0.0005 in on the 4x mounting holes is below this plant's
> demonstrated capability on 3-axis milling, which is 0.002 in. Everything else
> on this line — 6061-T6, the envelope, clear anodize — is within profile."*

That is a sentence an estimator can act on. They may know the plant can hold it
on a different machine, or that the customer will accept a deviation, or that
this is the reason to decline. **"Does not meet plant capability" tells them
none of that** and sends them back to work out which constraint failed.
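
A minimal sketch of the tolerance part of that check, assuming the profile
stores one demonstrated tolerance per process, in inches. `ToleranceCallout`,
`tolerance_violations` and the profile shape are hypothetical names for
illustration; the numbers are the ones from the mounting-hole example.

```python
from dataclasses import dataclass


@dataclass(frozen=True)
class ToleranceCallout:
    """Hypothetical shape for one tolerance extracted from the request."""

    feature: str
    process: str
    value_in: float  # smaller means tighter


def tolerance_violations(callouts, demonstrated_in):
    """Return one specific sentence per callout the profile does not cover."""
    violations = []
    for callout in callouts:
        limit = demonstrated_in.get(callout.process)
        if limit is None:
            # An absent entry is reported, never treated as a pass.
            violations.append(
                f"{callout.feature}: no demonstrated tolerance on "
                f"{callout.process} in the profile."
            )
        elif callout.value_in < limit:
            violations.append(
                f"{callout.feature}: {callout.value_in} in is tighter than the "
                f"demonstrated {limit} in on {callout.process}."
            )
    return violations


# Assumed profile shape: process name -> tightest demonstrated tolerance.
profile = {"3-axis milling": 0.002}
found = tolerance_violations(
    [ToleranceCallout("4x mounting holes", "3-axis milling", 0.0005)], profile
)
```

Returning sentences rather than a boolean keeps the feature, the requested value
and the demonstrated limit together, which is what the estimator acts on.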

---

## The hard-disqualifier stop

Some violations end the automated sequence at the check rather than feeding the
score: **wrong process entirely, outside the size envelope, a certification the
plant does not hold.** Return a no-bid recommendation with its specific reason,
before the questions are drafted.

Two limits, and both matter:

**It stops the sequence, not the inquiry.** The estimator can override and
proceed. The inquiry stays open, and nothing about it is cancelled or closed.

**Only violations determinable from stated facts qualify.** If the disqualifier
depends on a field that is missing, it is not a disqualifier; it is a scoring
input for the recommendation below. Stopping on a blank is guessing, and it
would keep the plant from asking the very question that resolves it.

Everything softer (a tight but achievable tolerance, an awkward material, a
date that looks difficult) carries forward as scoring input and does not stop
anything.
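
The routing rule can be sketched as follows, assuming each violation names its
kind and the request fields it depends on, and that a missing field is `None`
or absent. `route_violation`, the kind labels and the field names are
hypothetical.

```python
# Hypothetical labels for the three hard disqualifiers.
HARD_KINDS = frozenset({"process", "envelope", "certification"})


def route_violation(kind, depends_on, stated):
    """Return "stop" for a hard disqualifier, otherwise "score".

    The function only routes. It never touches the inquiry's status, so a
    "stop" leaves the inquiry open for the estimator to override.
    """
    # Assumption: a blank field is absent from `stated` or set to None.
    facts_known = all(stated.get(name) is not None for name in depends_on)
    if kind in HARD_KINDS and facts_known:
        return "stop"
    return "score"


oversize = route_violation("envelope", ["length_in"], {"length_in": 96})
blank = route_violation("envelope", ["length_in"], {"length_in": None})
soft = route_violation("tolerance", ["position_in"], {"position_in": 0.0005})
```

The same envelope concern stops the sequence when the length is stated and
becomes scoring input when it is blank.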

---

## Step 2 — Score the recommendation, provisionally

The score takes three inputs, weighted by the estimator's own priorities where
those are known:

**Capability**, from the profile: how far inside or outside the plant's
demonstrated envelope this sits.

**The constraint violations** from step 1: how many, how severe, and whether
each has a plausible workaround.

**Actual cost on comparable prior jobs**, from closed work orders in the ERP
(NetSuite or Infor M3).
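
One way to combine the three is a weighted mean, sketched here under
assumptions this document does not fix: each input is normalized to 0..1 with
higher favoring a bid, and weights are equal when the estimator's priorities are
unknown. `weighted_score` and every number are hypothetical.

```python
def weighted_score(inputs, weights=None):
    """Weighted mean of normalized inputs (assumed 0..1, higher favors a bid)."""
    if weights is None:
        # Assumption: unknown priorities fall back to equal weights.
        weights = dict.fromkeys(inputs, 1.0)
    total_weight = sum(weights[name] for name in inputs)
    return sum(inputs[name] * weights[name] for name in inputs) / total_weight


# Illustrative values only.
signals = {"capability": 0.9, "violations": 0.6, "actual_cost": 0.3}
equal = weighted_score(signals)
cost_heavy = weighted_score(
    signals, {"capability": 1.0, "violations": 1.0, "actual_cost": 2.0}
)
```

An estimator who weights cost history more heavily pulls the same job lower,
so the weights used belong in the reasoning alongside the result.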

### Actual cost, not standard cost

This distinction is deliberate and it matters.

Standard cost is what the job was *planned* to cost. Actual cost on a closed
work order is what it *did* cost, and **that is the number that says whether the
last job of this kind made money.** A part family that consistently runs 30%
over standard is one the plant loses money on every time it wins, and the
standard cost will never say so.
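
A short worked version, assuming the quote is priced as a markup on standard
cost. The symbols are introduced here for illustration: $S$ is standard cost,
$m$ the markup, $o$ the overrun, $P$ the quoted price and $A$ the actual cost.
The 20% markup and the 10,000 standard cost are hypothetical.

$$
P = S(1 + m), \qquad A = S(1 + o), \qquad P - A = S(m - o)
$$

$$
S = 10{,}000,\; m = 0.20,\; o = 0.30 \;\Rightarrow\; P - A = 10{,}000\,(0.20 - 0.30) = -1{,}000
$$

Measured against standard, the same job shows $P - S = Sm = 2{,}000$ of profit.
The loss appears only against actual cost, and it appears whenever $o > m$.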

Cite the specific work orders, with their dates and what made each comparable.
Note how old they are: **a comparable from two years ago was priced in a
different material market**, and the estimator should weigh it accordingly.
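
A sketch of one such citation. `ClosedWorkOrder`, its fields and the sample
record are hypothetical and do not mirror NetSuite or Infor M3 field names.

```python
from dataclasses import dataclass
from datetime import date


@dataclass(frozen=True)
class ClosedWorkOrder:
    """Hypothetical record; not an ERP schema."""

    number: str
    closed_on: date
    standard_cost: float
    actual_cost: float
    why_comparable: str


def cite(order, today):
    """Name the work order, its date, its age and its cost against standard."""
    # Calendar-month difference; the day of the month is ignored.
    age_months = (today.year - order.closed_on.year) * 12 + (
        today.month - order.closed_on.month
    )
    overrun = order.actual_cost / order.standard_cost - 1
    return (
        f"{order.number} (closed {order.closed_on.isoformat()}, "
        f"{age_months} months ago): actual {overrun:+.0%} vs standard; "
        f"comparable on {order.why_comparable}"
    )


# Illustrative values only.
sample = ClosedWorkOrder(
    "WO-EXAMPLE", date(2023, 3, 10), 10_000, 13_000, "material and process"
)
line = cite(sample, today=date(2025, 3, 20))
```

The age is reported rather than used to discount the record, so the weighing
stays with the estimator.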

### It never waits for the customer

The recommendation runs immediately on what is known. **Most RFQs arrive with at
least one gap**, so a recommendation that blocked until every answer came back
would stall on nearly all of them — and an inquiry sitting unscored for a week
is exactly the inquiry that joins the unbid book.

While questions are open, the recommendation is **provisional**, and it names
**which specific unanswered questions would change it**:

> *"Provisional bid. If the material is 4140 rather than 4130 this becomes a
> no-bid: we have never held this tolerance in 4140 on this process."*

That is what tells the estimator which answer to chase. A provisional
recommendation that does not name its own dependencies is just a recommendation
with a caveat, and the caveat does no work.
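
One possible way to find those dependencies is to re-score once per plausible
answer and keep the answers that change the result. This is a sketch assuming
each open question has a short list of candidate answers; `flipping_answers`
and `toy_recommend` are hypothetical, and the toy rule only mirrors the
4130/4140 example.

```python
def flipping_answers(known, open_questions, recommend):
    """Return the provisional result and each single answer that changes it."""
    baseline = recommend(known)
    flips = [
        (question, answer)
        for question, candidates in open_questions.items()
        for answer in candidates
        if recommend({**known, question: answer}) != baseline
    ]
    return baseline, flips


def toy_recommend(fields):
    # Hypothetical stand-in for the real scoring step.
    return "no_bid" if fields.get("material") == "4140" else "bid"


provisional, flips = flipping_answers(
    known={"process": "3-axis milling"},
    open_questions={"material": ["4130", "4140"], "finish": ["none", "oxide"]},
    recommend=toy_recommend,
)
```

Here only the material answer is worth chasing. The sketch varies one answer at
a time, so it would miss a flip that needs two answers together.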

---

## Step 3 — Fold in answers, and handle silence

**An answer is new source material.** It re-enters extraction, carrying its own
source reference, and the recommendation re-scores on the fuller picture. The
answer revises the existing inquiry; it never opens a new one.

**Where an answer flips the recommendation, say so plainly and say why.** A
recommendation that silently reverses between two readings is worse than either
version alone, because the estimator can no longer trust what they read first
or what they read now.
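
A minimal sketch of folding in an already-extracted answer, assuming the inquiry
keeps a source reference per field. `Inquiry`, `fold_in_answer`, the identifier
and the scoring rule are hypothetical.

```python
from dataclasses import dataclass, field


@dataclass
class Inquiry:
    """Hypothetical shape of an open inquiry."""

    inquiry_id: str
    recommendation: str
    fields: dict = field(default_factory=dict)
    sources: dict = field(default_factory=dict)


def fold_in_answer(inquiry, name, value, source, recommend):
    """Revise the inquiry in place; return a notice only if the result flips."""
    previous = inquiry.recommendation
    inquiry.fields[name] = value
    inquiry.sources[name] = source  # the answer carries its own reference
    inquiry.recommendation = recommend(inquiry.fields)
    if inquiry.recommendation == previous:
        return None
    return (
        f"Changed from {previous} to {inquiry.recommendation}: "
        f"{name} is {value} per {source}."
    )


inquiry = Inquiry("INQ-EXAMPLE", recommendation="bid")
notice = fold_in_answer(
    inquiry,
    "material",
    "4140",
    "customer reply",
    # Hypothetical stand-in for the real scoring step.
    lambda f: "no_bid" if f.get("material") == "4140" else "bid",
)
```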

**Where no answer comes**, after the configured interval the inquiry surfaces as
**stale**, carrying its provisional recommendation and its still-open questions.

**Stale is a visibility change, never a status change.** The skill does not
cancel, decline, close or no-bid an inquiry because a customer went quiet. The
inquiry stays open and the decision stays the estimator's: they quote it with
exclusions, or they drop it deliberately. Both are decisions; aging out
silently is not, and it is the single most common way an RFQ joins the unbid
book.
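
One way to keep that separation is to compute staleness on read instead of
storing it, so no code path writes it into the status. A sketch, assuming the
interval runs from the day the questions went out; `is_stale`, the record's keys
and the 5-day interval are hypothetical.

```python
from datetime import date, timedelta


def is_stale(inquiry, today, interval):
    """Derive the stale flag. Reads the inquiry and never modifies it."""
    waited = today - inquiry["questions_sent_on"]
    return bool(inquiry["open_questions"]) and waited >= interval


# Hypothetical record and interval; the real interval comes from configuration.
quiet = {
    "status": "open",
    "recommendation": "bid",
    "open_questions": ["material"],
    "questions_sent_on": date(2025, 3, 3),
}
stale = is_stale(quiet, today=date(2025, 3, 10), interval=timedelta(days=5))
```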

---

## Step 4 — Recommend, never decide

The output is `bid` or `no_bid`, with reasoning that an estimator can read and
disagree with.

**The skill never asserts a no-bid as a decision.** It does not know about the
relationship with this customer, the strategic reason to take a marginal job, or
the conversation somebody had at a trade show last month. It knows what is in
the data, and the data is not all of it.

Constraint violations stay on their own list. A `bid` can still carry them.
That is a bid with reasoning, not a third recommendation.
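
A sketch of an output shape that holds to this. Only the values `bid` and
`no_bid` come from this document; `Recommendation` and its field names are
hypothetical.

```python
from dataclasses import dataclass


@dataclass(frozen=True)
class Recommendation:
    """Hypothetical output shape: two values, violations on their own list."""

    value: str
    reasoning: str
    violations: tuple = ()

    def __post_init__(self):
        # Reject any third value, such as "bid_with_exceptions".
        if self.value not in ("bid", "no_bid"):
            raise ValueError(f"not a recommendation: {self.value!r}")


result = Recommendation(
    value="bid",
    reasoning="Within profile except one tolerance with a possible deviation.",
    violations=("4x mounting holes: 0.0005 in vs demonstrated 0.002 in",),
)
```

The shape has no status field, so producing a `no_bid` cannot close anything.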

---

## Two degradations that must be stated, not silent

**No capability profile** → the recommendation is **constraint-free and must say
so.** It cannot have checked manufacturability against a profile it did not
have, and an unqualified "bid" that never ran the check reads exactly like one
that passed it.

**No cost history** → the recommendation scores on **capability and dates
alone, and must say so.** Without closed work orders there is no comparable, and
without a comparable the commercial half of the judgment is missing.

Per `../../../shared/absent-is-not-zero.md`, a recommendation that does not name
what it could not check is the failure this rule exists to prevent: it looks
exactly as confident as a recommendation that checked everything.
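
A minimal sketch of stating both degradations, assuming a missing profile is
`None` and missing cost history is `None` or an empty list. `degradation_notes`
and the wording of the notes are hypothetical.

```python
def degradation_notes(profile, closed_work_orders):
    """List what the recommendation could not check, for display beside it."""
    notes = []
    if profile is None:  # assumption: None means no profile was captured
        notes.append("Constraint-free: no capability profile to check against.")
    if not closed_work_orders:  # None or empty: there is no comparable
        notes.append("No cost history: no closed work orders to compare.")
    return notes


missing_cost = degradation_notes({"materials": ["6061-T6"]}, [])
missing_both = degradation_notes(None, None)
```

An empty list is then the only form that means both inputs were available.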
