# Missing and ambiguous

These are two states that get collapsed into "incomplete" everywhere else.
Keeping them apart is most of the value of a structured intake.

---

## Missing is not ambiguous

**A field that was never stated is a different problem from one stated
contradictorily in two places.**

| | Missing | Ambiguous |
|---|---|---|
| What happened | Nobody said | Two sources disagree |
| What it needs | A question to the customer | A decision, usually by the estimator |
| Who resolves it | Them | Us, sometimes after asking |
| How long it takes | A reply | Often minutes |

Collapsing them into one list means the estimator has to re-sort it before they
can do anything, which is the work you were trying to remove.
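
A minimal sketch of the sort, assuming each place a field was stated has been
captured as a value and a source. `Sighting` and `classify` are hypothetical
names, not part of the intake contract.

```python
from dataclasses import dataclass


@dataclass(frozen=True)
class Sighting:
    """One place a field was stated. Hypothetical shape, for illustration."""

    value: str
    source: str


def classify(sightings: list[Sighting]) -> str:
    """Say which register, if any, a field belongs in."""
    # Assumption: values are already normalized, so exact comparison is enough.
    distinct = {s.value for s in sightings}
    if not distinct:
        return "missing"  # nobody said: a question to the customer
    if len(distinct) > 1:
        return "ambiguous"  # sources disagree: a decision, usually ours
    return "stated"  # one value, however many times it appears


print(classify([]))  # missing
print(classify([Sighting("3 November", "page 1"),
                Sighting("week of 10 November", "page 2")]))  # ambiguous
```

The same value stated twice is not ambiguous, which is why the sketch counts
distinct values rather than sources.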

### The missing register

Per entry: the line, the field, **why it matters**, and **where it should have
come from.**

Those last two are what make it actionable. "Packaging not stated" is a
complaint. *"Packaging not stated — anodized parts ship with interleaving and
that is unpriced if we do not know; it should have been on the customer's terms
page"* is a question that answers itself half the time.
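
One way to hold that shape, as a sketch: the entry refuses to exist without the
two parts that make it actionable. `MissingEntry` is a name for illustration;
its attribute names are the intake form's missing-register fields.

```python
from dataclasses import dataclass


@dataclass(frozen=True)
class MissingEntry:
    """One missing-register row."""

    line_no: int
    field: str
    why_it_matters: str
    should_have_come_from: str  # where it should have come from

    def __post_init__(self) -> None:
        # Without these two, the row is a complaint rather than a question.
        for name in ("why_it_matters", "should_have_come_from"):
            if not getattr(self, name).strip():
                raise ValueError(f"{self.field}: {name} is required")


packaging = MissingEntry(
    line_no=1,
    field="packaging",
    why_it_matters="anodized parts ship with interleaving, unpriced if unknown",
    should_have_come_from="customer's terms page",
)
```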

### The ambiguous register

Per entry: the line, the field, **every value found with its source**, and why
the difference matters.

> *Required delivery: 3 November on page 1, "week of 10 November" on page 2. A
> week decides whether current shop load can absorb it.*

**Never silently pick one.** Not the later one, not the stricter one, not the
one in the more official-looking document. The estimator picks, and downstream
`quote-build` quotes against one value while naming the other explicitly.
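
A sketch of how that rule might be enforced: the entry keeps every value with
its source, and resolving it needs an explicit choice with no default.
`AmbiguousEntry`, `resolve` and the output keys are hypothetical, not the actual
`quote-build` interface.

```python
from dataclasses import dataclass


@dataclass(frozen=True)
class AmbiguousEntry:
    """One ambiguous-register row."""

    line_no: int
    field: str
    values_found: tuple[dict[str, str], ...]  # every value with its source_ref
    why_it_matters: str


def resolve(entry: AmbiguousEntry, estimator_choice: str) -> dict:
    """Record the estimator's pick and keep the other values named."""
    if estimator_choice not in [v["value"] for v in entry.values_found]:
        raise ValueError("the choice must be one of the values found")
    return {
        "quote_against": estimator_choice,
        # The values not chosen travel with the quote, sources included.
        "also_stated": [
            v for v in entry.values_found if v["value"] != estimator_choice
        ],
    }


delivery = AmbiguousEntry(
    line_no=1,
    field="required_delivery",
    values_found=(
        {"value": "3 November", "source_ref": "page 1"},
        {"value": "week of 10 November", "source_ref": "page 2"},
    ),
    why_it_matters="a week decides whether current shop load can absorb it",
)
decision = resolve(delivery, "3 November")  # the pick comes from the estimator
```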

---

## Quantities are a structure

**Never average a range or a set of price breaks.**

Setup cost amortizes across quantity, which is the entire reason unit price
drops with volume and the reason quantity breaks exist at all. Averaging 100,
500 and 1,000 into 533 destroys the thing `quote-build` is for.
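
A small worked example shows the damage. It assumes the simplest cost model
(setup spread over the quantity, plus a flat run cost per part), and both cost
figures are made up for illustration.

```python
SETUP_COST = 600.00  # assumption: made-up one-time setup cost
RUN_COST = 2.00  # assumption: made-up run cost per part


def unit_cost(quantity: int) -> float:
    """Setup amortized across the quantity, plus the per-part run cost."""
    return SETUP_COST / quantity + RUN_COST


breaks = [100, 500, 1000]
for quantity in breaks:
    print(quantity, f"{unit_cost(quantity):.2f}")
# 100 8.00
# 500 3.20
# 1000 2.60

# The averaged quantity is one the customer never asked for.
averaged = sum(breaks) // len(breaks)
print(averaged, f"{unit_cost(averaged):.2f}")
# 533 3.13
```

Under these figures, the averaged number sits well below cost at 100 pieces and
above it at 1,000, so it is right for none of the three breaks.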

Capture each break as its own entry with its unit of measure. Where the customer
gives a range ("500 to 2,000 depending on the program"), capture the endpoints
and note that it is a range rather than a set of breaks, because the two ask for
different quotes.
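
A minimal sketch of the two shapes, kept as separate types so a range cannot be
mistaken for a pair of breaks. `QuantityBreak`, `QuantityRange` and the unit
`ea` are assumptions for illustration.

```python
from dataclasses import dataclass


@dataclass(frozen=True)
class QuantityBreak:
    """One quantity the customer wants priced. Hypothetical name."""

    quantity: int
    unit: str


@dataclass(frozen=True)
class QuantityRange:
    """Endpoints only: the order lands somewhere between. Hypothetical name."""

    low: int
    high: int
    unit: str
    customer_wording: str  # kept verbatim, so the range stays recognizable


# Three breaks are three entries, each with its unit ("ea" is an assumption).
breaks = [QuantityBreak(q, "ea") for q in (100, 500, 1000)]

# A range is one entry with two endpoints, never a midpoint.
volume = QuantityRange(500, 2000, "ea", "500 to 2,000 depending on the program")
```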

---

## Drawings are read, never inferred from

Where a drawing is an image with no dimensional text, extract what is visible
and mark the line for human review.

**Never infer a tolerance.** Not from the feature type, not from what is
typical, not from the other dimensions on the print. A `specs` entry with no
source reference is rejected by the contract, and downstream `quote-build`
blocks on it, because an unsourced tolerance is an inference, and inferences get
priced and then contractually committed to.
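
A sketch of what that check amounts to, not the contract's own validator. The
keys `characteristic`, `tolerance` and `source_ref` are the intake form's; the
function name and the sample values are for illustration.

```python
def unsourced(specs: list[dict]) -> list[str]:
    """Name the characteristics whose spec entry has no source reference."""
    # Absent, None and blank all fail.
    return [
        s["characteristic"] for s in specs if not (s.get("source_ref") or "").strip()
    ]


# Made-up entries: one read off the print, one with nothing behind it.
specs = [
    {"characteristic": "bore", "tolerance": "±0.001 in", "source_ref": "sheet 1 callout"},
    {"characteristic": "slot width", "tolerance": "±0.002 in"},
]

blocked = unsourced(specs)
print(blocked)  # ['slot width']
```

The check never looks at whether the tolerance is plausible. A plausible value
with no source fails the same way an implausible one does.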

**A stated general tolerance is not an inference.** "Unspecified tolerances
±0.005 in" is printed on the drawing; applying it to a feature with no callout
is reading the drawing, recorded as `reading_basis: general_note` with the note
cited beside the feature. What is never recorded is a tolerance taken from the
feature type or from what is typical when the drawing states none.
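
The reading order can be sketched as below. The `reading_basis` values
`printed_callout` and `general_note` and the returned keys come from the intake
form contract; the function name and the bore value are for illustration.

```python
from typing import Optional


def read_tolerance(
    feature: str,
    callouts: dict[str, tuple[str, str]],
    general_note: Optional[tuple[str, str]],
) -> Optional[dict]:
    """Return what the drawing states for a feature, or None if it is silent."""
    if feature in callouts:
        tolerance, source = callouts[feature]
        basis = "printed_callout"
    elif general_note is not None:
        tolerance, note_ref = general_note
        source = f"{feature}; {note_ref}"  # cites the note as well as the feature
        basis = "general_note"  # printed on the drawing, so still a reading
    else:
        return None  # no fallback to a typical value
    return {"characteristic": feature, "tolerance": tolerance,
            "reading_basis": basis, "source_ref": source}


callouts = {"bore": ("±0.001 in", "sheet 1 callout")}  # made-up callout
note = ("±0.005 in", "Unspecified tolerances ±0.005 in")

from_note = read_tolerance("slot width", callouts, note)
silent = read_tolerance("slot width", callouts, None)
```

There is deliberately no fallback to a typical value: when the drawing is silent,
the result is empty and the gap stays visible.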

**The revision is a drawing fact, and so is a pending change.** If neither the
drawing nor the RFQ states a revision, that is a missing-register row:
*"Drawing revision: the quote must state which revision it is priced to; should
have come from the title block."* A customer remark that a change is coming
(*"engineering mentioned a possible change to the port thread"*) is a
missing-register row too, recorded as a risk to the revision being quoted, with
their words as the source. Both go into the questions.
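
A minimal sketch of both rows, assuming the revision has been looked for on the
drawing and in the RFQ. `revision_rows` is a name for illustration, the row keys
are the intake form's missing-register fields, and
the case where the two revisions disagree is left out because it belongs in the
ambiguous register.

```python
from typing import Optional


def revision_rows(
    line_no: int,
    drawing_rev: Optional[str],
    rfq_rev: Optional[str],
    change_remarks: list[str],
) -> list[dict]:
    """Build missing-register rows about the revision."""
    rows = []
    if not drawing_rev and not rfq_rev:
        rows.append({
            "line_no": line_no,
            "field": "drawing revision",
            "why_it_matters": "the quote must state which revision it is priced to",
            "should_have_come_from": "title block",
        })
    # A pending change is a row even when the revision itself is stated.
    for remark in change_remarks:
        rows.append({
            "line_no": line_no,
            "field": "pending change",
            "why_it_matters": "risk to the revision being quoted",
            # the customer's words, verbatim, as the source
            "should_have_come_from": f'customer remark: "{remark}"',
        })
    return rows


remark = "engineering mentioned a possible change to the port thread"
rows = revision_rows(1, None, None, [remark])
print([row["field"] for row in rows])  # ['drawing revision', 'pending change']
```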

---

## The open questions are an email, not a checklist

Draft them as **text the estimator can actually send**, in the order a
person would ask them, with enough context that the customer can answer without
opening the file again.

A bulleted list of field names is a to-do list for the estimator. A short, clear
note is the thing that gets the answer back today. Getting the answer back today
is the metric this chain ships against.
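
As a rough sketch of the shape, each question carries its context first and its
ask second, in the order given. `draft_email`, the contact name and the wording
are assumptions; a real draft would be written for the customer in hand.

```python
def draft_email(contact: str, questions: list[tuple[str, str]]) -> str:
    """Join (context, ask) pairs into a short note. Hypothetical helper."""
    paragraphs = [
        f"Hi {contact},",
        "Before we finish your quote, we need a few answers from you.",
    ]
    # Context first, so the customer can reply without reopening the file.
    paragraphs += [f"{context} {ask}" for context, ask in questions]
    paragraphs.append("A short reply to this note is enough.")
    return "\n\n".join(paragraphs)


email = draft_email("Dana", [  # "Dana" is a made-up contact
    ("We did not find a revision on the drawing or in the RFQ.",
     "Which revision should we price to?"),
    ("You mentioned a possible change to the port thread.",
     "Should we quote the drawing as it stands?"),
    ("Anodized parts ship with interleaving, and packaging is not stated.",
     "What packaging do you need?"),
])
print(email)
```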
