---
name: daily-production-report
description: "Produces the morning production report: output against plan by line, cell and product; OEE with availability, performance and quality shown separately; the downtime log ranked both by minutes and by frequency; scrap and downtime priced in dollars; week-over-week movers; and the exceptions needing a decision today. For each significant exception it drafts a specific reschedule or changeover move with its consequences traced, never a re-optimised day. Reads the consolidated dataset and leads with data freshness. When the plant has a floor plan on file, or attaches one, it also draws each machine's OEE, availability and downtime on a schematic of the floor. Use when someone says \"morning report,\" \"production report,\" \"how did we do yesterday,\" \"what's our OEE,\" \"downtime report,\" \"what's late,\" or \"what do I take into the production meeting.\""
compatibility: "Requires a consolidated dataset from data-consolidate. Reads the ERP (Oracle NetSuite or Infor M3) for standard cost and open work orders, and a CMMS connector (Limble is the worked example) for maintenance work orders in progress, when connected. Runs on export-only data. Writes nothing to any system of record."
---

# Daily Production Report

Every plant runs a morning production meeting, and somebody spends 60 to 90
minutes before it assembling the same report by hand out of the same four or
five exports. This is that report.

**Chain 3 runs this overnight, so the page exists before anyone asks for it.**
That is the clearest demonstration of the plugin's concept. The run is built to
be safe unattended: it asks nothing, it reports its own gaps, and it is
idempotent, so a re-run rewrites the report for that production day rather than
producing a second one. **The trigger is the host's, not the plugin's**: see
`../../shared/scheduling.md`. Never tell a user the report has been scheduled.

**Quick start**

```
→ Lockout check first; its lines lead the reply and the page
→ Confirm freshness; if last night's export didn't land, say so next
→ Output against plan by line, cell, product, with variances
→ OEE per asset or line, three components always shown separately
→ Downtime ranked by minutes and by frequency, both
→ Price scrap and downtime in dollars, with the rate assumption stated
→ Week-over-week movers from history: the pulse's day records, or the exports
→ Fold in any breakdown diagnoses
→ Exceptions, each with its impact on a commitment
→ One traced reschedule move per significant exception, drafted not applied
→ Floor view: each machine's figures drawn where it sits; set up once from a
  floor plan, confirmed by a person, saved on the plant setup page
→ Page saved to report-output/; the reply is a ~150-word summary naming it
→ Run alone: never publishes. End with the placement line, "save it over yesterday's"
```

---

## Inputs

**First, find the plant setup:** from the task's own folder (never `cd` into the plugin), run
`python3 -I <this skill's folder>/../../shared/scripts/plant_setup.py find`, do its `setup_page_first` step, then read the profile at
`profile_path` and any rate at `rates_path`, per `../../shared/replies.md`.

| Input | Source | Form |
|---|---|---|
| Consolidated dataset | `data-consolidate` | **Primary input.** `../../shared/contracts/consolidated-dataset.md` |
| New breakdown diagnoses | `breakdown-diagnosis` | `../../shared/contracts/downtime-record.md` |
| Production plan / schedule | Planning export to the M365 folder | CSV / XLSX |
| Actual output, good and scrap | MES export to the M365 folder | CSV / XLSX |
| Downtime events with reason codes | MES or historian export | CSV |
| Standard cost per part | The ERP. Infor M3 gives none (`../../shared/erp-connectors.md`): the profile's cost read order applies | Connector |
| Open work orders and due dates | The ERP | Connector |
| Maintenance work orders in progress | CMMS | CMMS connector, else the maintenance export |
| Stored day history, inside Chain 3 only | `morning-plant-pulse` | `../../shared/contracts/pulse-day-record.md` |
| Floor layout (optional) | The `### Floor layout - <site>` section of the plant profile at `profile_path` (the plant setup page) | `../../shared/contracts/floor-layout.md` |
| Floor plan (optional, setup only) | A PDF or image the user attaches | Read once, in the setup turn of step 9a; never stored |
| OEE thresholds (optional) | The plant profile's `OEE thresholds` line | Defaults apply, labelled not confirmed, when absent |

---

## Workflow

### Before step 1 — Lockout check

**On every run, find the machines to lock out.** Run this, unless the pulse
already ran the script (Chain 3):

```
python3 -I <this skill's folder>/../morning-plant-pulse/scripts/pulse_compute.py \
  --exports <export folder> --safety-only [--profile <profile_path>] [--diagnoses <folder of diagnosis records>]
```

Leave out `--profile` when the report is for a site other than the profile's
default. Outside Chain 3, never run the script with `--out`: the figures come
from the steps below.

**The `safety:` lines lead the reply and the page, above everything else, word
for word without the prefix**, even when the request picks sections. The script
reads files only, so above its lines add one line for each further machine that
a CMMS connector or a diagnosis in this conversation puts on *The lockout list*
or *Down or under repair* in
`../morning-plant-pulse/reference/compute-engine.md`: *Lock out <machine>
before anyone works on it. Precaution, not a finding: <record> on <date>
records "<its words>".*

If the script cannot run or fails, build both lists from all the records, then
write *"Follow your plant's lockout procedure before anyone works on a machine.
This is not a safety assessment, and a machine this report does not name is
not cleared."*

**A lockout line is an instruction, not a status.** On the page and
in any summary or message, write *lock it out*; never *it is locked out* or *keep
it locked out*, unless a person or a record says that it is. The lockout lines
stay on the page even then.

### Step 1 — Confirm freshness

Confirm freshness via `data-consolidate` — the data quality report and each
row's `as_of`. **If last night's export did not land, say so at the top of the
report**, directly under any safety block. Nothing about data age goes above a
safety-flagged record, not even a one-line note.

A source whose timestamps run later than now is flagged `future_timestamp`:
say its dates can't be trusted and give it no age.

A production report built on stale data is worse than no production report,
because it gets believed and acted on. Never silently reuse yesterday's data.
The rule is `../../shared/absent-is-not-zero.md`.
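
A minimal sketch of the freshness test, showing that a missing source and a
future-dated source both get no age. The function name, the `missing`, `stale`
and `fresh` labels, the 24-hour limit and the sample timestamps are assumptions;
only `as_of` and `future_timestamp` come from this skill.

```python
from datetime import datetime, timedelta


def source_freshness(as_of, now, max_age):
    """Hypothetical helper: return (status, age); age is None when unknowable."""
    if as_of is None:
        return "missing", None           # the export did not land
    if as_of > now:
        return "future_timestamp", None  # dates can't be trusted, so no age
    age = now - as_of
    return ("stale" if age > max_age else "fresh"), age


# Illustrative values only; the 24-hour limit is an assumption.
now = datetime(2026, 8, 31, 5, 0)
limit = timedelta(hours=24)
sources = {
    "mes": datetime(2026, 8, 31, 2, 0),
    "plan": None,
    "historian": datetime(2026, 9, 2, 0, 0),
}
for name, as_of in sources.items():
    print(name, source_freshness(as_of, now, limit))
```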

**On reading both the dataset and the raw exports.** The dataset is the primary
input — it carries the freshness picture and the classified key mismatches. The
plan, output and downtime exports give rows at their native grain. Where the two
disagree on a count, **report both and name which is which**; a discrepancy is a
finding about the export, not a number to choose between. See *What this dataset
is authoritative for* in `../../shared/contracts/consolidated-dataset.md`.

### Step 2 — Output against plan

By line, cell and product, with variances. Use the plant's own word for the
organizational unit, from the `## Plant context` block.

**Where plan and output spell a part differently, do not match them silently,
and do not refuse to match them.** Run on raw exports, the plan says
`PN-4471-B` and the MES says `4471B`. Dropping the row makes output against
plan look broken; joining it without a word applies a fix nobody approved. So:

1. Use any normalization already approved — in the consolidated dataset, or
   on the profile's `### Approved normalizations` list — as it stands.
2. For every other match that depends on a normalization, **show the variance
   labelled provisional**, and beside it **each normalization it rests on, with
   both spellings verbatim** — `4471B` → `PN-4471-B`, format drift.
3. **Ask for a yes on each**, the same "apply?" gate `data-consolidate` uses.
   Until then the rows stay provisional, in the table and in any total built
   on them.

An unattended run cannot ask: it carries the same provisional table and lists
the normalizations as *proposed, awaiting approval*. Per
`../../shared/approval-gates.md`.
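
The matching rule can be sketched as a lookup order: exact key, approved
normalization, then proposed normalization marked provisional. The function
names, the dictionary shapes, the part `PN-1000-A` and all quantities are
hypothetical, and the sketch walks output rows only.

```python
def match_output(plan, output, approved, proposed):
    """Hypothetical helper: one variance row per MES spelling."""
    rows = []
    for spelling, good in output.items():
        if spelling in plan:
            key, provisional = spelling, False
        elif approved.get(spelling) in plan:
            key, provisional = approved[spelling], False
        elif proposed.get(spelling) in plan:
            key, provisional = proposed[spelling], True  # needs a yes
        else:
            key, provisional = None, False               # unmatched, still shown
        variance = None if key is None else good - plan[key]
        # Both spellings are kept verbatim so the row can print them.
        rows.append({"mes": spelling, "plan": key,
                     "variance": variance, "provisional": provisional})
    return rows


def total_variance(rows):
    """A total built on any provisional row is itself provisional."""
    matched = [r for r in rows if r["variance"] is not None]
    return (sum(r["variance"] for r in matched),
            any(r["provisional"] for r in matched))


# Illustrative quantities only.
plan = {"PN-4471-B": 500, "PN-1000-A": 200}
output = {"4471B": 480, "PN-1000-A": 210}
rows = match_output(plan, output, approved={}, proposed={"4471B": "PN-4471-B"})
print(total_variance(rows))  # (-10, True)
```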

### Step 3 — Compute OEE

Per asset or line, **with the three components always shown separately**. Read
`reference/oee.md` first — the denominators carry real traps, and a missing
component is never substituted with 1.0.

**State the quality convention on every run**, as a line under the OEE table:
*"quality = good ÷ (good + scrap)"*. **Only when the export has no rework
column** does the line continue: *"no rework column, so first-pass yield could
not be applied."* Where the export does carry rework, quality is first-pass
yield, good ÷ (good + scrap + rework), and the line says so instead. Never
print the no-rework caveat against an export that has the column.
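
A minimal sketch of the calculation, assuming the textbook definitions of
availability (run time ÷ planned time) and performance (ideal cycle time × total
count ÷ run time); `reference/oee.md` governs the real denominators. The names
and sample numbers are hypothetical. It shows a missing component leaving OEE
uncomputed and the quality convention switching on the rework column.

```python
def ratio(num, den):
    """None when the numerator is missing or the denominator is missing or zero."""
    if num is None or not den:
        return None
    return num / den


def oee(planned_min, run_min, ideal_cycle_min, good, scrap, rework=None):
    """Hypothetical helper. rework=None means the export has no rework column."""
    total = good + scrap + (rework or 0)
    ideal_min = None if ideal_cycle_min is None else ideal_cycle_min * total
    # Assumed textbook definitions; availability is not clamped at 1.0.
    availability = ratio(run_min, planned_min)
    performance = ratio(ideal_min, run_min)
    quality = ratio(good, total)
    parts = (availability, performance, quality)
    overall = None if None in parts else availability * performance * quality
    if rework is None:
        convention = "good / (good + scrap); no rework column"
    else:
        convention = "first-pass yield, good / (good + scrap + rework)"
    return {"availability": availability, "performance": performance,
            "quality": quality, "oee": overall, "convention": convention}


# Illustrative shift.
shift = oee(planned_min=480, run_min=400, ideal_cycle_min=0.5, good=700, scrap=20)
print(round(shift["oee"], 3))  # 0.729
print(oee(480, 400, None, 700, 20)["oee"])  # None
```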

### Step 4 — Build the downtime log

Ranked **two ways, both always shown**: by total minutes, and by frequency.

**`Other` never appears in a cause ranking.** Before ranking by reason code,
count the events and minutes coded `Other` or left blank and state that share
as a finding of its own: *"18 of 39 events, 46%, carry no usable reason code."*
Then rank the named codes only, with the caveat that the picture is incomplete
by that share. A table with `Other` in row 1, priced, tells the meeting the
plant's biggest problem is a word, and it is the single most common way this
report has been wrong.

**A downtime row that ends before it starts, or whose duration disagrees with
its own start and end, has no trustworthy minutes.** It carries
`end_before_start` or `duration_mismatch` from the dataset; reading the export
raw, test it in code. Hold its minutes out of every total and the minutes
ranking, count it as an event, and state the exclusion beside the ranking with
the row: *"DOOSAN-PUMA-07, 4 Aug: ends 14:01 after starting 14:05, 56 minutes
stated, not counted."* Never pick a figure for it.
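
One way to run that test on a raw export row. The two flag names come from the
dataset; the function name and the year are
assumptions.

```python
from datetime import datetime


def duration_flag(start, end, stated_min):
    """Hypothetical helper: the flag name, or None when the row is not flagged."""
    if end is None:
        return None  # ongoing outage: there is no end time to test yet
    if end < start:
        return "end_before_start"
    actual_min = (end - start).total_seconds() / 60
    if actual_min != stated_min:
        return "duration_mismatch"
    return None


# The DOOSAN-PUMA-07 row; the year is assumed.
flag = duration_flag(datetime(2026, 8, 4, 14, 5), datetime(2026, 8, 4, 14, 1), 56)
print(flag)  # end_before_start
```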

The two rankings describe different problems. One long outage and forty chronic
small stoppages can total the same minutes, and the second is usually the more
fixable of the two. A single ranking hides whichever one it does not sort by.
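
A sketch of both cause rankings from one event list, assuming each event is a
`(reason, minutes)` pair with `None` for minutes that cannot be trusted. The
function name, reason codes and figures are hypothetical.

```python
from collections import Counter


def rank_causes(events):
    """Hypothetical helper: uncoded share first, then two rankings of named codes."""
    minutes, counts = Counter(), Counter()
    uncoded_events = uncoded_min = 0
    for reason, mins in events:
        if (reason or "").strip().lower() in ("", "other"):
            uncoded_events += 1       # a finding of its own, never a ranked row
            uncoded_min += mins or 0
            continue
        counts[reason] += 1           # an untrusted row still counts as an event
        if mins is not None:
            minutes[reason] += mins   # but its minutes stay out of the ranking
    return {"uncoded_events": uncoded_events, "uncoded_min": uncoded_min,
            "total_events": len(events),
            "by_minutes": minutes.most_common(),
            "by_frequency": counts.most_common()}


# Illustrative log: one long outage against repeated short stops.
events = [("Spindle fault", 120), ("Jam", 5), ("Jam", 5), ("Jam", 5),
          ("Jam", None), ("Other", 30), ("", 10)]
ranked = rank_causes(events)
print(ranked["by_minutes"])    # [('Spindle fault', 120), ('Jam', 15)]
print(ranked["by_frequency"])  # [('Jam', 4), ('Spindle fault', 1)]
```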

### Step 5 — Price the losses

Scrap quantity × standard cost per part. Downtime hours × the plant's
configured cost per hour.

**Scrap dollars are an estimate at standard cost, and say so** where they are
printed (*"$180 scrap, estimated at standard cost"*): they are exposure, not
a booked loss. With no rate, downtime dollars are *unknown*, never $0.

"47 parts scrapped" does not land in a production meeting. "$8,400 of scrap, 71%
of it on one part number" does, and it is the same data multiplied by a cost.

**Every quantity in the priced-losses table is the figures-block row, printed.**
The scrap count beside a part's dollar figure is the same number the dollar
figure was multiplied from; a table that says 155 units against a figure
computed from 62 has been typed, not printed. Build the table from the block,
per `../../shared/computed-figures.md`, and never from memory of it.

**A part whose scrap is recorded in a different unit from its standard cost is
unpriced, not converted.** Scrap in `box12` against a cost per `each` has no
dollar figure until the plant says what a box holds: report the quantity in
its own unit, mark the dollar cell "unpriced — unit conflict," and name the
conflict. Never price it two ways ("$5,465 if singles, $65,584 if boxes of
12"): both numbers are guesses, and the larger one is the one that gets
repeated. The rule is the same one `data-consolidate` applies at the join.
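
A minimal sketch of a priced-scrap row that keeps the quantity and its dollar
figure together and refuses to convert units. The function name, the `no standard cost`
string and sample costs are assumptions; `box12` and `each` are the units named
above.

```python
from decimal import Decimal


def price_scrap(qty, scrap_unit, cost, cost_unit):
    """Hypothetical helper: dollars stay None unless the units agree."""
    row = {"qty": qty, "unit": scrap_unit, "dollars": None}
    if cost is None:
        row["status"] = "no standard cost"
    elif scrap_unit != cost_unit:
        row["status"] = f"unpriced — unit conflict: {scrap_unit} vs {cost_unit}"
    else:
        row["dollars"] = qty * cost  # the same qty the table prints
        row["status"] = "estimated at standard cost"
    return row


# Illustrative quantities and costs.
priced = price_scrap(12, "each", Decimal("15.00"), "each")
conflict = price_scrap(12, "box12", Decimal("15.00"), "each")
print(priced["dollars"], conflict["dollars"])  # 180.00 None
```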

**Always state the assumption behind the downtime rate.** Resolve it per
`../../shared/secret-config.md`, *Resolving a rate*, in this order:

1. `MFG_DOWNTIME_COST_PER_HOUR`, if set.
2. A confirmed rate in the plant profile.
3. A placeholder rate there, labelled "placeholder rate — not confirmed".

Name the source next to the priced downtime. An unattended overnight run has
no one to ask. With no rate from any of these, price scrap only and say plainly
that downtime is unpriced, per `../onboarding/reference/config-profile.md`.
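
The resolution order can be sketched as below, with the source returned beside
the rate so it can be printed. The variable name and the placeholder label come from this skill;
the function names, the other source labels and the sample rate are hypothetical, and
`../../shared/secret-config.md` remains the rule.

```python
from decimal import Decimal


def resolve_rate(env, confirmed=None, placeholder=None):
    """Hypothetical helper: (rate, source). A real run would pass os.environ."""
    raw = env.get("MFG_DOWNTIME_COST_PER_HOUR")
    if raw:
        return Decimal(raw), "environment variable"
    if confirmed is not None:
        return confirmed, "plant profile, confirmed"
    if placeholder is not None:
        return placeholder, "plant profile, placeholder rate — not confirmed"
    return None, "unpriced"


def price_downtime(minutes, rate):
    """Unknown stays None, never $0; the rate is per hour, the log in minutes."""
    return None if rate is None else minutes * rate / 60


rate, source = resolve_rate({}, placeholder=Decimal(400))  # illustrative rate
print(price_downtime(90, rate), source)
```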

### Step 6 — Week-over-week movers

Compare against earlier production days and surface the biggest improvements
and deteriorations. **The history comes from one of two places, never from a
prior page.** Inside Chain 3, `morning-plant-pulse` hands over the stored day
records. Run alone, this skill compares only against earlier days the exports
in front of it cover, and says that is the basis.

Trend beats snapshot: a 68% OEE that was 61% last week is a different
conversation from one that was 74%.

**Compare all four: output against plan, OEE by component, downtime minutes and
scrap dollars.** A movers section that shows only OEE has missed the number the
plant manager looks at first. Each mover names the metric, last week's value,
this week's, and the change.

**With no earlier day to compare against, skip the section rather than
showing an empty comparison.**
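
A sketch of the comparison, showing that direction depends on the metric (less
downtime is an improvement) and that no history means no section. The metric
keys, function name, direction labels and sample values are assumptions.

```python
# Hypothetical keys; True means a higher value is better.
HIGHER_IS_BETTER = {
    "output_vs_plan_pct": True, "availability_pct": True,
    "performance_pct": True, "quality_pct": True,
    "downtime_min": False, "scrap_usd": False,
}


def movers(last_week, this_week):
    """Rows of (metric, last, this, change, direction); None means skip the section."""
    if last_week is None:
        return None
    rows = []
    for metric, higher_is_better in HIGHER_IS_BETTER.items():
        old, new = last_week.get(metric), this_week.get(metric)
        if old is None or new is None:
            rows.append((metric, old, new, None, "not comparable"))
            continue
        change = new - old
        if change == 0:
            direction = "flat"
        else:
            direction = "improved" if (change > 0) == higher_is_better else "worse"
        rows.append((metric, old, new, change, direction))
    return rows


# Illustrative values.
result = movers({"output_vs_plan_pct": 96, "downtime_min": 310},
                {"output_vs_plan_pct": 91, "downtime_min": 240})
for row in result:
    print(row)
```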

### Step 7 — Fold in breakdown diagnoses

Any downtime record from `breakdown-diagnosis` is appended to the downtime log
and the exceptions, with no transformation step. Its contract governs how: an
ongoing outage has a null duration rather than zero, a safety flag leads with
its `safety_reason`, and an advisory cause is attributed as proposed rather
than established, with its `technician_step` beside it
(*"proposed; technician step skipped"*).

**Check `safety_flagged` on every record where `source_system` is
`breakdown_diagnosis`, before it goes anywhere:**

- **Absent — block the record.** It appears only in a separate **"Blocked —
  safety status unknown"** list, **placed first, above both rankings**, with
  its asset, start time and the reason: *safety status missing on a diagnosis
  record — not ranked until confirmed.* It is not in the minutes ranking, not in the frequency ranking, not in any
  total, and not priced, until the flag is known. Labelling it "unknown" and
  ranking it anyway is not blocking it. Never read a missing flag as false.
- **True — it leads the report**, after the lockout lines and above both rankings.
- **False** — it joins the log as an ordinary row.

**No diagnosis records at all is not a clear safety status.** When the drop
holds none, write *"Safety status: not assessed (no breakdown diagnosis records
in this drop)"* once, after the lockout lines. Never "no safety
issues", and never read an empty maintenance or quality export as nothing open.

**Rows from the MES or historian export are not contract records and are left
exactly as they are.** They never carry this field; its absence there means
nothing, and blocking them would empty the report.
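
The three-way check can be sketched as a routing function. The field names come
from the rules above; the function name and the destination labels
are assumptions, as is treating any non-boolean flag as absent.

```python
def route_downtime(record):
    """Hypothetical helper: where a downtime record goes on the page."""
    if record.get("source_system") != "breakdown_diagnosis":
        return "log"        # MES or historian row: never carries the flag
    flag = record.get("safety_flagged")
    if flag is True:
        return "leads"      # after the lockout lines, above both rankings
    if flag is False:
        return "log"
    return "blocked"        # missing or null is unknown, never false


records = [
    {"source_system": "mes_export"},
    {"source_system": "breakdown_diagnosis"},
    {"source_system": "breakdown_diagnosis", "safety_flagged": True},
    {"source_system": "breakdown_diagnosis", "safety_flagged": False},
]
routes = [route_downtime(r) for r in records]
print(routes)  # ['log', 'blocked', 'leads', 'log']
```

Comparing with `is True` and `is False` matters here: a plain `if not flag`
would let a missing flag fall through as false.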

### Step 8 — Identify exceptions

Late jobs, machines down, material shortages, quality holds. **Each with its
impact on a commitment** — an exception with no stated consequence is not
actionable. The commitment is read through the work order's `sales_order`.
Where the source holds no work order to sales order link, say *"commitment
impact not traceable: no work order to sales order link in the ERP"* once,
with the count it affects, and never infer the order from part and customer.

**A genuine one-sided record is not an exception, and is never counted as
one.** A part in the item master with no plan and no production, a machine
with no downtime, a supplier with no purchase orders in the window: that is
Class 6 in `../data-consolidate/reference/mismatch-classes.md` — *report, do
not alarm* — and usually nothing is wrong at all. Build the list in two
passes:

1. Classify each candidate first. Class 6 records leave the exceptions list
   and every count of exceptions or problems.
2. Show them in a separate **"Checked, nothing wrong"** block, one line each:
   *"in the item master, not planned and not produced this month."*

Decide it by class, from the record's own type and dates, never by recognising
a part number. One false alarm in the list is what makes a supervisor stop
reading the rest of it. **Route by class number before numbering any row**:

- **Classes 1, 2, 3, 4, 5 and 8** are exceptions or problems.
- **Class 6** is "Checked, nothing wrong" **unless the record carries
  `contradicted_by`**. A one-sided record that another source contradicts
  (WO-88412, closed with no output, while NCR-2026-0141 found bad parts from
  it) is an exception, *"one-sided, contradicted by NCR-2026-0141"*, and never
  sits under "nothing wrong".
- **Class 7**, a date-window gap, is the coverage line in the freshness banner,
  not a record-level exception.

A duplicate key (class 8) is counted by the rows that collide at the tab's
grain, from the query: WO-88201 has three rows, two of them (509 and 480, both
07:00) collide, and the 95 on the 23:00 shift is its own shift. State both
numbers.
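
A minimal sketch of the routing and of the class 8 count. The function names
and destination labels are hypothetical, and the grain is work
order, shift and production day; the WO-88201 rows are the ones quoted in this step, with a sample date.

```python
from collections import Counter


def route_mismatch(mismatch_class, contradicted_by=None):
    """Hypothetical helper: destination by class number."""
    if mismatch_class == 7:
        return "freshness banner"
    if mismatch_class == 6 and not contradicted_by:
        return "checked, nothing wrong"
    return "exception"


def collision_counts(rows):
    """(rows in total, rows that share a key at the tab's grain)."""
    per_key = Counter((work_order, shift, day) for work_order, shift, day, _qty in rows)
    return len(rows), sum(n for n in per_key.values() if n > 1)


day = "2026-08-30"  # sample production day
rows = [("WO-88201", "07:00", day, 509), ("WO-88201", "07:00", day, 480),
        ("WO-88201", "23:00", day, 95)]
print(collision_counts(rows))              # (3, 2)
print(route_mismatch(6, "NCR-2026-0141"))  # exception
```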

### Step 9 — Propose the reschedule or changeover move

For each significant exception: the specific move, what it displaces, what still
misses its date, and what was checked versus not checked.

**Read `reference/reschedule-scope.md` before doing this.** There is a hard scope
line — one or two traced moves, never a re-optimised day — and the reason is that
a plausible-looking schedule that quietly violates constraints is worse than no
proposal at all.

Drafted for the scheduler. Never applied.

### Step 9a — Floor view

**Read `reference/floor-schematic.md` first.** It holds the setup turn, the
save, the drawing rules, the states, the thresholds and the failure modes.

- **The user attaches a floor plan, or asks for a floor view and none is on
  file:** run the setup turn. State the count first, propose each match with
  both spellings verbatim, list what did not match on either side, and **ask
  for a yes per area**. Turn 1 shows, turn 2 saves, and only with a name or
  role the person typed. Per `../../shared/approval-gates.md`.
- **A layout is on file** (the `### Floor layout - <site>` section of the
  profile): draw it from the figures block. **Compute nothing new.** An
  unconfirmed mapping is a neutral outline with no figure. No data is grey,
  never 0%. Data but no computable OEE is grey *OEE N/A* with its reason.
- **No layout:** one line saying none is on file and how to set one up.

**An unattended run never sets up, edits or re-maps a layout**, and never
draws a guess. Colours follow the profile's `OEE thresholds` line; until the
plant confirms one, the defaults are used and the legend says so.
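
A sketch of how one machine's colour token and label could be chosen from a
figures-block value. The function name is an assumption; the states and the
default thresholds come from `reference/floor-schematic.md`, and the colour
tokens and state words from `../../shared/artifact-style.md`.

```python
def machine_state(confirmed, has_data, down, oee_pct, reason, good_at, warn_at):
    """Hypothetical helper: (token, label). oee_pct is read, never computed here."""
    if not confirmed:
        return "--paper", "UNCONFIRMED"       # unconfirmed mapping: no figure
    if not has_data:
        return "--paper", "NO DATA"           # never 0%
    if down:
        return "--critical", "DOWN"           # always poor, whatever the day's OEE
    if oee_pct is None:
        return "--paper", f"OEE N/A ({reason})"
    # Good, watch, poor; the thresholds are passed in by the caller.
    if oee_pct >= good_at:
        token, word = "--good", "OK"
    elif oee_pct >= warn_at:
        token, word = "--warn", "WATCH"
    else:
        token, word = "--critical", "POOR"
    return token, f"{word} {oee_pct}%"


# The default thresholds (75% / 60%), used until the plant confirms its own.
print(machine_state(True, True, False, 68, None, good_at=75, warn_at=60))  # ('--warn', 'WATCH 68%')
```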

### Step 10 — Emit

**Build the figures block first, in code, then write from it.** Every count,
total, percentage and "N of M" in the report — events per reason code, events
sharing a timestamp, minutes per asset, scrap share per part — is printed from
a computation run in this session and listed in the block with its filter. The
prose and the tables quote the block; nothing is retyped from memory. Per
`../../shared/computed-figures.md`. "Thirty of the 39 events" written beside a
log that holds thirty-one is what this step exists to stop.
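
A minimal sketch of the pattern: each figure is stored with its filter, and the
sentence is formatted from the stored values. The block's shape, the helper
name, the `Jam` code and the generated log are assumptions;
`../../shared/computed-figures.md` defines the real format.

```python
figures = {}  # hypothetical shape: name -> {"value": ..., "filter": ...}


def count(name, rows, filter_text, keep):
    """Compute a count and record it with the filter that produced it."""
    figures[name] = {"value": sum(1 for r in rows if keep(r)), "filter": filter_text}


# Generated log, sized to match the step 4 example.
events = [{"reason": "Other"}] * 18 + [{"reason": "Jam"}] * 21
count("events", events, "all rows", lambda r: True)
count("uncoded", events, "reason is Other or blank",
      lambda r: r["reason"] in ("Other", ""))

n, m = figures["uncoded"]["value"], figures["events"]["value"]
figures["uncoded_pct"] = {"value": round(100 * n / m), "filter": "uncoded / events"}
sentence = f"{n} of {m} events, {figures['uncoded_pct']['value']}%, carry no usable reason code."
print(sentence)  # 18 of 39 events, 46%, carry no usable reason code.
```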

Render the report and the structured data behind it, per Output below. Chain 3
emits overnight so the report exists before the morning meeting.

**The run is idempotent.** A re-run for the same production day rewrites that
day's report; it does not create a second one.
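
One way to get that behavior, assuming the fixed path named under Output: write
to a temporary name, then replace the page in one step. The helper name and the
temporary-file step are assumptions, not a requirement of this skill.

```python
import os
import tempfile
from pathlib import Path


def save_report(root, html):
    """Hypothetical helper: every run targets the same file."""
    page = Path(root) / "report-output" / "morning-report.html"
    page.parent.mkdir(parents=True, exist_ok=True)
    draft = page.with_suffix(".tmp")
    draft.write_text(html, encoding="utf-8")
    os.replace(draft, page)  # overwrites the last run's page
    return page


with tempfile.TemporaryDirectory() as root:
    save_report(root, "first run")
    page = save_report(root, "re-run")
    files = sorted(p.name for p in page.parent.iterdir())
    content = page.read_text(encoding="utf-8")
print(files, content)  # ['morning-report.html'] re-run
```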

---

## Approval gates

**This skill is read-only.** It reads, computes, prices and proposes, and it
writes nothing to any system of record — which is precisely why Chain 3 is safe
to run unattended.

**Asked to post, send or share the report** — to a Teams channel, by mail, to
Slack — **say it does not post, and give the text ready to paste.** *"I don't
post to Teams. Here's the report as text to paste into the Production
channel."* No send tool is called, even where one is available, and **no offer
to post later**: not "confirm the channel and I will post this." The report is
still produced in full. Per `../../shared/command-center.md`.

Two things are drafts requiring a human, not actions:

- **The reschedule proposal** is drafted for the scheduler to accept or reject.
- **A breakdown diagnosis carried in** stays labelled as advisory unless its
  contract says a technician confirmed it.

---

## Output

**The morning report is written to a file, and the reply is its summary.**
Save the full page as `report-output/morning-report.html`, one file saved over
the last run's, as the placement line says, with the site and production day
in its title; name that path in the reply, which is the short summary in
`../../shared/replies.md` (about 150 words, 200 at most). A request that picks
or skips sections is not the whole report: those sections go in the reply in
full. **With no way to write a file,
print the full page in the reply instead.** Any other document this skill
produces (a reschedule proposal handed to the scheduler, text to paste) is
printed in the reply in full.
**A record handed to another skill is saved and summarised, never pasted as
raw YAML**; memory blocks are written where the plant's memory lives; and the
name on an approval is asked, never taken from the account. All three per
`../../shared/replies.md`.

**The morning report** is an HTML page in the house style
(`../../shared/artifact-style.md`) and the Operations command-center page
(`../../shared/command-center.md`): an artifact you place, never a write.
Chain 3 rewrites it overnight, which is the whole demonstration.

**Run alone, this skill does not publish.** It never creates or updates the
Operations Command Center dashboard and never writes a day record: only
`morning-plant-pulse` does, per `../../shared/live-dashboard.md`. A standalone
run returns its page in the conversation with the placement line, *"save it
over yesterday's,"* and never says the dashboard was updated. Two dashboards
showing the same numbers is how a meeting ends up arguing about which is
right. **The page leads with what the meeting acts on and keeps all the
evidence below it**. In order:

1. **Safety blocks.** The lockout lines first, always; then a safety-flagged
   diagnosis record, then its own section headed exactly "Blocked —
   safety status unknown", each when it has anything in it, above the
   freshness banner
2. **Freshness banner** — required, directly under the safety blocks,
   never a footnote. It states the shifts the day actually holds;
   a day with fewer shifts than usual says so, and is not a complete plant day
3. **Headline figures**: good output against plan, total output beside good
   when they differ, OEE with its three components, downtime minutes, and
   scrap at standard cost (an estimate). Each caveat sits on its own figure
4. **Today's actions**: one row per exception that needs someone, with the
   issue, its impact (on a commitment where traceable), the next step, the
   owner role, and its type. **A decision** is something genuinely waiting
   on an approval: a normalization not yet approved, a reschedule move for the
   scheduler. **An investigation** is something to find out first: an unknown
   work order, a contradicted record, an uncoded stop. **An observation**
   needs no action today. The owner role is the one the source names, else
   *"suggested: <role>"*; never a person's name the data does not hold. With
   nothing waiting, say *"No decisions waiting today."* Never present a
   reschedule, a reserved capacity or a root cause as already approved
5. **Floor view**: the schematic, its legend, *"State as of the last
   export, [time]. Not live."* and the lists under it, per
   `reference/floor-schematic.md`. Every number is a figures-block row. With
   no layout, one line
6. **The detail**, every table the report has always held, collapsible but
   never removed: output against plan with variances; OEE per asset or line,
   three components separate; downtime ranked by minutes and by frequency;
   priced losses with the rate assumption stated; week-over-week movers,
   omitted entirely when there is no earlier day to compare; exceptions with
   their commitment impact; reschedule proposals, one per significant
   exception; then sources, methods and assumptions

**Safety leads the report, freshness comes straight after it.** A safety
implication goes before anything else, and a banner of source ages is not
a reason for a lockout instruction to sit second. **When there is a safety
block, it is the first thing under the title.** The title names the site and
the production day, nothing else: no data age, no scope line, no intro
sentence above the safety block. *"Fairview: morning report, 31 Aug"*, then
the safety block, then the freshness banner. Both stay above every
ranking and figure. "Blocked — safety status unknown" lists every diagnosis
record held out of the rankings. **"Checked, nothing wrong"** follows the
exceptions, holding the one-sided records that were looked at and are fine —
outside every problem count.

**The structured data behind the report**, so every number can be checked rather
than taken on trust. **It includes the figures block** — required on every
run, attended or not: each stated figure, its value, and the filter that
produced it, per `../../shared/computed-figures.md`.

---

## Edge cases and failure modes

- **Last night's export did not land** — report the gap prominently. Never
  silently reuse yesterday's data.
- **Partial data, one line's export missing** — report on what is there, name
  what is missing. Never let a section quietly shrink.
- **Reason codes inconsistent or heavily "Other"** — report the coverage problem.
  That is a finding of its own, not a data-cleaning task.
- **A machine ran unscheduled overtime** — availability can exceed 100%. Report
  it; do not clamp it.
- **Three shifts crossing midnight** — the production-day attribution rule is
  configured per site, and the report states which convention is in use.
- **No earlier day in the history or the exports** — skip week-over-week.
- **An asset in the plan with no output data** — it is unreported, **not 0% OEE**.
  Name it and exclude it from averages, saying so.
- **No standard cost available** — report scrap in units and say it could not be
  priced.
- **Anything in the floor view** (an unreadable plan, a label that could be
  two assets, a down machine, an asset added later, a busy drawing) — per
  `reference/floor-schematic.md`, *Failure modes*.

---

## Degradation

**If Limble isn't included, or no CMMS connector is live** — minor. The report loses its "maintenance work
orders in progress" line. Replace it from the maintenance export where one
exists, or omit the line **and say so** — never leave a silently empty section,
which reads as "no open maintenance" rather than "we could not see it."

Chain 3 is unaffected in any meaningful way: it is an overnight batch, so export
cadence is already the right cadence. The freshness banner names maintenance as
export-sourced so nobody assumes it is live.

**Without a planning export** — output against plan cannot be computed. Report
actual output and say plan comparison was unavailable.

**Without a downtime cost rate** — price scrap only, and state that downtime is
unpriced.

**Without a floor layout** — one line saying none is on file and how to set
one up. Nothing else changes. Without OEE thresholds, use the defaults,
labelled not confirmed.

---

## Chain position

- **Chain 3, Morning plant pulse (scheduled)** — step 2, from `data-consolidate`.
  The only scheduled chain, read-only throughout, which is why it needs no
  approval gate.
- **Chain 4, Breakdown to next report** — step 2, from `breakdown-diagnosis`.
  Step 7 folds its downtime record into the log and exceptions with no
  transformation, per `../../shared/contracts/downtime-record.md`.

**Metric.** OEE visibility; supervisor hours; downtime and scrap cost
visibility. Step 5 prices both on every run that has a cost and a rate to use,
not only when a breakdown diagnosis fed in.

---

## Reference files

| File | Load when |
|---|---|
| `../morning-plant-pulse/reference/compute-engine.md` | Lockout check — which machines are listed |
| `reference/oee.md` | Step 3 — the three components, the denominator traps, and the never-substitute-1.0 rule |
| `reference/reschedule-scope.md` | Step 9 — what a proposal must contain and where the scope stops |
| `reference/floor-schematic.md` | Step 9a — the setup turn, the drawing rules, the OEE thresholds |
| `../../shared/contracts/floor-layout.md` | Step 9a — the stored layout's shape and missing behaviors |
| `../../shared/contracts/consolidated-dataset.md` | Step 1 — the primary input's schema and its missing behaviors |
| `../../shared/contracts/downtime-record.md` | Step 7 — the shape a breakdown diagnosis arrives in |
| `../../shared/approval-gates.md` | Step 2 — a match that rests on an unapproved normalization is provisional |
| `../../shared/computed-figures.md` | Step 10 — the figures block every stated number is quoted from |
