# The floor view: setting it up and drawing it

Loaded at step 9a. The record it reads and writes is
`../../../shared/contracts/floor-layout.md`. House style is
`../../../shared/artifact-style.md`, component *Floor schematic*.

**What it is.** The plant's own floor, redrawn as a clean schematic, with each
machine's numbers sitting where the machine is. A supervisor reads "the
bottleneck is the second machine in Cell B" faster off a map than off a table.
It is a **view of figures the report already computed**, never a new
calculation: every number on it comes from a row of the figures block.

**What it is not.** Not live: it shows the state at the last export, and says
so. Not to scale: positions are approximate. Not a replacement for the OEE
table, which stays below it and carries the three components for every asset.

---

## Two turns, never one

**Turn 1 shows the proposed layout and asks. Turn 2 saves it.** Same rule as
`onboarding`, *Two turns, never one*, and `../../../shared/approval-gates.md`:
a yes covers the matches that were shown, with both spellings, and nothing
else.

### Setup turn (attended, once per site)

Runs when the user attaches a floor plan, or asks for a floor view and no
layout is on file.

**1. Read the drawing.** PDF or image. A DWG or other CAD file cannot be read
directly: say so and ask for a PDF or image export.

- **Machines are labelled shapes.** Walls, dimension lines, utilities, doors,
  columns, aisle names and notes are not machines and are ignored. A box with
  no label is not assumed to be a machine: count it, and ask in step 3.
- **A legend or key comes first.** Where the drawing labels machines with codes
  (`M-04`) and carries a key, read the key before the machines. The drawing
  label stays verbatim (`M-04`); the key supplies the name used to propose the
  asset, and the proposal says it came from the key.
- **Every label gets a read mark, `clear` or `unsure`.** `unsure` is a label
  that is small, rotated, overlapped, cut off or low-contrast. **Never propose
  an asset from an `unsure` label.** Quote what was read, with a question mark,
  and ask the user to correct it.
- **One floor per drawing.** On a plan that shows more than one floor or a
  mezzanine, say so, ask for one floor at a time, and set up the main floor.
  Other floors are not supported yet.
- **Set `read_confidence`:** `clean` when every label is `clear`; `partial`
  when some are `unsure`, up to a quarter of the machines (list them); `poor`
  when more than a quarter are `unsure`, or the text cannot be read at normal
  size. **On `poor`, stop and ask for a clearer plan or a larger export.**
  Never guess labels. The quarter is a starting cutoff, not a plant-set value.
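
The `read_confidence` rule can be sketched as a small function, to show where
the boundary falls. This is a minimal sketch: the function name and its
parameters are hypothetical, not part of the contract.

```python
# Starting cutoff: more than a quarter of the machines `unsure` is `poor`.
POOR_SHARE = 0.25


def read_confidence(marks: list[str], text_legible: bool = True) -> str:
    """Hypothetical helper: grade a drawing from one read mark per machine."""
    if not text_legible:
        return "poor"
    unsure = marks.count("unsure")
    if unsure == 0:
        return "clean"
    # Strictly more than a quarter: exactly a quarter is still `partial`.
    return "poor" if unsure / len(marks) > POOR_SHARE else "partial"
```

On a 23-machine drawing, five `unsure` labels (about 22%) give `partial` and
six (about 26%) give `poor`.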

**2. State the count before anything else.** *"I read 23 machines and 4
unlabelled shapes, in 5 areas."* The user can say at a glance whether a
machine was missed. A count that does not match what the plant expects is the
first thing to check.

**3. List what was read, by area.** One table per zone or area in the drawing's
own order, never one long list. One row per machine: the label **verbatim**,
the read mark, the position in plain words ("Cell B, upper left"), and the
proposed asset match with **both spellings verbatim**
(`Haas VF4 #2` → `HAAS-VF4-02`) and why (name, cell, or both). Candidate
assets come from the consolidated dataset's asset list, not from memory of
earlier runs. Then, for the whole drawing:

- Drawing labels with no plausible asset (*"Bandsaw: no asset by that name in
  the data"*).
- Assets in the data that no label matched (*"HAAS-UMC-01 has no machine on the
  drawing"*).
- The unlabelled shapes, asking whether any is a machine.

Neither of the first two lists is left out when it has no entries: an empty
list is stated as empty.
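
One way to sort labels into proposals, questions and the two leftover lists,
including the two-candidates rule from step 4. A minimal sketch, assuming the
plausible candidates for each label have already been picked out by name or
cell; `Label`, `sort_labels` and the result keys are hypothetical names.

```python
from dataclasses import dataclass


@dataclass(frozen=True)
class Label:
    """Hypothetical shape for one label read off the drawing."""
    text: str                    # verbatim from the drawing
    mark: str                    # "clear" or "unsure"
    candidates: tuple[str, ...]  # assumed input: plausible assets for the label


def sort_labels(labels: list[Label], assets: set[str]) -> dict[str, list]:
    """Hypothetical helper: `assets` is the consolidated dataset's asset list."""
    proposed, ask, no_asset = [], [], []
    for label in labels:
        # Only assets in this run's dataset count, never remembered ones.
        plausible = [a for a in label.candidates if a in assets]
        if label.mark == "unsure" or len(plausible) > 1:
            ask.append(label.text)  # propose nothing, ask the user
        elif not plausible:
            no_asset.append(label.text)
        else:
            proposed.append((label.text, plausible[0]))  # both spellings kept
    matched = {asset for _, asset in proposed}
    # All keys are always present, so an empty list is visible as empty.
    return {
        "proposed": proposed,
        "ask": ask,
        "label_without_asset": no_asset,
        # Assets in the data that no label matched.
        "asset_without_label": sorted(assets - matched),
    }
```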

**4. Ask for a yes per match, or per zone.** *"Yes to Cell 1 as shown"* covers
the rows shown in Cell 1 and nothing else. Where a label could match two
assets (`Puma 3` against `DOOSAN-PUMA-03` and `DOOSAN-PUMA-07`), propose neither
and ask which. A blanket "looks good" confirms the rows shown, not rows the
user did not see. **On a drawing with more than about 12 machines, take it a
zone at a time**: show a zone, take its yes, save, and move on. Each save is
turn 2 for that zone and needs the name or role from step 5; unanswered zones
stay `proposed` and show no figures.

**5. Ask for the name or role** to put on the confirmation. Never take it from
the account. **No name or role, no save**: ask again, and keep the rows
`proposed` until one is given.
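
Steps 4 and 5 together decide which rows a yes may confirm. A minimal sketch of
that gate, assuming the label and asset pairs shown to the user were recorded;
`Row`, `confirm_zone` and every field except `mapping_status` are hypothetical
names, and the real row shape is the contract's.

```python
from dataclasses import dataclass, replace
from typing import Optional


@dataclass(frozen=True)
class Row:
    """Hypothetical layout row; only `mapping_status` is named in the text."""
    label: str
    zone: str
    asset: Optional[str]
    mapping_status: str  # "proposed", "unmapped" or "confirmed"


def confirm_zone(
    rows: list[Row],
    zone: str,
    shown: set[tuple[str, str]],
    name_or_role: Optional[str],
) -> tuple[list[Row], bool]:
    """Hypothetical helper: return the rows and whether a save may go ahead."""
    # No name or role: nothing is confirmed and nothing is saved.
    if not name_or_role or not name_or_role.strip():
        return list(rows), False

    def covered(row: Row) -> bool:
        # The yes covers this zone's proposed rows, exactly as they were shown.
        return (
            row.zone == zone
            and row.mapping_status == "proposed"
            and (row.label, row.asset) in shown
        )

    return [
        replace(row, mapping_status="confirmed") if covered(row) else row
        for row in rows
    ], True
```

Checking the label and asset as a pair, rather than the label alone, stops a
yes from carrying over to a match that changed after it was shown.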

### Save turn

On the yes, and with a name or role: write the layout into the plant profile
at `profile_path`, as a `### Floor layout - <site>` section in the shape of
`../../../shared/contracts/floor-layout.md`. `mapping_status` is `confirmed`
only for the rows the user confirmed, `proposed` or `unmapped` for the rest;
increment `Layout version`. Replace only that section; every other line of the
profile stays as it was.
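
A minimal sketch of replacing that one section while leaving the rest of the
profile untouched. As in the contract, the version is written as
`- **Layout version:** N` and a first save is version 1. It assumes that the
section ends at the next heading of level three or higher or at a `---` rule;
the contract decides the real shape, and `replace_layout_section` is a
hypothetical name.

```python
import re

# Assumption: these lines mark the end of the layout section.
SECTION_END = re.compile(r"#{1,3} |---\s*$")
# The version line reads "- **Layout version:** N".
VERSION = re.compile(r"^- \*\*Layout version:\*\* (\d+)", re.MULTILINE)


def replace_layout_section(profile: str, site: str, body: str) -> str:
    """Hypothetical helper: return the profile with one site's layout replaced."""
    heading = f"### Floor layout - {site}"
    lines = profile.splitlines(keepends=True)
    start = next((i for i, ln in enumerate(lines) if ln.rstrip() == heading), None)

    def section(version: int) -> str:
        return f"{heading}\n\n- **Layout version:** {version}\n{body.rstrip()}\n"

    if start is None:
        # A first save goes after the profile's other sections, as version 1.
        newline = "" if profile.endswith("\n") else "\n"
        return f"{profile}{newline}\n{section(1)}"

    end = next(
        (i for i in range(start + 1, len(lines)) if SECTION_END.match(lines[i])),
        len(lines),
    )
    found = VERSION.search("".join(lines[start:end]))
    # A layout with no version line counts as version 1.
    version = (int(found.group(1)) if found else 1) + 1
    # Keep a blank line before whatever follows the section.
    gap = "\n" if end < len(lines) else ""
    return "".join(lines[:start]) + section(version) + gap + "".join(lines[end:])
```

Slicing by line, instead of parsing and re-rendering the profile, keeps every
line outside the section exactly as it was.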

**Then save the profile the way every write-back does**, per
`../../../shared/replies.md`, *The plant setup and the rates*. When the profile
came from the plant setup page, follow `install`'s `after_any_change`. For a
first save, `render`, publish, read back, and give `saved`'s line word for
word. The layout then travels with the plant setup page, and any new task
finds it with `plant_setup.py find`, with no file attached.

Say "saved" only after `saved` confirms it, and name the page. Without the
artifact tools, or with the page refused, say the layout is in this task's
`profile_path` only and lasts only for this task. The yes in the setup turn
covers this save; no further approval is asked.

---

## Every run

1. **Find the layout**: the `### Floor layout - <site>` section of the
   profile at `profile_path`, after `plant_setup.py find` has brought in the
   plant setup page. A layout with no `Layout version` line is version 1: read
   it with the defaults in the contract. An unattended run never writes. If no
   layout is found, skip the section with the one-line statement in the
   contract, and carry on.
2. **Compute nothing new.** For each `confirmed` machine, read its row from the
   figures block: OEE, availability, performance, quality, downtime minutes,
   open-outage start if any. A machine with no row is *no data*. A machine
   with a row but no OEE (output with no scrap or no ideal cycle time
   recorded) is *OEE N/A*. Both states are defined under *Thresholds*.
3. **Colour by the plant's thresholds**, read from the profile's
   `OEE thresholds` line. See *Thresholds*.
4. **Choose the density** from the machine count (see *Dense floors*), then
   **draw** the schematic as inline SVG built in code, numbers baked in,
   canvas proportions from `canvas_aspect`.
5. **Print the lists under it**: not on the floor plan, on the plan with no
   data, OEE not computable (with the reason), mapping not confirmed. Each with
   its count.
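
Step 5's four lists, plus *On the plan, not in the data*, can be sketched as
one pass over the layout rows. This is a minimal sketch under stated
assumptions: the figures block is a dict keyed by asset, and an asset named by
an unconfirmed row counts as on the plan. The function name and the dict keys
other than `mapping_status` are hypothetical.

```python
def lists_under_schematic(
    machines: list[dict], figures: dict[str, dict]
) -> dict[str, list[str]]:
    """Hypothetical helper: sort machines and assets into the printed lists."""
    no_asset, no_data, no_oee, unconfirmed = [], [], [], []
    for machine in machines:
        label, asset = machine["label"], machine["asset"]  # hypothetical keys
        if asset is None:
            # A drawn machine with no asset: on the plan, not in the data.
            no_asset.append(label)
        elif machine["mapping_status"] != "confirmed":
            unconfirmed.append(label)  # its figures are never looked up
        elif asset not in figures:
            no_data.append(label)
        elif figures[asset]["oee"] is None:
            no_oee.append(f"{label}: {figures[asset]['reason']}")
    # Assumption: an asset named by any row, confirmed or not, is on the plan.
    on_plan = {machine["asset"] for machine in machines}
    return {
        "Not on the floor plan": sorted(set(figures) - on_plan),
        "On the plan, not in the data": no_asset,
        "On the plan with no data": no_data,
        "OEE not computable": no_oee,
        "Mapping not confirmed": unconfirmed,
    }
```

Each list's count is its `len()`. Nothing is calculated: the function only
checks whether a row exists and whether its OEE is present.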

---

## Dense floors

The schematic has to stay readable at the page width. The density is chosen by
the count of **confirmed machines drawn**, and the chosen mode is named in the
caption.

| Machines | Mode | What each machine shows |
|---|---|---|
| Up to 24 | Full | Name, OEE, availability, state word |
| 25 to 60 | Compact | Name, OEE, state word. Availability stays in the OEE table below |
| More than 60 | By area | One schematic per zone, in the drawing's order, each with its own legend line, preceded by an overview of the plant: one block per zone coloured by its worst machine, with the counts (*"Cell 3: 2 poor, 1 watch, 9 OK"*) |

The cutoffs are starting values, to be tuned against real plants.
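
A minimal sketch of the mode choice and of one overview block in *By area*
mode. The function and fill names are hypothetical, and two points are
assumptions: a down machine is counted under its own word while colouring the
zone as poor, and a zone with only neutral machines is neutral.

```python
from collections import Counter

FULL_MAX, COMPACT_MAX = 24, 60  # starting cutoffs from the table

# Worst first. Neutral states are absent, so they never set a zone's colour.
FILL = {"DOWN": "poor", "POOR": "poor", "WATCH": "watch", "OK": "good"}
# Assumption: `DOWN` keeps its own count instead of being added to poor.
WORDS = {
    "DOWN": "down", "POOR": "poor", "WATCH": "watch", "OK": "OK",
    "NO DATA": "no data", "OEE N/A": "OEE N/A", "UNCONFIRMED": "unconfirmed",
}


def density_mode(confirmed_drawn: int) -> str:
    """Hypothetical helper: pick the mode from confirmed machines drawn."""
    if confirmed_drawn <= FULL_MAX:
        return "Full"
    return "Compact" if confirmed_drawn <= COMPACT_MAX else "By area"


def zone_block(zone: str, states: list[str]) -> tuple[str, str]:
    """Hypothetical helper: return a zone's fill and its count line."""
    counts = Counter(states)
    # Assumption: a zone with no coloured machine is neutral.
    fill = next((FILL[s] for s in FILL if counts[s]), "neutral")
    parts = [f"{counts[s]} {word}" for s, word in WORDS.items() if counts[s]]
    return fill, f"{zone}: {', '.join(parts)}"
```

Two `POOR`, one `WATCH` and nine `OK` in Cell 3 give the poor fill and the
count line quoted in the table.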

- **A state word is never dropped to make room.** `OK`, `WATCH`, `POOR`,
  `DOWN`, `NO DATA`, `OEE N/A`, `UNCONFIRMED` are short; the name is what gets
  abbreviated first, and the full name is in the table.
- **No text smaller than the house `--text-xs`.** If a name does not fit at
  that size, it is shortened with the full name in the table, never shrunk.
- **Zones that are not rectangles** are drawn from their outline points when
  the layout holds them, and as their bounding box when it does not.
- **Machines are drawn as boxes** whatever their real shape. Positions stay
  approximate.
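
The drawing rules above can be sketched as two small SVG builders. A minimal
sketch: the pixel sizes, class names and function names are assumptions.

```python
from html import escape
from typing import Optional

CHAR_PX, LINE_PX, PAD_PX = 7, 14, 4  # assumed metrics at --text-xs


def shorten(name: str, max_chars: int) -> str:
    """Hypothetical helper: keep the end of the name behind an ellipsis."""
    if len(name) <= max_chars:
        return name
    return "\u2026" + name[-(max_chars - 1):]


def machine_svg(x: int, y: int, w: int, h: int, name: str,
                figures: list[str], state: str, fill: str) -> str:
    """Hypothetical helper: one machine, always drawn as a box."""
    max_chars = max(2, (w - 2 * PAD_PX) // CHAR_PX)
    # Only the name is shortened; the state word is always printed whole.
    lines = [shorten(name, max_chars), *figures, state]
    texts = "".join(
        f'<text x="{x + PAD_PX}" y="{y + LINE_PX * (i + 1)}" '
        f'style="font-family:var(--font-mono);font-size:var(--text-xs)">'
        f'{escape(line)}</text>'
        for i, line in enumerate(lines)
    )
    # The class name is hypothetical; the house style sets the fill and stroke tokens.
    return (f'<g><rect x="{x}" y="{y}" width="{w}" height="{h}" '
            f'class="state-{fill}"/>{texts}</g>')


def zone_svg(box: tuple[int, int, int, int],
             outline: Optional[list[tuple[int, int]]] = None) -> str:
    """Hypothetical helper: outline points if held, else the bounding box."""
    if outline:
        points = " ".join(f"{px},{py}" for px, py in outline)
        return f'<polygon points="{points}" class="zone"/>'
    x, y, w, h = box
    return f'<rect x="{x}" y="{y}" width="{w}" height="{h}" class="zone"/>'
```

Keeping the end of the name is a choice made for this sketch: `DOOSAN-PUMA-03`
and `DOOSAN-PUMA-07` differ only in their last character, so cutting the tail
would make them look the same.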

---

## Thresholds

The plant sets them; the skill supplies defaults only until it does.

| State | Condition (default cutoffs) | Rule |
|---|---|---|
| Good (printed `OK`) | OEE at or above 75% | Configurable |
| Watch | OEE at or above 60% and below 75% | Configurable |
| Poor | OEE below 60% | Configurable |
| Down | Machine currently down | **Always poor**, whatever the day's OEE |
| No data | No row in the figures block | **Always neutral grey.** Never coloured, never 0% |
| OEE N/A | A row, but OEE cannot be computed | **Neutral grey**, *OEE N/A*, availability still shown, the reason listed under the schematic |

- **Read them** from the `OEE thresholds` line of the plant profile:
  *"good at or above X%, poor below Y%"*. A line with a confirmed value is the
  plant's.
- **Missing line, or a placeholder:** use the defaults above and print, once, in
  the legend: *"Colours use default thresholds (75% / 60%), not confirmed for
  this plant."* The note disappears only when the plant has confirmed values.
- **The legend always prints the active cutoffs**, whichever source they came
  from.
- **Thresholds colour OEE only.** They never recolour a down machine, a
  no-data or *OEE N/A* machine, or an unconfirmed mapping.
- **Nothing here changes a threshold.** A report run cannot edit the profile,
  and the save turn replaces only the layout section; a threshold change takes
  the profile's two-turn approval via `onboarding`.
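
A minimal sketch of reading the cutoffs and choosing a state, to show that the
thresholds are the last check, not the first. The function names are
hypothetical, OEE is assumed to be in percent, and whether the line is
confirmed is assumed to be passed in, since how the profile marks that is not
covered here.

```python
import re
from typing import Optional

DEFAULT_GOOD, DEFAULT_POOR = 75.0, 60.0
LINE = re.compile(
    r"good at or above (\d+(?:\.\d+)?)%, poor below (\d+(?:\.\d+)?)%"
)


def read_thresholds(line: Optional[str], confirmed: bool) -> tuple[float, float, bool]:
    """Hypothetical helper: return (good, poor, print_default_note)."""
    # Assumption: `confirmed` comes from the profile's own confirmation mark.
    match = LINE.search(line or "")
    if match is None or not confirmed:
        # Missing line, placeholder or unconfirmed value: defaults plus the note.
        return DEFAULT_GOOD, DEFAULT_POOR, True
    return float(match.group(1)), float(match.group(2)), False


def machine_state(mapping_confirmed: bool, has_row: bool, is_down: bool,
                  oee: Optional[float], good: float, poor: float) -> str:
    """Hypothetical helper: the state word, with OEE assumed in percent."""
    if not mapping_confirmed:
        return "UNCONFIRMED"
    if not has_row:
        return "NO DATA"  # neutral grey, never 0%
    if is_down:
        return "DOWN"     # poor fill, whatever the day's OEE
    if oee is None:
        return "OEE N/A"  # neutral grey
    # Only a computed OEE on a running machine reaches the thresholds.
    if oee >= good:
        return "OK"
    return "WATCH" if oee >= poor else "POOR"
```

With the defaults, exactly 75% is `OK` and exactly 60% is `WATCH`; a machine at
90% that is currently down is `DOWN`.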

---

## Rules inherited from the rest of the skill

- **Absent is not zero** (`../../../shared/absent-is-not-zero.md`). A confirmed
  machine with no output or downtime row reads *no data* in grey. It is
  excluded from every average and named in the list under the schematic. It is
  never 0% OEE.
- **An ongoing outage has a null duration.** Draw *"down since 02:20"*, never
  *"down 0 min"*, per `../../../shared/contracts/downtime-record.md`.
- **Availability above 100% is shown, not clamped** (`oee.md`). The machine's
  fill follows OEE; the cell prints the availability as it is.
- **Safety leads.** A machine with a safety-flagged diagnosis record is
  outlined in the critical colour with the words *"see safety block"*, and the
  safety block stays the first thing under the title, above the schematic. A
  record blocked for missing `safety_flagged` does not colour its machine; the
  machine carries *"blocked, safety status unknown"*.
- **Provisional matches.** A machine whose figures rest on an unapproved
  normalization is marked *provisional*, as in the tables.
- **Status never by colour alone.** Every machine prints a word or glyph with
  its state.
- **Freshness stays above it.** The schematic sits below the freshness banner
  and carries its own line: *"State as of the last export, [timestamp]. Not
  live."* A missing export is the banner's first row and the schematic's
  machines show *no data*, not yesterday's numbers.
- **Nothing is silently dropped.** An asset in the data with no machine on the
  plan is listed with its figures under *Not on the floor plan*. A drawn
  machine with no asset is listed under *On the plan, not in the data*.
- **Layout drift.** An asset that appears in the data after the layout was
  confirmed, and is on neither list, goes under *Not on the floor plan* with
  *"new since the layout was confirmed"*. The skill does not place it.
- **Approximate by design.** One line says positions are schematic, not to
  scale.
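
Several of these rules meet in the text printed on one confirmed machine. A
minimal sketch for Full mode, assuming percentages arrive already computed;
`Figures`, `cell_lines`, the `safety` values and the `Avail` wording are
hypothetical.

```python
from dataclasses import dataclass
from typing import Optional


@dataclass(frozen=True)
class Figures:
    """Hypothetical view of one figures-block row, percentages as computed."""
    oee: Optional[float]
    availability: Optional[float]
    down_since: Optional[str] = None  # open-outage start, e.g. "02:20"
    provisional: bool = False


def cell_lines(row: Optional[Figures], safety: Optional[str] = None) -> list[str]:
    """Hypothetical helper: `safety` is "flagged", "blocked" or None."""
    lines = []
    if row is None:
        lines.append("no data")  # absent is not zero
    else:
        # `is None`, not truthiness: a recorded 0% still prints as 0%.
        lines.append("OEE N/A" if row.oee is None else f"OEE {row.oee:g}%")
        if row.availability is not None:
            lines.append(f"Avail {row.availability:g}%")  # never clamped
        if row.down_since is not None:
            lines.append(f"down since {row.down_since}")  # no duration printed
        if row.provisional:
            lines.append("provisional")
    # Safety wording does not depend on the machine having figures.
    if safety == "flagged":
        lines.append("see safety block")
    elif safety == "blocked":
        lines.append("blocked, safety status unknown")
    return lines
```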

---

## What it does not do

- No click-through detail; the OEE table below carries every machine's three
  components.
- No per-machine trend.
- No live status.
- No DWG or other CAD input, and one floor per layout. On a drawing that shows
  several floors, only the main floor is set up; other floors are not supported
  yet.
- No automatic re-reading of a changed drawing. A changed floor is a new setup
  turn, `Layout version` + 1, confirmed again.

---

## Failure modes

- **A plan that cannot be read reliably** (`poor`): stop the setup turn and ask
  for a clearer one. A DWG or other CAD file: ask for a PDF or image export.
- **A drawn machine that matches no asset, or an asset with no machine on the
  drawing**: both listed under the schematic. Neither is dropped, and neither
  is given figures on the schematic itself; the unplaced asset's figures appear
  in its list entry.
- **A label that could be two assets**: propose neither, ask which.
- **A machine currently down**: always poor, whatever its day's OEE, printed
  *down since* its start time, never a zero duration.
- **An asset added after the layout was confirmed**: listed as new since the
  layout was confirmed, not placed.
- **A busy drawing**: the count first, one table per area, a yes a zone at a
  time past about 12 machines, one floor per layout; density per *Dense
  floors*.
- **The page cannot be saved**: the layout stays in this task's
  `profile_path`; say it lasts only for this task.

---

## What this section exists to prevent

- A machine shown with *another* machine's OEE because a label was matched by
  guess, or because a small label was misread.
- A down machine coloured green because the day's average was fine.
- A machine with no export row drawn red at 0%, read by the meeting as a
  breakdown.
- A stale layout silently hiding a machine added last month.
- A schematic that looks live and is a day old.
- A machine missed on a busy drawing and nobody noticing, which is why the
  count comes first.
- A layout that only exists in the task where it was set up, so every new
  task starts from nothing.
