# OEE — the three components and the traps

Load this before computing anything.

**OEE (overall equipment effectiveness) is the number everyone in operations
knows by heart.** A plant reporting 60–70% is normal; 85% is world-class. That
familiarity is exactly why a wrong OEE destroys trust in the whole report: a
supervisor who sees 91% on a bad week stops reading.

```
OEE = Availability × Performance × Quality
```

---

## Never report the composite alone

**Always show the three components separately.** This is a done-when condition,
not a presentation preference.

An OEE of 62% caused by availability is a maintenance problem. The same 62%
caused by quality is a completely different meeting with different people in it.
The composite tells a plant manager the day was bad; the components tell them who
to call.
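
A minimal sketch of the point, assuming two invented days whose component values
were picked only so that both round to 62%. The `summarize` helper and the day
names are hypothetical, not part of this skill.

```python
import math

# Assumed, illustrative values; not plant data.
days = {
    "day_a": {"availability": 0.70, "performance": 0.90, "quality": 0.98},
    "day_b": {"availability": 0.92, "performance": 0.90, "quality": 0.75},
}


def summarize(components):
    """Hypothetical helper: return the rounded composite and the lowest component."""
    oee = math.prod(components.values())
    weakest = min(components, key=components.get)
    return f"{oee:.0%}", weakest


for name, components in days.items():
    print(name, *summarize(components))
# day_a 62% availability
# day_b 62% quality
```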

---

## Availability

```
Availability = run time / planned production time
```

**Planned production time is a configured definition, not a derivation.**
`onboarding` captures it per site: scheduled shift hours minus whatever that plant
excludes, such as planned maintenance windows, breaks, or scheduled changeovers.
Read it from the `## Plant context` block and **state the definition in the
report**. Two plants computing availability against different denominators are
not comparable, and neither is one plant before and after a definition change.
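
A minimal sketch of how the definition moves the number, assuming the exclusions
have already been read from the plant context into a name-to-minutes mapping.
The `planned_production_time` helper, that mapping shape, and the minute values
are all assumptions for illustration.

```python
def planned_production_time(scheduled_min, exclusions):
    """Hypothetical helper: return planned minutes and the definition to print."""
    planned_min = scheduled_min - sum(exclusions.values())
    excluded = ", ".join(exclusions) or "nothing"
    return planned_min, f"scheduled shift time minus {excluded}"


# Assumed values: the same 360 run minutes in the same 480-minute shift.
RUN_MIN, SCHEDULED_MIN = 360, 480

for exclusions in ({"breaks": 30}, {"breaks": 30, "changeovers": 50}):
    planned_min, definition = planned_production_time(SCHEDULED_MIN, exclusions)
    print(f"{RUN_MIN / planned_min:.0%} ({definition})")
# 80% (scheduled shift time minus breaks)
# 90% (scheduled shift time minus breaks, changeovers)
```

Returning the definition together with the denominator makes it harder to print
one without the other.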

### Four denominator traps

**Unscheduled overtime.** A machine that ran hours it was never scheduled for can
produce run time exceeding planned production time, and availability above 100%.
**Report it; do not clamp it to 100%.** An availability of 118% is a finding
about the schedule definition, and silently capping it hides both the overtime
and the definitional problem.
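
One way to keep the raw value and attach a finding instead of capping it, as a
sketch. The `availability` helper, the finding text, and the minute values are
assumptions, as is treating zero planned time as "cannot be computed".

```python
def availability(run_min, planned_min):
    """Hypothetical helper: return (value, finding), never clamping the value."""
    if planned_min <= 0:
        # Assumption: with no planned time there is no denominator at all.
        return None, "no planned production time; availability unavailable"
    value = run_min / planned_min
    if value > 1:
        return value, "run time exceeds planned time; check unscheduled overtime"
    return value, None


value, finding = availability(run_min=472, planned_min=400)  # assumed minutes
print(f"{value:.0%}: {finding}")
# 118%: run time exceeds planned time; check unscheduled overtime
```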

**Cross-midnight shifts.** A three-shift plant has a shift that starts on one
calendar day and ends on the next. The `production_day` attribution rule (the day
the shift started, or the day it ended) is configured per site, and the report
states which convention is in use. Getting it wrong moves a whole shift of
output to the wrong day, which makes one day look bad and its neighbor look good.
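
A minimal sketch of the attribution, with `"start"` and `"end"` as the
`attribute_shift` helper's own labels for the two conventions: the day the shift
started, or the day it ended.

```python
from datetime import datetime


def attribute_shift(shift_start, shift_end, rule):
    """Hypothetical helper: return the date a whole shift is booked to."""
    if rule == "start":
        return shift_start.date()
    if rule == "end":
        return shift_end.date()
    raise ValueError(f"production_day rule not configured: {rule!r}")


# Assumed night shift: 22:00 on one day to 06:00 on the next.
start, end = datetime(2024, 3, 4, 22), datetime(2024, 3, 5, 6)
print(attribute_shift(start, end, "start"))  # 2024-03-04
print(attribute_shift(start, end, "end"))    # 2024-03-05
```

Raising on an unknown rule, rather than defaulting, keeps the convention a site
decision.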

**Planned downtime counted as a stoppage.** A scheduled preventive maintenance
(PM) window is excluded from the denominator, not counted as lost run time.
Counting it as unavailability punishes a plant for doing maintenance correctly.
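
The size of that penalty can be sketched with assumed numbers: a 480-minute
shift, a 60-minute PM window, and 42 minutes of unplanned stops. The values and
variable names are illustrative only.

```python
# Assumed minutes; not plant data.
shift_min, pm_min, unplanned_stop_min = 480, 60, 42
run_min = shift_min - pm_min - unplanned_stop_min  # 378 under either treatment

correct = run_min / (shift_min - pm_min)  # PM removed from the denominator
wrong = run_min / shift_min               # PM left in, so it reads as a stoppage

print(f"PM excluded: {correct:.0%}, PM counted as a stoppage: {wrong:.0%}")
# PM excluded: 90%, PM counted as a stoppage: 79%
```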

**A machine idle because there was nothing to run.** This is real, common, and
not a maintenance problem. Whether no-demand time is excluded from planned
production time is the plant's definitional choice, captured at onboarding. Do
not decide it here.
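
A sketch of deferring to the plant, assuming the choice arrives as a flag that
can be true, false, or unset. The `denominator` helper, the `exclude_no_demand`
flag, and the minute values are hypothetical.

```python
def denominator(planned_min, no_demand_min, exclude_no_demand):
    """Hypothetical helper: apply the plant's no-demand rule, never a default."""
    if exclude_no_demand is None:
        raise ValueError("no-demand treatment was not captured at onboarding")
    return planned_min - no_demand_min if exclude_no_demand else planned_min


# Assumed minutes: 270 run, 420 planned, of which 120 had nothing to run.
print(f"{270 / denominator(420, 120, True):.0%}")   # 90%
print(f"{270 / denominator(420, 120, False):.0%}")  # 64%
```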

---

## Performance

```
Performance = (ideal cycle time × total count) / run time
```

Ideal cycle time comes from the routing's standard time for the operation, in
the same time unit as run time. Where a plant's routing standards are stale or
absent, **performance cannot be computed**; see the missing-component rule below.

Performance above 100% means the part ran faster than its standard, which
usually means the standard is wrong, not that the machine is miraculous.
Report it as a finding about the standard.
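
A minimal sketch covering both cases, assuming an asset that ran several parts
sums ideal cycle time × count per part (an extension of the single-part formula).
The `performance` helper, part names, and values are hypothetical.

```python
def performance(counts, ideal_cycle_s, run_s):
    """Hypothetical helper: return (value, finding); all times are in seconds."""
    missing = sorted(part for part in counts if ideal_cycle_s.get(part) is None)
    if missing:
        return None, f"no routing standard for {', '.join(missing)}"
    if run_s <= 0:
        return None, "no run time recorded"
    # Assumption: a mixed run sums the ideal time of each part.
    ideal_s = sum(ideal_cycle_s[part] * n for part, n in counts.items())
    value = ideal_s / run_s
    return value, "check the routing standard" if value > 1 else None


counts = {"A": 400, "B": 200}  # assumed total counts per part
value, _ = performance(counts, {"A": 30, "B": 45}, run_s=7 * 3600)
print(f"{value:.0%}")  # 83%
print(performance(counts, {"A": 30}, run_s=7 * 3600))
# (None, 'no routing standard for B')
```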

---

## Quality

```
Quality = good count / total count
```

Total count is good plus scrap plus rework, per the plant's own convention.
**Rework is the ambiguous one.** A part reworked into conformance was not made
right the first time, so first-pass yield leaves it out of the good count while
keeping it in the total. State which convention was used, on every run, as one
line under the table:

- Export has a rework column → *quality = good ÷ (good + scrap + rework),
  first-pass yield.*
- Export has no rework column → *quality = good ÷ (good + scrap); no rework
  column, so first-pass yield could not be applied.*

The caveat belongs to the second case only. Printing "no rework column"
against an export that has one is a false statement about the plant's data.
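
A sketch of choosing the formula and its caption from the same test, so the two
cannot disagree. The `quality` helper, the column names, the counts, and treating
a blank cell as unavailable are assumptions about the export.

```python
def quality(row):
    """Hypothetical helper: return (value, convention line) for one export row."""
    if "rework" in row:
        columns = ("good", "scrap", "rework")
        note = "quality = good ÷ (good + scrap + rework), first-pass yield."
    else:
        columns = ("good", "scrap")
        note = ("quality = good ÷ (good + scrap); no rework column, "
                "so first-pass yield could not be applied.")
    counts = [row[column] for column in columns]
    # Assumption: a blank cell (None) is unknown, not zero.
    if None in counts or sum(counts) == 0:
        return None, note
    return row["good"] / sum(counts), note


# Assumed counts; not plant data.
print(f"{quality({'good': 960, 'scrap': 20, 'rework': 20})[0]:.0%}")  # 96%
print(f"{quality({'good': 960, 'scrap': 20})[0]:.0%}")                # 98%
```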

---

## The rule that matters most: never substitute 1.0 for a missing component

If a component cannot be computed, **report the components you have and say the
composite is unavailable.** Do not multiply by 1.0 in place of the missing one.

This is `../../../shared/absent-is-not-zero.md` applied to the most-watched number
in the plant, and it fails in the flattering direction. A plant with no routing
standards, whose performance is therefore unknown, would report:

```
Availability 0.78 × Performance [unknown as 1.0] × Quality 0.96 = 75%
```

That 75% looks like a decent day, but it is arithmetic on a value nobody measured.
Real performance of 0.71 would have made it 53%. **Absent is not zero, and absent
is also not one hundred percent.**

The honest output:

> *"Availability 78%, quality 96%. Performance can't be computed — the routing
> standards for these parts aren't in the dataset, so there's no ideal cycle time
> to compare against. Composite OEE is unavailable until those land."*
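
A minimal sketch of the rule, assuming a missing component is represented as
`None`. The `composite` helper is hypothetical; the component values are the
ones from this section.

```python
def composite(availability, performance, quality):
    """Hypothetical helper: return OEE, or None if any component is missing."""
    components = (availability, performance, quality)
    # Test for None explicitly: a measured 0.0 is data and must pass through.
    if any(component is None for component in components):
        return None
    return availability * performance * quality


print(composite(0.78, None, 0.96))           # None
print(f"{composite(0.78, 0.71, 0.96):.0%}")  # 53%
```

A shortcut such as `performance or 1.0` breaks the rule twice: it turns both a
missing value and a measured zero into 100%.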

---

## Grain

Compute per asset or per line, and **state which**. An OEE averaged across a cell
of five machines hides the one machine causing the problem, and finding that
machine is usually the entire point of looking.
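
A sketch of that masking effect, assuming five invented per-asset values and an
unweighted mean. The asset names and numbers are hypothetical.

```python
from statistics import fmean

# Assumed per-asset OEE values; not plant data.
cell = {"M1": 0.82, "M2": 0.80, "M3": 0.81, "M4": 0.79, "M5": 0.33}

cell_oee = fmean(cell.values())  # assumption: unweighted mean across assets
worst = min(cell, key=cell.get)  # the asset the average conceals

print(f"cell: {cell_oee:.0%}, worst asset: {worst} at {cell[worst]:.0%}")
# cell: 71%, worst asset: M5 at 33%
```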

Where the plant's vocabulary calls it a cell, a line or a work center, use their
word, per the `## Plant context` block.

---

## Sanity checks before reporting

| Check | If it fails |
|---|---|
| Each component within 0–100% | Report the value and the likely denominator cause. Never clamp |
| Composite within 0–100% | Follows from the components; a composite outside range means one is wrong |
| Total count equals good plus scrap plus rework (good plus scrap if the export has no rework column) | Report the discrepancy; it means two sources disagree |
| Run time not greater than planned production time | Usually unscheduled overtime. Report it |
| Every asset in the plan appears in the output | A missing asset is not a 0% asset. Name it as not reported |

That last row is the easiest to get wrong. **A machine with no data is not a
machine at 0% OEE.** Counting it as 0% drags the plant average down and invents a
maintenance crisis. Name it as not reported, exclude it from the average, and
say so.
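
The checks and the exclusion rule can be sketched together as follows. The row
shape, both helper names, the unweighted mean, and every value are assumptions
for illustration.

```python
from statistics import fmean


def sanity_findings(plan, rows):
    """Hypothetical helper: list findings without altering any value."""
    findings = []
    for asset in plan:
        row = rows.get(asset)
        if row is None:
            findings.append(f"{asset}: not reported")
            continue
        for name in ("availability", "performance", "quality", "oee"):
            value = row[name]
            if value is not None and not 0 <= value <= 1:
                findings.append(f"{asset}: {name} {value:.0%} is out of range")
        # An export with no rework column reconciles on good plus scrap only.
        parts = row["good"] + row["scrap"] + row.get("rework", 0)
        if row["total"] != parts:
            findings.append(f"{asset}: total {row['total']} != {parts}")
        if row["run"] > row["planned"]:
            findings.append(f"{asset}: run time exceeds planned time")
    return findings


def plant_average(plan, rows):
    """Hypothetical helper: return (unweighted mean OEE, excluded assets)."""
    known = [a for a in plan if a in rows and rows[a]["oee"] is not None]
    excluded = [a for a in plan if a not in known]
    average = fmean(rows[a]["oee"] for a in known) if known else None
    return average, excluded


# Assumed rows; M3 is in the plan but sent no data.
plan = ["M1", "M2", "M3"]
rows = {
    "M1": dict(availability=0.90, performance=0.80, quality=0.95, oee=0.684,
               run=360, planned=400, total=100, good=95, scrap=5, rework=0),
    "M2": dict(availability=1.18, performance=0.60, quality=0.90, oee=0.6372,
               run=472, planned=400, total=100, good=90, scrap=5, rework=3),
}

print("\n".join(sanity_findings(plan, rows)))
average, excluded = plant_average(plan, rows)
print(f"{average:.0%}, excluding {excluded}")  # 66%, excluding ['M3']
```

Counting M3 as 0% would have pulled the same average down to 44%.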
