# The reschedule proposal — and where it stops

Load this before proposing any schedule move.

---

## What this is not

**This is not finite-capacity scheduling.**

Producing an optimal shop schedule is a constraint-optimisation problem. A
language model asked to do it will return a plausible-looking schedule that
quietly violates constraints. That is **worse than returning nothing**: a
scheduler who accepts it discovers the violation on the floor, at which point
the report has caused the kind of problem it exists to surface.

So there is a hard line here, and it is drawn deliberately rather than
apologetically.

| Out of scope | In scope |
|---|---|
| Re-optimising the day | One or two specific moves |
| Sequencing every job across every cell | Moving one job, and tracing what that displaces |
| Balancing load across the plant | Naming what still misses its date after the move |
| Anything presented as optimal | Something presented as checked, with the checks listed |

---

## What a proposal must contain

Four parts. A proposal missing any of them is not actionable and should not be
offered.

1. **The move.** Which job, from where, to where, and **the changeover it
   implies**: what the receiving cell was running before, and what switching
   it costs. A move that reads as free because nobody named the changeover is
   not a checked move.
2. **What it displaces.** Every job the move pushes, and where each one lands.
3. **What still misses.** After the move, which commitments are still not met.
   **A proposal that claims nothing misses is the one to distrust most.**
4. **What was checked, and what was not.** Explicitly. This is what lets a
   scheduler accept or reject without rebuilding the analysis.
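
The four parts can be sketched as a completeness gate. This is a minimal
sketch, not part of the skill: `Proposal`, its fields, `missing_parts`, and the
job and cell names are all hypothetical. It assumes `None` means "never
addressed" and an empty collection means "addressed, found nothing".

```python
from dataclasses import dataclass
from typing import Optional


@dataclass
class Proposal:
    # Hypothetical shape. None = never addressed; empty = addressed, found nothing.
    job: str
    from_cell: str
    to_cell: str
    changeover: Optional[str] = None  # prior job and cost, or "could not be estimated"
    displaced: Optional[dict[str, str]] = None  # job -> where it lands
    still_misses: Optional[list[str]] = None
    checked: Optional[list[str]] = None
    not_checked: Optional[list[str]] = None


def missing_parts(p: Proposal) -> list[str]:
    """Return the absent parts. Offer the proposal only if this list is empty."""
    missing = []
    # A move with no named changeover counts as an incomplete move.
    if not (p.job and p.from_cell and p.to_cell and p.changeover):
        missing.append("the move")
    if p.displaced is None:
        missing.append("what it displaces")
    if p.still_misses is None:
        missing.append("what still misses")
    if p.checked is None or p.not_checked is None:
        missing.append("what was checked, and what was not")
    return missing


bare = Proposal(job="J1", from_cell="A", to_cell="B")
print(missing_parts(bare))
```

The gate tests presence, not truth. An empty `still_misses` passes it, and that
is the claim part 3 says to distrust most.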

An example, with the changeover made explicit:

> *"Run 4471 on cell B instead of cell A; cell B was running 4390's finishing
> pass, so this costs a changeover — call it 40 minutes on this tooling. That
> pushes 4402 to second shift, where it still makes its date; 4390 now misses
> by one day."*

Four clauses: the move, the changeover it costs, one displacement with its
outcome, and one casualty named. Add the statement of what was and was not
checked (part 4), and that is the whole deliverable. Where the changeover cost
genuinely can't be estimated, say so explicitly rather than silently dropping
it. A stated gap is degradation, per the table under "Degradation"; a silent
one is omission.
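
Tracing one move is arithmetic on a queue, not optimisation. A minimal sketch,
assuming the receiving cell runs its jobs back to back from minute zero and
pays a single changeover before the moved job. `Job`, `trace_move`, the job
names, run times, and due times are hypothetical; only the 40-minute changeover
echoes the example above.

```python
from dataclasses import dataclass


@dataclass(frozen=True)
class Job:
    # Hypothetical fields; times are minutes from the start of the horizon.
    name: str
    run_min: int
    due_min: int


def finish_times(jobs: list[Job], setup: dict[str, int]) -> dict[str, int]:
    """Run jobs back to back, adding any setup time before the named job."""
    clock, finish = 0, {}
    for job in jobs:
        clock += setup.get(job.name, 0) + job.run_min
        finish[job.name] = clock
    return finish


def trace_move(queue: list[Job], moved: Job, position: int, changeover_min: int):
    """Insert one job and report what it displaces and what misses afterwards."""
    before = finish_times(queue, {})
    new_queue = queue[:position] + [moved] + queue[position:]
    # Assumption: one changeover into the moved job, none switching back.
    after = finish_times(new_queue, {moved.name: changeover_min})
    displaced = {n: (t, after[n]) for n, t in before.items() if after[n] != t}
    misses = [j.name for j in new_queue if after[j.name] > j.due_min]
    return displaced, misses


cell_b = [Job("J2", run_min=120, due_min=600), Job("J3", run_min=200, due_min=400)]
displaced, misses = trace_move(cell_b, Job("J1", 90, 200), 0, changeover_min=40)
print(displaced)  # {'J2': (120, 250), 'J3': (320, 450)}
print(misses)     # ['J3']
```

`changeover_min` has no default on purpose, so the move cannot be traced as
free by accident. The sketch ignores shift boundaries, the sending cell, and any
changeover back, all of which would belong under "not checked".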

---

## The honesty requirement

**State what was not checked.** A move traced through due dates but not through
tooling availability, operator certification, or material on hand is a partial
check, and saying so is what keeps it useful.

> *"Checked: due dates on the three affected jobs, and cell B's routing for 4471.
> Not checked: whether cell B has the fixture, whether second shift has a
> certified operator for 4402, and material availability. Worth confirming those
> before committing."*

A scheduler reading that knows exactly how much of their own judgment is still
required. A scheduler reading a bare proposal does not, and will either
over-trust it or ignore it.
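
One way to keep the statement honest is to derive "not checked" from a fixed
list instead of writing it from memory. A minimal sketch, assuming the
constraints named in this section are the full list; a real plant likely has
more. `CONSTRAINTS` and `check_statement` are hypothetical names.

```python
# Assumption: only the constraints named in this section. Extend per plant.
CONSTRAINTS = [
    "due dates",
    "routing",
    "tooling availability",
    "operator certification",
    "material on hand",
]


def check_statement(checked: set[str]) -> str:
    """List what was checked; every remaining constraint is reported as unchecked."""
    done = [c for c in CONSTRAINTS if c in checked]
    left = [c for c in CONSTRAINTS if c not in checked]
    text = f"Checked: {', '.join(done) or 'nothing'}."
    if left:
        text += f" Not checked: {', '.join(left)}. Worth confirming before committing."
    return text


print(check_statement({"due dates", "routing"}))
```

With this shape, a constraint nobody looked at lands in "not checked" by
default rather than vanishing from the statement.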

---

## One or two moves, not a plan

Propose per significant exception, not for the day as a whole. Where three
exceptions each need a move and the moves interact, **say that they interact and
stop** rather than composing them into a schedule.

> *"These three exceptions all want cell B. Individually each move works; together
> they conflict, and untangling that is a scheduling decision rather than
> something I can check. Here are the three moves separately, with the conflict
> named."*
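
Detecting an interaction is in scope; resolving it is not. A minimal sketch,
assuming two moves interact whenever they share a receiving cell. That test is
deliberately coarse: it ignores timing, and it misses moves that interact
through a shared operator or fixture. `find_conflicts` and the job and cell
names are hypothetical.

```python
from collections import defaultdict


def find_conflicts(moves: dict[str, str]) -> dict[str, list[str]]:
    """Map each contested cell to the jobs that want it. Does not resolve anything."""
    # Assumption: moves is job -> receiving cell, and a shared cell is a conflict.
    by_cell = defaultdict(list)
    for job, cell in moves.items():
        by_cell[cell].append(job)
    return {cell: jobs for cell, jobs in by_cell.items() if len(jobs) > 1}


conflicts = find_conflicts({"J1": "B", "J2": "B", "J3": "B", "J4": "C"})
for cell, jobs in conflicts.items():
    # Name the conflict and stop: no ordering, no winner, no combined schedule.
    print(f"{', '.join(jobs)} all want cell {cell}; moves listed separately.")
```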

---

## Never applied

The proposal is **drafted for the scheduler**, never applied to any system. This
skill writes nothing to a system of record. It reports, prices, and proposes.

---

## Degradation

The proposal depends on the schedule export and on changeover or routing data.

| Data available | Behaviour |
|---|---|
| Schedule export and routing data | Propose the move, fully traced |
| Schedule export, no routing or changeover data | Propose the move; state that changeover time was not accounted for |
| Neither | **Report the exception with its impact on commitments and no proposed move, and say which data was missing** |

That last row is the important one. Per `../../../shared/absent-is-not-zero.md`,
the report says the move was not proposed because the schedule data was not
available. It does not silently omit the proposal, which reads as "nothing needed
to move."
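
The table can be sketched as a small decision function. `degrade`, its
parameters, and the note wording are hypothetical. The table has no row for
routing data without a schedule export; this sketch assumes that case follows
the last row, since there is no schedule to trace the move against.

```python
def degrade(has_schedule: bool, has_routing: bool) -> tuple[bool, str]:
    """Return (propose a move?, note the report must carry)."""
    # has_routing stands for routing or changeover data (hypothetical flag).
    if has_schedule and has_routing:
        return True, "Move fully traced."
    if has_schedule:
        return True, "Changeover time was not accounted for."
    # Assumption: no schedule export means no proposal, even with routing data.
    missing = ["schedule export"]
    if not has_routing:
        missing.append("routing or changeover data")
    return False, f"No move proposed. Not available: {', '.join(missing)}."


print(degrade(has_schedule=False, has_routing=False))
```

Every branch returns a note, so "no proposal" always arrives with its reason.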
