# Join keys and the normalization ladder

Load this before joining anything.

## Why this file exists

A plant does not have one database. It has five to eight systems bought at
different times by different departments, and the same physical thing carries a
different identifier in each one. A single part might be:

| Where | How it appears |
|---|---|
| ERP item master | `PN-4471-B` |
| MES production export | `4471B` |
| Quality inspection export | `4471-B Rev 2` |
| Maintenance spares list | `Bracket, Upper, 4471` |

All four are the same part. Only the first three are joinable, and no two of
them match as-is.

## The six join keys

These are the identifiers that should be common across systems. Every join in
the consolidated dataset hangs off one of them.

| Join key | Links | Source of truth |
|---|---|---|
| Part number | Product ↔ production ↔ quality ↔ purchasing | ERP item master (NetSuite or Infor M3) |
| Production work order number | Production run ↔ output ↔ quality results ↔ cost | The ERP. In Infor M3 it is the manufacturing order number |
| Sales order number | Customer commitment ↔ production ↔ shipping | The ERP. In Infor M3 it is the customer order number |
| Lot / batch number | Material ↔ parts made from it ↔ customers who received them | MES or quality export |
| Asset ID | Machine ↔ downtime ↔ maintenance history | CMMS connector or maintenance export |
| Supplier ID / vendor number | Purchase orders ↔ incoming material ↔ supplier quality | The ERP |

**Source of truth decides direction.** When two sides disagree on a key's shape,
normalize toward the source of truth rather than toward whichever side has more
rows. The ERP item master is the reference for part numbers even when the MES
export has ten times the volume.

### The work order name collision

Maintenance systems also call their repair tickets "work orders." A production
work order and a maintenance work order are different records with different
numbering, and joining one to the other produces nonsense.

Always disambiguate in output and in column naming: **production work order** and
**maintenance work order**, never bare "work order" or "WO."
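
One way to keep the bare name out of column headers is to rename it on load. A
minimal sketch, assuming the caller already knows which kind of record the file
holds. The function name and the list of bare spellings are hypothetical; the
two output column names are the consolidated dataset's.

```python
import re

# Assumption: bare spellings, compared lowercase with punctuation removed.
BARE_NAMES = {"wo", "wono", "wonumber", "workorder", "workorderno", "workordernumber"}

# Output column names from the consolidated dataset contract.
QUALIFIED = {
    "production": "production_wo",
    "maintenance": "maintenance_wo",
}


def qualify_column(header: str, record_kind: str) -> str:
    """Replace a bare work order header with its qualified name."""
    folded = re.sub(r"[^a-z0-9]", "", header.lower())
    if folded not in BARE_NAMES:
        return header  # not a bare work order header; leave it alone
    if record_kind not in QUALIFIED:
        # Refuse to guess which kind of work order this is.
        raise ValueError(f"cannot qualify {header!r}: record kind unknown")
    return QUALIFIED[record_kind]
```

Raising on an unknown kind is deliberate: a guessed name would let the two
record types join.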

## The normalization ladder

Apply in this order. Each rung is more aggressive than the last, so stopping
early is safer than going further than needed.

| Rung | Transformation | Notes |
|---|---|---|
| 1 | Trim leading and trailing whitespace | Manual exports carry trailing spaces constantly |
| 2 | Normalize case | Fold to a single case for comparison only |
| 3 | Normalize punctuation | `PN-4471-B` / `PN_4471_B` / `PN4471B` collapse to one comparison form. A lost part prefix (`4471B` against `PN-4471-B`) collapses too, **only where exactly one part on the `parts` tab matches once its prefix is dropped**. Name the prefix in the log. Where two or more parts would match (`PN-4471-B` and `AX-4471-B`), nothing is matched by this rung: the record is reported with every candidate, and the plant says which |
| 4 | Restore lost leading zeros | `451` matches `00451` only if a zero-padded variant exists on the other side. Test for it; do not pad blindly |
| 5 | Strip revision suffix | `4471-B` matches `4471-B Rev 2`. The revision is extra information, not a different part |

**Rungs 1, 2 and 3 are safe to propose as automatic.** Rungs 4 and 5 change
meaning and always carry their own proposal, because a stripped revision or an
assumed zero can be wrong.
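
Rungs 1 to 4 might look like this for part numbers. A minimal sketch, assuming
the punctuation to fold is `-` and `_`, that a part prefix is leading letters
followed by one of those separators, and that two parts sharing one comparison
form are reported as ambiguous. The function names and result fields are
hypothetical.

```python
import re


def comparison_form(key: str) -> str:
    """Rungs 1 to 3: trim, fold case, drop punctuation."""
    # Assumption: only hyphens and underscores count as punctuation.
    return re.sub(r"[-_]", "", key.strip().upper())


def split_prefix(part: str):
    """Return (prefix, rest), or None when the part has no prefix."""
    # Assumption: a prefix is leading letters followed by a separator.
    found = re.match(r"([A-Za-z]+)[-_](.+)", part.strip())
    return found.groups() if found else None


def match_part(key: str, parts: list) -> dict:
    """Match one key against the part numbers on the `parts` tab."""
    form = comparison_form(key)
    hits = [(p, None) for p in parts if comparison_form(p) == form]
    if not hits:
        # Try the lost prefix only when nothing matched directly.
        for part in parts:
            split = split_prefix(part)
            if split and comparison_form(split[1]) == form:
                hits.append((part, split[0]))
    if len(hits) == 1:
        part, prefix = hits[0]
        return {"status": "matched", "part": part, "prefix_dropped": prefix}
    # No hits or several: match nothing and report every candidate.
    status = "ambiguous" if hits else "unmatched"
    return {"status": status, "candidates": [p for p, _ in hits]}


def propose_zero_padding(key: str, other_side: list) -> list:
    """Rung 4: list padded variants that exist; never pad blindly."""
    key = key.strip()
    if not key.isdigit():
        return []
    return [k for k in other_side
            if k.isdigit() and len(k) > len(key)
            and k.lstrip("0") == key.lstrip("0")]
```

`match_part("4471B", ["PN-4471-B"])` matches and names `PN` as the dropped
prefix. Add `AX-4471-B` to the list and it returns both as candidates instead.
Rung 4 returns a list to propose, not a match.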

### Two hard rules

**Compare on the normalized form; store and display the original.** The
consolidated dataset carries the source system's own identifier verbatim
alongside the normalized key. A plant person searching for `PN-4471-B` in their
own vocabulary must find it. Never overwrite a source identifier with a
normalized one.

**Every normalization applied is logged and reportable.** The data quality report
names each rule that fired, how many records it touched, and an example of the
before and after. A silent normalization is indistinguishable from a bug, and the
first time a total looks wrong this log is the only way to tell them apart.
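
Both rules can be held in one pass: the source identifier goes in a `_verbatim`
column beside the normalized key, and each rule counts itself as it fires. A
minimal sketch covering rungs 1 to 3, without the lost-prefix case. The rule
names and the log layout are assumptions.

```python
import re

# Assumption: hypothetical rule names, listed in ladder order.
RULES = [
    ("trim", str.strip),
    ("case", str.upper),
    ("punctuation", lambda s: re.sub(r"[-_]", "", s)),
]


def normalize_rows(rows: list, key: str):
    """Return (rows with a normalized and verbatim pair, log of rules fired)."""
    out, log = [], {}
    for row in rows:
        value = row[key]
        for name, rule in RULES:
            after = rule(value)
            if after != value:
                # Keep the first before/after pair as the rule's example.
                entry = log.setdefault(
                    name, {"records": 0, "example": (value, after)})
                entry["records"] += 1
            value = after
        # Copy the row so the source identifier stays verbatim.
        # The pair is <key> (normalized) and <key>_verbatim (source value).
        out.append({**row, key: value, f"{key}_verbatim": row[key]})
    return out, log
```

A rule that changed nothing never enters the log, so the report lists only the
rules that fired.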

### Revision data is preserved, never discarded

When rung 5 fires, the revision that was stripped goes into its own column and
the report states that revision data existed on one side only. Stripping it to
make the join work is correct; losing it is not.
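
Treating rung 5 as a split rather than a delete keeps the revision. A minimal
sketch, assuming the suffix is written as `Rev` followed by a space or a period;
other spellings would need their own pattern. The function and field names are
hypothetical.

```python
import re

# Assumption: the suffix reads "Rev 2", "rev. C" or similar, in any case.
REVISION = re.compile(
    r"^(?P<base>.+?)\s+rev(?:\.\s*|\s+)(?P<revision>\w+)$", re.IGNORECASE)


def split_revision(key: str):
    """Return (base key, revision or None)."""
    found = REVISION.match(key.strip())
    if found is None:
        return key.strip(), None
    return found["base"], found["revision"]


def propose_rung5(left: str, right: str):
    """Describe a rung 5 match, or return None when the rung does not fire."""
    left_base, left_rev = split_revision(left)
    right_base, right_rev = split_revision(right)
    if left_base != right_base or (left_rev is None and right_rev is None):
        return None
    return {
        "base": left_base,
        "left_revision": left_rev,
        "right_revision": right_rev,
        # True when exactly one side carried a revision.
        "one_side_only": (left_rev is None) != (right_rev is None),
    }
```

The trailing `-B` in `4471-B` stays in the base key; only the `Rev 2` moves to
the revision column.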

## Date windows by entity

When the user narrows the join to the dates the sources overlap, the window does
not apply to every tab alike. Three kinds of record, three rules:

| Kind | Tabs | What the window does |
|---|---|---|
| **Activity** | `production_output`, `downtime_events`, `inspection_results`, `plan`, `operation_actuals` | Scoped to the overlap. A row outside it is Class 7 |
| **Open commitments** | Open `sales_orders` lines, open `production_work_orders` | **Kept by status, whatever their dates.** An open order is in scope until it closes. A sales order line that carries only a promised date and no order date is never out of window for lacking one |
| **Reference history** | `purchase_orders` and their receipts, `maintenance_work_orders`, `ncrs`, `lots` | Kept for a lookback before the window start: the Plant context's lookback if one is set, otherwise **180 days, stated as a default, not plant-set**. Labeled as history in the report and never counted in the window's totals |

Closed commitments (a shipped sales order, a closed production work order) are
activity, scoped by their own ship or close date. Never put a record in Class 7
because the narrowing removed the history that explains it. A material receipt
from before the window is how a heat is traced to the production work orders it
fed, and a repair from June is how an August breakdown is read.
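
The three rules reduce to one placement decision per row. A minimal sketch,
assuming both window ends are inclusive, that the caller passes the close or
ship date for a closed commitment, and that history rows dated inside the window
are also labeled history. The function name and return labels are hypothetical.

```python
from datetime import date, timedelta

ACTIVITY = {"production_output", "downtime_events", "inspection_results",
            "plan", "operation_actuals"}
COMMITMENTS = {"sales_orders", "production_work_orders"}
HISTORY = {"purchase_orders", "maintenance_work_orders", "ncrs", "lots"}
DEFAULT_LOOKBACK_DAYS = 180  # a default, not plant-set


def place(tab: str, row_date, start: date, end: date,
          is_open: bool = False, lookback_days=None) -> str:
    """Say how the window treats one row (labels are hypothetical)."""
    if tab in COMMITMENTS and is_open:
        return "kept_open"  # decided by status; row_date may be None
    if tab in HISTORY:
        days = DEFAULT_LOOKBACK_DAYS if lookback_days is None else lookback_days
        # Assumption: history runs from the lookback start to the window end.
        if start - timedelta(days=days) <= row_date <= end:
            return "history"
        return "outside_lookback"
    if tab in ACTIVITY or tab in COMMITMENTS:
        # Closed commitments fall through to the activity rule.
        return "in_window" if start <= row_date <= end else "class_7"
    raise ValueError(f"no window rule for tab {tab!r}")
```

The status test comes before any date is read, so an open line with no order
date cannot fall out of the window.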

## Integrity checks

Run these in code, on every row, after the join. A failure is a named value in
the row's `integrity_flags`, per `../../../shared/contracts/consolidated-dataset.md`.
No flag is a mismatch class and none is fixed silently; each is counted in the
figures block and reported with example rows.

| Flag | Tab | Test | What happens |
|---|---|---|---|
| `sign_convention` | `sales_orders`, fulfillment rows | Every line of that record type from that source is negative. NetSuite writes sales order and item fulfillment line quantities as negative: stock leaving. Infor M3 writes them positive, so M3 rows never raise it | `qty` is the absolute value; the signed value stays in `qty_verbatim`; the rule is stated in the figures block, once per source. A demand total is never negative |
| `mixed_sign` | the same | Some lines of that record type are negative and some positive | No sign is changed and no total is computed for that record type until the plant says what the signs mean |
| `end_before_start` | `downtime_events` | `ended_at` is earlier than `started_at` | The stated duration is not trusted: the row's minutes are held out of every minutes total and the minutes ranking, the stoppage still counts as an event, and the exclusion is stated with the row |
| `duration_mismatch` | `downtime_events` | Stated duration differs from end minus start by more than a minute | Both figures shown. Minutes held out as above, until the plant says which is right |
| `ncr_part_differs` | `ncrs` | The NCR's part is not the part the ERP holds for the production work order it cites | The NCR's part label is not trusted for same-part history. Show both parts |
| `ncr_dated_before_wo` | `ncrs` | The NCR is dated before the first output recorded for the work order it cites | Show both dates. The NCR is not used to date the defect |
| `future_timestamp` | any | A created, last-modified or transaction date after the run time | The source's `as_of` is untrusted (`data-consolidate` Step 2). Due, promised and delivery dates are excluded from this test |
| `units_conflict` | any | Two units for one key, as in `data-consolidate` Step 5 | No total across them, no conversion |

A row can carry more than one flag.
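
The sign checks and the downtime checks show the pattern the other flags follow:
test, name the failure, hold the figure out rather than repair it. A minimal
sketch, reading the stated duration from the `duration_minutes` field. The
function names are hypothetical.

```python
from datetime import datetime, timezone


def sign_flag(quantities: list):
    """Flag all lines of one record type from one source."""
    negative = any(q < 0 for q in quantities)
    positive = any(q > 0 for q in quantities)
    if negative and positive:
        return "mixed_sign"
    if negative and all(q < 0 for q in quantities):
        return "sign_convention"
    return None


def demand_total(quantities: list):
    """Total absolute quantities, or None while the signs are mixed."""
    if sign_flag(quantities) == "mixed_sign":
        return None
    return sum(abs(q) for q in quantities)


def downtime_flags(row: dict) -> list:
    """Return every duration flag one `downtime_events` row raises."""
    flags = []
    elapsed = (row["ended_at"] - row["started_at"]).total_seconds() / 60
    if elapsed < 0:
        flags.append("end_before_start")
    # The stated duration is row["duration_minutes"].
    if abs(row["duration_minutes"] - elapsed) > 1:
        flags.append("duration_mismatch")
    return flags


def downtime_figures(rows: list) -> dict:
    """Count every stoppage; total minutes over unflagged rows only."""
    trusted = [r for r in rows if not downtime_flags(r)]
    return {
        "events": len(rows),
        "minutes": sum(r["duration_minutes"] for r in trusted),
        "rows_held_out": len(rows) - len(trusted),
    }


# Hypothetical row: ends before it starts, so it raises both flags.
swapped = {"started_at": datetime(2024, 8, 1, 9, 0, tzinfo=timezone.utc),
           "ended_at": datetime(2024, 8, 1, 8, 30, tzinfo=timezone.utc),
           "duration_minutes": 30}
```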

## Plant vocabulary

`onboarding` captures what this plant calls its join keys and its organizational
units: job versus work order versus traveler, cell versus line versus work
center. Every output uses the plant's words, not the canonical names in this file.

Read the plant's words from the `## Plant context` block's `Vocabulary` line for
the relevant site. If no profile exists, use these canonical names, say that they
are canonical rather than the plant's own, and ask once per session rather than
re-asking per output.
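
The fallback can be held in one object per session. A minimal sketch, assuming
the `Vocabulary` line has already been parsed into a mapping from canonical name
to plant word; the class, its methods and the notice wording are hypothetical.

```python
class SessionVocabulary:
    """Hypothetical helper: plant words, with a canonical fallback."""

    def __init__(self, plant_words=None):
        # Assumption: None means no profile exists for this site.
        self.plant_words = plant_words
        self.asked = False

    def word(self, canonical: str) -> str:
        """Return the plant's word, or the canonical name if it has none."""
        return (self.plant_words or {}).get(canonical, canonical)

    def notice(self):
        """Text to add to an output, or None when a profile exists."""
        if self.plant_words is not None:
            return None
        text = "Names are canonical, not the plant's own."
        if not self.asked:
            self.asked = True  # the question is asked once per session
            text += " What does the plant call them?"
        return text
```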

## Routings and operation actuals

These are the two inputs `quote-build` derives machine hours from. Neither is
keyed on a seventh identifier: a routing joins on part, an actuals row on
production work order and part. Work center is carried like a key, as a verbatim
and normalized pair, but it is mapped, not joined.

### Recognizing the files

Recognize each file by its header signature: case-insensitive, with punctuation
folded the way rung 3 folds a key. Column names vary by ERP; the meaning does not.

| File | Must carry | Usually also carries |
|---|---|---|
| Routing | a part number; an operation sequence (`op_seq`, `operation`, `oper no`); a work center or resource; a setup time; a run time per unit | revision, operation description, a time unit column, an as-of or effective date, an outside-processing flag |
| Operation actuals | a production work order; an operation sequence; a work center; hours booked (setup and run, or one lumped figure); a quantity completed | part number, closed date, unit of measure |

A file carrying a work order and hours but no operation sequence is a work
order cost file, not operation actuals. Name it as such and do not load it into
`operation_actuals`.
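
The signatures can be tested as sets of meanings rather than sets of column
names. A minimal sketch: `op_seq`, `operation`, `oper no`, `setup_hours` and
`run_min_per_unit` are header names this file uses, while every other alias, the
function names and the return labels are assumptions to extend per ERP.

```python
import re

# Folded header spellings per meaning. Assumption: illustrative, not complete.
ALIASES = {
    "part": {"part", "partnumber", "item"},
    "op_seq": {"opseq", "operation", "operno"},
    "work_center": {"workcenter", "resource"},
    "setup": {"setuphours", "setupmin"},
    "run_per_unit": {"runminperunit", "runhoursperunit"},
    "work_order": {"productionworkorder"},
    "run_booked": {"runhours"},
    "lumped": {"hours", "totalhours"},
    "qty": {"qtycompleted", "quantitycompleted"},
}


def meanings(headers: list) -> set:
    """Map raw headers to the meanings they carry."""
    folded = {re.sub(r"[^a-z0-9]", "", h.lower()) for h in headers}
    return {name for name, spellings in ALIASES.items() if folded & spellings}


def classify_file(headers: list) -> str:
    found = meanings(headers)
    # Hours booked: setup and run together, or one lumped figure.
    has_hours = "lumped" in found or {"setup", "run_booked"} <= found
    if "work_order" in found and has_hours:
        if "op_seq" not in found:
            return "work_order_cost"  # never loaded into operation_actuals
        if {"work_center", "qty"} <= found:
            return "operation_actuals"
    if {"part", "op_seq", "work_center", "setup", "run_per_unit"} <= found:
        return "routing"
    return "unrecognized"
```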

### Time units

Read the unit from the header (`setup_hours`, `run_min_per_unit`) or from a
unit column. **Never from the size of the number:** 0.12 is a plausible run
time in hours and in minutes. Where no unit is declared, the unit is
`undeclared` and the row is flagged.

Where the routing and the actuals for the same part and operation carry
different units, flag both rows and name both units. The dataset holds each
value as its source wrote it. Minutes to hours is an exact conversion, but it is
still not applied to the dataset: the flag is there so a person sees two units,
and a silently harmonized column hides that the sources disagreed.
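
One way to enforce this is to give the unit reader no access to the value. A
minimal sketch, assuming a short list of unit spellings, that `min` means
minutes, and that the header is read before the unit column. The function names
and the note wording are hypothetical.

```python
import re

# Assumption: recognized spellings; "min" is read as minutes.
UNIT_WORDS = {
    "hours": "hours", "hour": "hours", "hrs": "hours", "hr": "hours",
    "minutes": "minutes", "minute": "minutes", "mins": "minutes",
    "min": "minutes",
}


def unit_of(header: str, unit_cell=None) -> str:
    """Read the unit from the header, then the unit column; never the value."""
    for token in re.split(r"[^a-z]+", header.lower()):
        if token in UNIT_WORDS:
            return UNIT_WORDS[token]
    if unit_cell:
        return UNIT_WORDS.get(unit_cell.strip().lower(), "undeclared")
    return "undeclared"


def unit_note(routing_unit: str, actuals_unit: str):
    """Text for both rows when the units differ; no value is converted."""
    if routing_unit == actuals_unit:
        return None
    return f"routing in {routing_unit}, actuals in {actuals_unit}"
```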

### Work center to cell

Read the `Machine classes` table under `### Machining data` in the
`## Plant context` block. Its `Work centers` column lists the work centers in
each machine class, and `Cell` names the cell. Fill `cell` on both tabs from
it. A work center that appears in no row is listed in the report with `cell`
null. If the table is absent, every `cell` is null and the report says once that
the map is missing from the Plant context.
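
The fill might look like this. A minimal sketch, assuming the `Machine classes`
table is already parsed into dictionaries with `Work centers` as a list. Each
data row carries the dataset's `work_center` column. The function name
and note wording are also assumptions.

```python
def fill_cells(tabs: dict, machine_classes):
    """Return (tabs with `cell` filled, notes for the report)."""
    cell_of = {}
    # Assumption: None means the table is absent from the Plant context.
    for row in machine_classes or []:
        for work_center in row["Work centers"]:
            cell_of[work_center] = row["Cell"]

    # Unmapped work centers get None, which stands for null.
    filled = {
        name: [{**r, "cell": cell_of.get(r["work_center"])} for r in rows]
        for name, rows in tabs.items()
    }
    if machine_classes is None:
        # One note covers every tab.
        return filled, ["Work center to cell map missing from Plant context"]

    seen = {r["work_center"] for rows in tabs.values() for r in rows}
    unmapped = sorted(seen - set(cell_of))
    return filled, [f"No cell for work center {wc}" for wc in unmapped]
```

Passing both tabs in one call is what keeps the missing-map note to a single
line.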

### The backflush check

Run in code, over every actuals row, after the join:

1. **Against the routing.** Put actual run hours ÷ quantity completed and the
   routing's run standard in the same unit for this comparison only. Within 1%
   of each other: `probable_standard`.
2. **Against each other.** For each part and operation with two or more closed
   work orders, compare run hours per unit. Two or more within about 1% of each
   other: every one of them is `probable_standard`.

`confidence_reason` carries the figures: which work orders, the per-unit values,
the percentage apart. Every row that neither test flags is `recorded`. A lumped
figure with no setup and run split cannot be checked against a run standard; say
so in `confidence_reason` and leave it `recorded`.

**Probable, not proven.** The flag says the numbers look posted rather than
measured. The plant may know otherwise, and the report says what would settle
it: the operation's labor tickets, or the ERP's backflush setting for that
work center.
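
The two tests can be sketched together. Assumptions: the percentage is taken
against the larger value, the second test flags only the work orders that agree
with another, and a row with no completed quantity stays `recorded`. The field
names are the `operation_actuals` columns, where a lumped row has
`actual_run_hours` null (`None` here).

```python
from collections import defaultdict
from itertools import combinations

PER_HOUR = {"h": 1, "min": 60}


def pct_apart(a: float, b: float) -> float:
    # Assumption: measured against the larger of the two values.
    larger = max(a, b)
    return abs(a - b) / larger * 100 if larger else 0.0


def backflush_check(rows: list, standards: dict) -> list:
    """standards maps (part_number, op_seq) to (run time per unit, unit)."""
    hits, per_unit, closed = defaultdict(list), {}, defaultdict(list)
    for i, row in enumerate(rows):
        if row["actual_run_hours"] is None or not row["qty_completed"]:
            continue  # no run hours per unit to test
        per_unit[i] = row["actual_run_hours"] / row["qty_completed"]
        key = (row["part_number"], row["op_seq"])
        value, unit = standards.get(key, (None, None))
        if unit in PER_HOUR:
            # Test 1: converted to hours for this comparison only.
            standard = value / PER_HOUR[unit]
            gap = pct_apart(per_unit[i], standard)
            if gap <= 1:
                hits[i].append(f"{per_unit[i]:.4f} h vs routing "
                               f"{standard:.4f} h, {gap:.2f}% apart")
        if row["closed_date"]:
            closed[key].append(i)

    # Test 2: closed work orders for one part and operation, pairwise.
    for members in closed.values():
        for i, j in combinations(members, 2):
            gap = pct_apart(per_unit[i], per_unit[j])
            if rows[i]["production_wo"] != rows[j]["production_wo"] and gap <= 1:
                note = (f"{rows[i]['production_wo']} {per_unit[i]:.4f} h vs "
                        f"{rows[j]['production_wo']} {per_unit[j]:.4f} h, "
                        f"{gap:.2f}% apart")
                hits[i].append(note)
                hits[j].append(note)

    out = []
    for i, row in enumerate(rows):
        reason = "; ".join(hits[i])
        if row["actual_run_hours"] is None:
            reason = "lumped hours, no setup and run split: not checked"
        elif not row["qty_completed"]:
            reason = "no quantity completed: not checked"
        label = "probable_standard" if hits[i] else "recorded"
        out.append({**row, "actuals_confidence": label, "confidence_reason": reason})
    return out
```

A routing standard with an `undeclared` unit skips the first test here, since
there is no safe way to put it in hours.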
