# The eight mismatch classes

Load this when classifying join failures.

When two datasets are joined on a key, some rows find no partner. That is not a
nuisance to be counted; it is usually a real business problem in disguise. The
skill classifies every mismatch into one of the eight classes below and reports
each class separately, with counts **and example rows**.

**A count on its own is not a finding.** "312 mismatches" tells a plant person
nothing they can act on. "298 of them are one export covering three days the
other does not" tells them to re-run tomorrow.

---

## Check the date window first

**Class 7 is checked before any other class is reported.** A date-window
mismatch manufactures apparent mismatches across every key at once, and it
explains most large mismatch counts. Reporting format drift and orphan records
on top of an unnoticed window gap sends someone chasing problems that do not
exist.

Order of work: window overlap, then key shape, then genuine one-sided records.
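
A minimal sketch of that order for one unmatched activity record. The function
name `triage`, its parameters and the single sample rung are hypothetical; the
real ladder has more rungs than the one shown.

```python
from datetime import date


def triage(record_date, key, window, other_keys, shape_rungs):
    """Return the first explanation that fits an unmatched activity record."""
    start, end = window
    # 1. Window overlap: outside the intersection no partner is possible.
    if not start <= record_date <= end:
        return "date-window mismatch"
    # 2. Key shape: try each rung in order and stop at the first match.
    for label, normalize in shape_rungs:
        if normalize(key) in {normalize(k) for k in other_keys}:
            return label
    # 3. Nothing matched: left for the Class 1 versus Class 6 judgment.
    return "orphan or one-sided"


# Hypothetical one-rung ladder and window (the year is an assumption).
RUNGS = [("case and whitespace", lambda k: k.strip().casefold())]
AUGUST = (date(2026, 8, 1), date(2026, 8, 31))
```

Because the window test returns first, a record outside the overlap never
reaches the key-shape rungs and cannot inflate their counts.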

---

## Class 1 — Orphan record

**What it is.** A record references a key that does not exist on the other side
at all. A production record reports output against production work order
`WO-88213`, and no such work order exists in NetSuite.

**What it means.** One of three things, and they are very different: somebody ran
an unauthorized job, a work order was deleted after the fact, or the two exports
are from different dates.

**Detection.** Key is well-formed and no normalization rung produces a match.

**Proposed fix.** None automatic. This is a question, not a formatting problem.
Report the orphans with their quantities and dates, and state which of the three
explanations the surrounding evidence supports. Check the date window before
concluding anything.

**On routings: routing with no matching part.** No normalization rung matches
the routing's part number to the item master. The part was renamed, retired, or
never set up there. Report it as a *routing with no matching part*, with its
operations; there is no automatic fix. Never use it to quote a part it merely
looks like.
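
A minimal sketch of the detection rule, assuming records arrive as dicts. The
names `find_orphans` and `is_work_order`, and the `WO-` plus digits pattern for
a well-formed key, are assumptions for illustration.

```python
import re

# Assumed shape of a well-formed work order key, inferred from WO-88213.
WORK_ORDER = re.compile(r"WO-\d+")


def is_work_order(key):
    return WORK_ORDER.fullmatch(key.strip().upper()) is not None


def find_orphans(records, key_field, other_keys, rungs, well_formed):
    """Return whole records whose key is well-formed and matches on no rung."""
    exact = set(other_keys)
    # Normalize the other side once per rung.
    indexes = [(rung, {rung(k) for k in exact}) for rung in rungs]
    orphans = []
    for record in records:
        key = record[key_field]
        if not well_formed(key) or key in exact:
            continue
        if not any(rung(key) in index for rung, index in indexes):
            # Keep the full record so quantity and date reach the report.
            orphans.append(record)
    return orphans
```

The same function could test routings against the item master by passing the
part-number field and a part-number pattern. It only lists candidates; choosing
among the explanations still depends on the surrounding evidence.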

---

## Class 2 — Format drift

**What it is.** `PN-4471-B` versus `4471B` versus `4471_B`. Same part, different
prefix or punctuation.

**What it means.** Nothing about the business. It is the most common class by
volume and the least interesting.

**Detection.** Normalization ladder rungs 1–3 produce a match. A match that
rungs 1–2 produce on their own is Class 5, not this class.

**Proposed fix.** Apply the punctuation and case normalization, with the
normalization shown.
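
A minimal sketch that matches the spellings above on one comparison
key. The names `drift_key` and `show_drift` are hypothetical. A lost part
prefix collapses only where exactly one part on the `parts` tab matches once
its prefix is dropped, and the prefix is named; where two or more parts would
match, nothing is matched and every candidate is reported.

```python
import re


def drift_key(key):
    """Trim, case-fold, keep only alphanumerics."""
    folded = key.strip().casefold()
    return "".join(ch for ch in folded if ch.isalnum())


def show_drift(key, parts):
    """Return (matches, candidates), each entry (original, partner, normalized, prefix)."""
    normalized = drift_key(key)
    matches = [
        (key, part, normalized, None)
        for part in parts
        if drift_key(part) == normalized
    ]
    if matches:
        return matches, []
    candidates = []
    for part in parts:
        found = re.match(r"\s*([A-Za-z]+)[-_](.+)", part)
        if found and drift_key(found.group(2)) == normalized:
            candidates.append((key, part, normalized, found.group(1)))
    if len(candidates) == 1:
        return candidates, []
    return [], candidates  # two or more would match: report all, match none


print(show_drift("4471B", ["PN-4471-B"]))  # ([('4471B', 'PN-4471-B', '4471b', 'PN')], [])
```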

---

## Class 3 — Leading-zero loss

**What it is.** `00451` became `451` because a system exported to CSV and a
spreadsheet stripped the zeros on open.

**What it means.** A tooling artifact, extremely common, and not a data entry
problem.

**Detection.** Rung 4: test whether a zero-padded variant of the short key
exists on the other side. Do not pad blindly; only claim the class when the
padded partner is actually present.

**Proposed fix.** Restore the padding to the source-of-truth width. Report the
width used.
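
A minimal sketch of the rung 4 test, assuming purely numeric keys. The name
`padded_partners` is hypothetical. Candidate widths come from the
source-of-truth keys themselves, so nothing is padded blindly.

```python
def padded_partners(short_key, truth_keys):
    """Return (padded key, width) for each padded variant actually present."""
    if not short_key.isdigit():  # assumption: only numeric keys lose zeros
        return []
    truth = set(truth_keys)
    found = []
    for width in sorted({len(k) for k in truth}):
        if width > len(short_key):
            candidate = short_key.zfill(width)
            if candidate in truth:
                found.append((candidate, width))
    return found


print(padded_partners("451", ["00451", "00452"]))  # [('00451', 5)]
```

An empty list means the class is not claimed. More than one entry means the
width is ambiguous, which is worth showing to the user rather than resolving
silently.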

---

## Class 4 — Revision suffix mismatch

**What it is.** `4471-B` versus `4471-B Rev 2`. The part is the same; the
revision is additional information carried on one side only.

**What it means.** One system tracks revision on the identifier and the other
does not.

**Detection.** Rung 5: a match appears once the revision suffix is stripped.

**Proposed fix.** Strip and match, preserve the stripped revision in its own
column, and report that revision data existed on one side only. Never discard it.
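
A minimal sketch of strip-and-preserve, assuming the suffix is written as
`Rev` followed by a space and a token, as in the example. The function names,
the pattern and the `key` and `revision` output fields are hypothetical.

```python
import re

# Assumed suffix form: " Rev 2" or " Rev. 2" at the end of the key.
REVISION = re.compile(r"\s+rev\.?\s+(\w+)$", re.IGNORECASE)


def split_revision(key):
    """Return (base key, revision), with revision None when absent."""
    key = key.strip()
    match = REVISION.search(key)
    if match is None:
        return key, None
    return key[: match.start()], match.group(1)


def match_without_revision(key, other_keys):
    """Match on the base key and carry the revision in its own field."""
    base, revision = split_revision(key)
    if revision is not None and base in other_keys:
        return {"key": base, "revision": revision}
    return None
```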

**On routings: routing revision mismatch, no automatic fix.** A routing
written for revision 1, read against a drawing at revision 2, matches once the
suffix is stripped, and that match is exactly the mistake. A routing is the
operation list for one revision; a later revision may have tightened a
tolerance that adds an operation. Report it as a *routing revision mismatch*:
which revision the routing is for, which revision is being quoted or is
current, and what the drawing's revision history says changed where it is
available. The routing stays on the `routings` tab, marked `revision_mismatch`;
`quote-build` shows it as superseded and never prices from it. A routing with
no revision at all is neither a mismatch nor a match: report it as
revision-unknown and never assume it is current. `quote-build` may use it only with
that label on every line it touches.
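
The three routing outcomes can be sketched as a small decision. The
`revision_mismatch` and revision-unknown labels come from the rule above; the
function names and the `match` label are hypothetical.

```python
def routing_status(routing_rev, quoted_rev):
    """Compare a routing's revision with the revision being quoted."""
    if routing_rev is None:
        return "revision-unknown"  # never assumed current
    if routing_rev != quoted_rev:
        return "revision_mismatch"
    return "match"  # hypothetical label for the agreeing case


def pricing_rule(status):
    """Return (may price from it, label required on every line it touches)."""
    if status == "revision_mismatch":
        return False, None  # shown as superseded, never priced from
    if status == "revision-unknown":
        return True, "revision-unknown"
    return True, None
```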

---

## Class 5 — Case and whitespace

**What it is.** Trailing spaces and inconsistent capitalization, usually from a
manual export or a hand-maintained sheet.

**Detection.** Rungs 1–2 produce a match.

**Proposed fix.** Trim and case-fold for comparison.
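
A minimal sketch, with hypothetical names, assuming rungs 1–2 are the trim and
the case-fold. The folded value is used only to compare; the partners are
returned as originally written.

```python
def comparison_key(key):
    """Trim surrounding whitespace and case-fold (assumed rungs 1 and 2)."""
    return key.strip().casefold()


def case_whitespace_partners(key, other_keys):
    """Return keys that differ from `key` only by case or outer whitespace."""
    target = comparison_key(key)
    return [k for k in other_keys if k != key and comparison_key(k) == target]


print(case_whitespace_partners("4471-b  ", ["4471-B"]))  # ['4471-B']
```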

---

## Class 6 — Genuine one-sided record

**What it is.** A part in the ERP that has never been produced. A machine in
the CMMS that appears in no production record. A supplier with no purchase orders
in the window.

**What it means.** Usually nothing wrong at all. An item master legitimately
contains parts that are not currently running.

**Detection.** Key is well-formed, no normalization produces a match, and the
absence is consistent with the record's own type and dates.

**Proposed fix.** None. **Report, do not alarm.** Distinguish this class clearly
from Class 1, because an orphan is a problem and a one-sided record generally is
not, and conflating them makes the whole report look like noise.

**Unless another source contradicts it.** A closed production work order with
no MES output is one-sided; the same work order cited on an NCR, on inspection
rows or by a lot was plainly run, and its parts were plainly made. Check for
that evidence before reporting a record as nothing wrong. Where it exists, the
record stays in Class 6 and carries `contradicted_by`, naming the source and the
record (`quality_ncrs.csv NCR-2026-0141`). Consumers route it as an exception,
*"one-sided, contradicted by NCR-2026-0141"*, never to "Checked, nothing
wrong". Only evidence of the missing activity itself contradicts: downtime or
maintenance on a machine with no production does not.
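
A minimal sketch of the contradiction check and the routing that follows from
it. `contradicted_by` and the two output phrases come from the text, and
`mismatch_class` from the consolidated dataset contract; the function names,
the evidence fields and the `kind` values are assumptions.

```python
# Assumed kinds that prove the missing activity happened.
# Downtime and maintenance are deliberately absent.
ACTIVITY_EVIDENCE = {"ncr", "inspection", "lot"}


def annotate_one_sided(key, evidence):
    """Keep the record in Class 6 and name the contradicting source and record."""
    record = {"key": key, "mismatch_class": 6}
    record["contradicted_by"] = next(
        (
            f"{e['source']} {e['record']}"
            for e in evidence
            if e["key"] == key and e["kind"] in ACTIVITY_EVIDENCE
        ),
        None,
    )
    return record


def route(record):
    """Route contradicted records as exceptions, naming the citing record."""
    citation = record.get("contradicted_by")
    if not citation:
        return "Checked, nothing wrong"
    record_id = citation.rsplit(" ", 1)[-1]
    return f"one-sided, contradicted by {record_id}"
```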

---

## Class 7 — Date-window mismatch

**What it is.** The production export covers 1–31 August; the ERP pull covers
1 August to 3 September. Records in the non-overlapping days have no possible
partner.

**What it means.** A coverage problem, not a data problem.

**Detection.** Compare each source's coverage window before joining. Any
**activity** record whose date falls outside the intersection is this class,
not any other. Open commitments and reference history are not windowed the
same way, and falling outside the intersection never puts them in this class: see
`join-keys.md`, *Date windows by entity*.

**Proposed fix.** Two options, and the user chooses: narrow the join to the
overlapping window, or wait for the next export and re-run. Report the
overlapping window explicitly either way, because every total below it is scoped
to that window.

**Check this first.** Per `../../../shared/absent-is-not-zero.md`, sources whose
windows do not overlap meaningfully are not joined at all.
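
A minimal sketch of the window check using the August example. The function
names, the `kind` and `date` fields and the year are assumptions. It handles
only the empty-overlap case; what counts as a meaningful overlap is left to the
shared rule.

```python
from datetime import date


def overlap(a, b):
    """Intersect two inclusive (start, end) windows; None means do not join."""
    start, end = max(a[0], b[0]), min(a[1], b[1])
    return (start, end) if start <= end else None


def outside_window(records, window):
    """Return activity records outside the overlap; other kinds are exempt."""
    start, end = window
    return [
        r for r in records
        if r["kind"] == "activity" and not start <= r["date"] <= end
    ]


# Windows from the example above; the year 2026 is assumed.
production = (date(2026, 8, 1), date(2026, 8, 31))
erp = (date(2026, 8, 1), date(2026, 9, 3))
shared = overlap(production, erp)  # 1 to 31 August; 1 to 3 September is uncovered
```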

---

## Class 8 — Duplicate key

**What it is.** The same production work order appearing twice with different
quantities. The same lot number on two different parts.

**What it means.** One of three things: a genuine duplicate that needs deleting,
a corrected record that was appended rather than replaced, or two systems using
the same number space for different things.

**Detection.** Key appears more than once on a side where it should be unique.
**Unique means unique at the tab's grain**, per the contract: on
`production_output` that is production work order, shift and production day.
The same work order on two shifts is two legitimate rows, not a duplicate.
Count a duplicate by the rows that collide at the grain, from the query. If
WO-88201 has three rows, the two on the 07:00 shift (509 and 480 good) are the
duplicate; the 95 on the 23:00 shift is its own shift.
Say both: how many rows the key has, and how many collide.

**Proposed fix.** **None automatic, ever. Never silently pick one.** Surface both
rows with their full values and let the user say which is real. Summing them and
picking the larger are both wrong, and both are invisible once done.
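
A minimal sketch of counting at the grain, using the WO-88201 rows. The
function name `collisions` and the placeholder production day are
assumptions; the quantities and shifts are the ones in the example.

```python
from collections import defaultdict

# The production_output grain: production work order, shift and production day.
GRAIN = ("production_wo", "shift", "production_day")


def collisions(rows, grain=GRAIN):
    """Return groups of full rows that share the same value at the grain."""
    groups = defaultdict(list)
    for row in rows:
        groups[tuple(row[field] for field in grain)].append(row)
    # No summing and no picking: every colliding row is returned intact.
    return [group for group in groups.values() if len(group) > 1]


# "D1" is a hypothetical production day shared by all three rows.
rows = [
    {"production_wo": "WO-88201", "shift": "07:00", "production_day": "D1", "qty_good": 509},
    {"production_wo": "WO-88201", "shift": "07:00", "production_day": "D1", "qty_good": 480},
    {"production_wo": "WO-88201", "shift": "23:00", "production_day": "D1", "qty_good": 95},
]
colliding = sum(len(group) for group in collisions(rows))
print(f"{len(rows)} rows, {colliding} collide")  # 3 rows, 2 collide
```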

---

## Reporting shape

Every class that fired gets its own block in the data quality report:

- The class name in plain language, not the class number
- How many records it affects, and how many records would join if the fix were applied
- Two or three real example rows, before and after
- The proposed correction, or an explicit statement that this class has no automatic fix
- What it means for the plant, in one line
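
One way the five items above could be rendered as a block. The function name
`render_block`, its parameters and the line wording are hypothetical. It
refuses to emit a block with no example rows, because a count on its own is
not a finding.

```python
def render_block(name, affected, would_join, examples, fix, meaning):
    """Render one class block; `examples` holds (before, after) pairs."""
    if not examples:
        raise ValueError("a count without example rows is not a finding")
    lines = [name, f"Affects {affected} records; {would_join} would join if fixed"]
    # Cap at three example rows, each shown before and after.
    lines += [f"  {before} -> {after}" for before, after in examples[:3]]
    # fix=None becomes an explicit statement rather than a blank line.
    lines.append(f"Fix: {fix}" if fix else "Fix: no automatic fix for this class")
    lines.append(f"Meaning: {meaning}")
    return "\n".join(lines)
```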
