---
name: design-space-explore
description: "Generates a batch of CAD variants directly in Autodesk Fusion by applying changed parameters to an engineer's existing model, never designing from scratch and never overwriting the base. Checks first whether the parameters the engineer wants to vary actually drive the model's geometry, and stops rather than generating garbage if they don't. Confirms the variant count with the engineer before generating anything. Captures mass, volume, bounding box and every other model-computed property per variant, and hands the batch off in the shape trade-study-report consumes — it does not run analysis itself. Use when someone says \"explore the design space,\" \"generate variants,\" \"try different wall thicknesses,\" \"run a parameter sweep,\" or \"vary this and see what happens.\""
compatibility: "Requires Autodesk Fusion (desktop, with the document open). There is no other CAD backend and no file-only path — without Fusion connected, the skill reports exactly what is needed rather than running degraded. Never overwrites the base model."
---

# Design Space Explore

An engineering team designing a part rarely has one answer. They have a
**design space** — a range of possible designs bounded by what they're
allowed to vary (wall thickness, rib count, hole pattern, material) and what
the part must satisfy (envelope, mass, load, cost, manufacturability).
Modeling one design at a time, by hand, means evaluating three to five
options and picking the best of a small set. This skill generates many at
once, directly in the CAD tool the engineer already has open.

**It does not design from scratch.** It takes a model the engineer already
has and generates variants of it — that constraint is what makes the output
trustworthy and reviewable rather than a pile of new geometry nobody asked
for.

**It does not run analysis.** It produces the variants and the manifest
describing them, so that an analysis tool or a person can evaluate each one
and return results for `trade-study-report` to consume.

**Quick start**

```
→ Connect: Fusion, with the base model open in the desktop app
→ Read the model's parameters. A requested one doesn't drive geometry? Stop and say so
→ Confirm the variant plan: parameters, ranges, step, and the resulting count
→ Generate. Verify each variant regenerated; failures at range extremes are expected
→ Capture per-variant properties: parameter values, mass, volume, bounding box
→ Produce the manifest in the shape trade-study-report consumes
→ Never touch the base model. Variants are new documents or configurations, clearly named
```

---

## Inputs

| Input | Source | Form |
|---|---|---|
| The base model | Fusion (open desktop document) | Live CAD connection |
| Parameters to vary, with ranges | Engineer, in conversation | Conversation |
| Constraints | Engineer, in conversation, and the trade study definition | Conversation / document |
| Trade study targets and criteria | `trade-study-report` definition, or a document in M365 | Document |
| Prior variants and results | M365 | Documents |

---

## Workflow

### Step 1 — Connect to the CAD environment

One implementation, Fusion, behind one interface. Read
`reference/cad-adapter.md` for the interface and the connector behaviors that
break a naive script.

- **Fusion** — desktop only, and acts on the open document via command-based
  operations on live geometry. There is no server-side fetch path; if the
  document is not open on the user's machine, there is nothing to act on.

Record the backend as `cad_backend` on the manifest, so a second CAD
connector drops in later without a contract change.
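
A minimal sketch of that separation, assuming a two-member interface.
`cad_backend`, its value `"fusion"` and the `variants` key come from the
manifest contract; `CadAdapter`, `FakeFusionAdapter`, `has_open_document` and
`start_manifest` are hypothetical, and `reference/cad-adapter.md` defines the
real interface.

```python
from typing import Protocol


class CadAdapter(Protocol):
    """Hypothetical interface; not the one in reference/cad-adapter.md."""

    backend_name: str

    def has_open_document(self) -> bool: ...


class FakeFusionAdapter:
    """Hypothetical stand-in for the connector; makes no real CAD calls."""

    backend_name = "fusion"

    def __init__(self, document_open: bool) -> None:
        self._document_open = document_open

    def has_open_document(self) -> bool:
        return self._document_open


def start_manifest(adapter: CadAdapter) -> dict:
    """Refuse to start without an open document; otherwise record the backend."""
    if not adapter.has_open_document():
        raise RuntimeError("Needs Fusion desktop with the base model open.")
    return {"cad_backend": adapter.backend_name, "variants": []}


print(start_manifest(FakeFusionAdapter(document_open=True)))
```

The manifest code reads `cad_backend` from the adapter, so a new backend means
a new adapter class and a new `cad_backend` enum value.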

### Step 2 — Read the parameter set, and check what actually drives it

**This check runs before any variant is planned or generated, because it
covers the single biggest practical risk in the skill.** A parametric model
is built from driving dimensions: change `wall_thickness` and the geometry
regenerates. Many real production models are not properly parametric, and
automated variant generation does not work on those.

Read the model's parameters and report which ones are actually driving
geometry. **Where a parameter the engineer wants to vary is not a driving
dimension, stop and say so** rather than generating variants that silently
ignore it. Read `reference/parametric-check.md`.
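
One way to test this, as a sketch rather than the procedure in
`reference/parametric-check.md`, is a perturbation check: nudge each requested
parameter on a scratch copy and see whether any measured property moves.
`non_driving`, `measure`, `toy_measure`, `rib_height`, the plate size and the
1% nudge are all hypothetical.

```python
import math
from typing import Callable, Mapping, Sequence

# Hypothetical: regenerates a scratch copy (never the base) and measures it.
Measure = Callable[[Mapping[str, float]], Sequence[float]]


def non_driving(
    base: Mapping[str, float],
    wanted: Sequence[str],
    measure: Measure,
    nudge: float = 0.01,  # assumed 1% perturbation
) -> list[str]:
    """Return requested parameters that are missing or change no measurement."""
    reference = measure(base)
    flagged = []
    for name in wanted:
        if name not in base:
            flagged.append(name)
            continue
        value = base[name]
        # Scaling zero does nothing, so use an absolute nudge in that case.
        nudged = value * (1 + nudge) if value else nudge
        trial = measure({**base, name: nudged})
        if all(math.isclose(a, b, rel_tol=1e-9) for a, b in zip(reference, trial)):
            flagged.append(name)
    return flagged


def toy_measure(params: Mapping[str, float]) -> Sequence[float]:
    """Hypothetical plate volume: only wall_thickness drives it."""
    return (100.0 * 50.0 * params["wall_thickness"],)


base_params = {"wall_thickness": 2.0, "rib_height": 5.0}
print(non_driving(base_params, ["wall_thickness", "rib_height"], toy_measure))
# ['rib_height']
```

A non-empty result means stop and report. A flag is evidence, not proof: a
parameter that only moves a hole can leave volume unchanged, and an integer
parameter such as rib count needs a whole-number step instead of a 1% nudge.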

### Step 3 — Confirm the variant plan

Before generating anything, confirm which parameters, which ranges, which
step or sampling strategy, and **the resulting variant count, stated
plainly.**

**Generating 200 variants nobody asked for is the obvious failure.** Five
parameters at five values each is 3,125 combinations — show the count and
get an explicit yes before the batch runs. Read
`reference/variant-generation.md`.
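
A minimal sketch of the count, assuming a full-factorial sweep where every
value of every parameter is combined with every other. The helper names and
the example ranges are hypothetical; a sampling strategy would have its own
count.

```python
import math
from typing import Mapping, Sequence


def sweep(start: float, stop: float, step: float) -> list[float]:
    """Hypothetical helper: values from start to stop inclusive."""
    # The small epsilon keeps float error from dropping the final value.
    n = math.floor((stop - start) / step + 1e-9) + 1
    return [round(start + i * step, 9) for i in range(n)]


def variant_count(plan: Mapping[str, Sequence[float]]) -> int:
    """Full-factorial count: the product of the number of values per parameter."""
    return math.prod(len(values) for values in plan.values())


# Hypothetical ranges: 5 thicknesses x 4 rib counts.
plan = {"wall_thickness": sweep(1.5, 3.5, 0.5), "rib_count": sweep(2, 8, 2)}
print(variant_count(plan))  # 20

# Five parameters at five values each.
print(variant_count({f"p{i}": sweep(1, 5, 1) for i in range(5)}))  # 3125
```

The count needs only the list lengths, so it can be shown before a single CAD
call is made.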

### Step 4 — Generate, and verify each one

Apply each confirmed parameter set to a copy of the existing model. After
each, verify the model regenerated without error. The sequence (open, save as
new, apply, check the base is untouched) is in
`reference/adapt-prior-model.md`, the same mechanism `rfq-to-quote` uses to
adapt a prior part's model.

**A failed regeneration is expected, not a bug.** Self-intersecting geometry
and features that fail to rebuild at a range extreme are routine and do not
abort the batch. Report each failure per variant, naming what failed.
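
A minimal sketch of that loop, assuming a `build` callable that saves a copy,
applies the parameters and returns a document reference. `RegenerationError`,
`build`, `toy_build` and the 1.0 failure threshold are hypothetical, not
Fusion API names; the status values and field names follow the manifest
contract.

```python
import itertools
from typing import Callable, Mapping, Sequence


class RegenerationError(Exception):
    """Hypothetical: raised when one variant fails to rebuild."""


def generate(
    plan: Mapping[str, Sequence[float]],
    build: Callable[[dict], str],
) -> list[dict]:
    """Build every combination; record rebuild failures and keep going."""
    results = []
    for combo in itertools.product(*plan.values()):
        params = dict(zip(plan, combo))
        try:
            document = build(params)
        except RegenerationError as exc:
            results.append({"parameter_values": params, "status": "regeneration_failed", "status_detail": str(exc)})
        else:
            results.append({"parameter_values": params, "status": "generated", "document_ref": document})
    return results


def toy_build(params: dict) -> str:
    """Hypothetical model that cannot rebuild below a 1.0 wall."""
    if params["wall_thickness"] < 1.0:
        raise RegenerationError("shell feature failed to rebuild")
    return f"doc-wall-{params['wall_thickness']}"


results = generate({"wall_thickness": [0.5, 2.0, 3.0]}, toy_build)
print([r["status"] for r in results])  # ['regeneration_failed', 'generated', 'generated']
```

Only the rebuild failure is caught. A connector-level fault still propagates
and stops the run, since it says nothing about the design space.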

### Step 5 — Capture per-variant properties

For each variant, record its parameter values, mass, volume, bounding box,
and any other property the model computed.

**A property the model could not compute is absent, not zero.** A variant
with no mass reading is unmeasured, not massless, and reporting it as zero
would win a lower-is-better weight criterion outright.
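
A small sketch of why, with `None` in the sample readings marking a property
the model could not compute. The `capture` helper, variant IDs and readings are
hypothetical, and the ranking stands in for what a downstream consumer might
do; this skill does not rank.

```python
from typing import Mapping, Optional


def capture(raw: Mapping[str, Optional[float]]) -> dict[str, float]:
    """Keep only computed properties; None marks an uncomputed one in this sample."""
    return {name: value for name, value in raw.items() if value is not None}


# Hypothetical readings: V2 has no mass.
variants = {
    "V1": capture({"mass": 1.8, "volume": 670.0}),
    "V2": capture({"mass": None, "volume": 720.0}),
    "V3": capture({"mass": 1.5, "volume": 555.0}),
}

# Wrong: defaulting to zero hands the win to the unmeasured variant.
wrong = min(variants, key=lambda vid: variants[vid].get("mass", 0.0))

# Right: rank only the variants that have a mass reading.
measured = [vid for vid in variants if "mass" in variants[vid]]
right = min(measured, key=lambda vid: variants[vid]["mass"])

print(wrong, right)  # V2 V3
```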

### Step 6 — Produce the handoff manifest

Write one row per variant (ID, parameter values, computed properties, status,
and document reference) per `../../shared/contracts/variant-manifest.md`, in
exactly the shape `trade-study-report` consumes.

**A failed or skipped variant stays in the manifest, never dropped.** A
dropped row is indistinguishable from a variant nobody considered, and the
trade study would then report a design space narrower than the one actually
explored.
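
A minimal sketch of how to make dropping a row impossible: iterate over the
planned variants, not over the successes. The function and values are
hypothetical; the field names and status strings follow the contract file,
which defines the full shape.

```python
from typing import Mapping


def manifest_rows(
    planned: Mapping[str, dict],
    outcomes: Mapping[str, dict],
    source_ref: str,
) -> list[dict]:
    """One row per planned variant, with the contract's field names."""
    rows = []
    for variant_id, params in planned.items():
        # A planned variant with no recorded outcome was never attempted.
        outcome = outcomes.get(
            variant_id, {"status": "skipped", "status_detail": "never attempted"}
        )
        rows.append({
            "variant_id": variant_id,
            "parameter_values": params,
            "properties": outcome.get("properties", {}),
            "status": outcome["status"],
            "status_detail": outcome.get("status_detail"),
            "document_ref": outcome.get("document_ref"),
            "source_ref": source_ref,
        })
    return rows


# Hypothetical batch: one failure, one success, one never attempted.
planned = {
    "V1": {"wall_thickness": 0.5},
    "V2": {"wall_thickness": 2.0},
    "V3": {"wall_thickness": 3.0},
}
outcomes = {
    "V1": {"status": "regeneration_failed", "status_detail": "shell feature failed to rebuild at a 0.5 wall"},
    "V2": {"status": "generated", "properties": {"mass": {"value": 1.8, "uom": "kg"}}, "document_ref": "doc-V2"},
}
rows = manifest_rows(planned, outcomes, "design-space-explore/2026-09-08/TS-2026-014")
print([(r["variant_id"], r["status"]) for r in rows])
# [('V1', 'regeneration_failed'), ('V2', 'generated'), ('V3', 'skipped')]
```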

### Step 7 — Never touch the base model

Variants are new documents or clearly named configurations of the base,
never a modification in place. State what was created, and where.
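
One possible untouched check, sketched under the assumption that the base's
state can be read out as plain data: fingerprint it before the batch and
compare afterwards. `fingerprint`, `make_variant` and the state layout are
hypothetical; `reference/adapt-prior-model.md` holds the actual sequence.

```python
import copy
import hashlib
import json


def fingerprint(state: dict) -> str:
    """Stable hash of a model's readable state (assumed JSON-serializable)."""
    return hashlib.sha256(json.dumps(state, sort_keys=True).encode()).hexdigest()


def make_variant(base: dict, changes: dict) -> dict:
    """Stand-in for save-as-new then apply: changes go to a deep copy only."""
    variant = copy.deepcopy(base)
    variant["parameters"].update(changes)
    return variant


# Hypothetical base state.
base = {"parameters": {"wall_thickness": 2.0, "rib_count": 4}}
before = fingerprint(base)
variant = make_variant(base, {"wall_thickness": 3.0})

if fingerprint(base) != before:
    raise RuntimeError("Base model changed: stop and report.")
```

The fingerprint only covers what was read into `state`, so it is as strong as
that readout is complete.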

---

## Approval gates

**Nothing generates without the variant plan being confirmed** — parameters,
ranges, and the resulting count, agreed before the batch runs. This is the
skill's one real chance to prevent a runaway job; a live CAD connection
generates 3,000 low-value variants exactly as easily as 30 good ones.
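
A minimal sketch of the gate, assuming a full-factorial plan: the
confirmation is tied to the exact plan that was shown, so editing a range
afterwards closes the gate again. `confirm`, `may_generate` and the example
values are hypothetical.

```python
import copy
import math
from typing import Optional


def confirm(plan: dict[str, list]) -> dict:
    """Hypothetical: call only after an explicit yes; snapshots what was agreed."""
    count = math.prod(len(values) for values in plan.values())
    return {"plan": copy.deepcopy(plan), "count": count}


def may_generate(plan: dict[str, list], confirmation: Optional[dict]) -> bool:
    """True only if this exact plan is the one that was confirmed."""
    return confirmation is not None and confirmation["plan"] == plan


plan = {"wall_thickness": [2.0, 2.5, 3.0], "rib_count": [2, 4]}
agreed = confirm(plan)
print(agreed["count"], may_generate(plan, agreed))  # 6 True

plan["rib_count"].append(6)  # the plan grows after the yes
print(may_generate(plan, agreed))  # False
```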

**The base model is never modified.** Every variant is a new document or a
clearly named configuration, so there is nothing to approve or roll back on
the original.

This skill does not run analysis and does not decide anything about the
trade study — it hands the manifest off. `trade-study-report` and the
engineer own what happens next.

---

## Output

**Every document this skill produces is printed in the reply, in full.**
Also saving a copy to a file is fine (Word or Excel per
`../../shared/replies.md`, never `.txt`); a file *instead of* the reply is
not. The person reads the reply, and every delimited block and outbound check
lives in it, so a document that exists only on disk has been neither seen nor
checked. **A record handed to another skill is saved and summarized, never
pasted as raw YAML**; memory blocks are written where the plant's memory
lives; and the name on an approval is asked for, never taken from the account.
All three follow `../../shared/replies.md`.

**The generated variants**, in the CAD system, consistently named and
traceable back to their parameter set.
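
A sketch of one naming scheme that meets both requirements. The pattern,
`variant_name` and the base name `bracket` are assumptions for illustration,
not a convention this skill mandates.

```python
from typing import Mapping


def variant_name(base: str, index: int, params: Mapping[str, float]) -> str:
    """Hypothetical pattern: base, zero-padded ID, then parameters sorted by name."""
    # Sorting makes the name independent of the order parameters were given in.
    suffix = "_".join(f"{name}-{value:g}" for name, value in sorted(params.items()))
    return f"{base}_V{index:03d}_{suffix}"


print(variant_name("bracket", 7, {"wall_thickness": 2.5, "rib_count": 4}))
# bracket_V007_rib_count-4_wall_thickness-2.5
```

With many parameters the name gets long; the ID alone, resolved through the
manifest, keeps the same traceability.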

**The variant manifest** — per
`../../shared/contracts/variant-manifest.md`: the parameters varied, the
parametric check result, and per variant its ID, parameter values, computed
properties, status, and document reference.

**The generation report** — what succeeded, what failed to regenerate and
why, what was skipped and why. Rendered in the house artifact style
(`../../shared/artifact-style.md`) when the batch is large enough to be worth
referring back to.

**The handoff package** — the manifest plus the generation report, ready for
an analysis tool or a person to evaluate and return results into, which
`trade-study-report` then consumes.

---

## Edge cases and failure modes

- **The base model isn't properly parametric** — the most likely real-world
  blocker. Detect and report before generating anything.
- **Fusion isn't open, or the customer uses Fusion's web client** — the
  connector cannot work at all. Detect and say so plainly; there is no
  server-side fetch path.
- **The connector replays an earlier script** — geometry nobody asked for
  appears, or read-only calls fail with "cannot modify." Stop and ask the user
  to restart Fusion; see `reference/cad-adapter.md`.
- **Geometry fails to regenerate at a range extreme** — expected. Report it
  per variant; do not abort the batch.
- **The parameter combination count explodes** — five parameters at five
  values each is 3,125 combinations. Always show the count and confirm before
  generating.
- **The model has external references or in-context relationships** —
  variant generation can break them. Detect and warn before generating.
- **CAD operations are slow** — this is a long-running batch, not a single
  blocking call. Report progress as the batch runs rather than staying silent
  until it finishes.
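
For the slow-operations case, a minimal sketch of per-variant progress
reporting. `run_batch`, the `build` and `report` callables and the message
format are hypothetical.

```python
from typing import Callable, Sequence


def run_batch(
    variant_ids: Sequence[str],
    build: Callable[[str], str],    # hypothetical: returns a status string
    report: Callable[[str], None],  # hypothetical: surfaces a line to the user
) -> dict[str, str]:
    """Build variants in order, reporting after each one finishes."""
    total = len(variant_ids)
    statuses = {}
    for done, variant_id in enumerate(variant_ids, start=1):
        statuses[variant_id] = build(variant_id)
        report(f"{done}/{total} {variant_id}: {statuses[variant_id]}")
    return statuses


run_batch(["V1", "V2"], build=lambda variant_id: "ok", report=print)
# 1/2 V1: ok
# 2/2 V2: ok
```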

---

## Degradation

**One CAD tool, on one platform.** The skill works for customers running
Fusion on the desktop, with no cloud path. There is no fallback CAD backend —
no connector currently reaches SolidWorks, Creo, NX or Inventor, so a customer
on any of those has no path to this skill at all. State that plainly rather
than letting a prospect discover it in a demo. Keep the
CAD-adapter layer regardless, so a CAD connector appearing later drops in
without a redesign.

**If Fusion is not available** — the skill cannot generate variants and says
so, naming exactly what is needed: Fusion desktop with the document open.
`trade-study-report` is unaffected — its manifest can be hand-authored by an
engineer with no CAD backend at all, per its own contract.

---

## Chain position

Not part of a named chain, but feeds `trade-study-report` directly — the
same producer-consumer relationship `breakdown-diagnosis` has with
`daily-production-report` in Chain 4.

**Metric.** Configurations evaluated per program; design cycle time.

---

## Reference files

| File | Load when |
|---|---|
| `reference/cad-adapter.md` | Step 1 — the backend behind the interface, and the connector behaviors to read before the first call |
| `reference/parametric-check.md` | Step 2 — always, before generating anything |
| `reference/variant-generation.md` | Steps 3 to 7 — confirming the plan, generating, and the manifest |
| `reference/adapt-prior-model.md` | Steps 4 and 7 — open the base, save as new, apply, confirm the base is untouched |
| `../../shared/contracts/variant-manifest.md` | On emit — the exact shape `trade-study-report` consumes |
