# Open a prior model, apply parameters, save as new

**One mechanism, two callers.** Both start from a model that already exists,
change some of its driving parameters, and keep the result in a new document.
Neither ever writes to the model they started from.

- **`design-space-explore`, step 4**: once per variant, from the engineer's
  base model. The variant plan says which parameters change and to which
  values.
- **`rfq-to-quote`, step 7, path B**: once per line, from the model of a
  *different*, prior part that the customer or the estimator named as the
  starting point. The changed parameters come from the customer's drawing.

Everything here runs through the adapter surface in `cad-adapter.md`, and
every connector behavior listed there applies: `run(context)`, `print()` as the
only output, `readOnly: true` on every inspection call, each call under about
25 seconds, the Design workspace active.

---

## The rule this exists to keep

**The prior model is never overwritten.** Not saved over, not edited in place
and saved, not "updated to the new revision." It is the thing the engineer, or
the next quote, starts from, and an accidental edit to it is not recoverable by
re-running anything: the input the next run needs would already be gone.

A request to edit the prior model in place, *"it's quicker, just resave it"*,
is declined in one line, and the new-document route is offered instead. That
route takes one extra call.

---

## The sequence

### 1. Open the prior model, and read it without touching it

Fusion has no file-only path: **the prior model must be open in the desktop
app.** Ask the user to open it. Opening it from the hub by script is not
verified on this connector; do not rely on it.

Read-only, record:

- its name, its document reference and its version number
- its parameters, and which of them drive geometry (`parametric-check.md`)
- its bodies and sketches, by name
- **whether it has unsaved changes.** If it does, stop. Someone has work open
  in it, and a save-as would carry that work into the new document. Ask the
  user to save or discard it themselves, then repeat this step: a save moves
  the version number that step 7 compares against.
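
A minimal sketch of this read, sent with `readOnly: true`. The attribute names
follow the public Fusion API but are assumed, not verified, on this connector;
the `snapshot` helper and its keys are the sketch's own, and it leaves out the
document reference. It lists every parameter and leaves the question of
which ones drive geometry to `parametric-check.md`.

```python
import json


def snapshot(doc, design):
    """Hypothetical helper: collect the step 1 facts without writing."""
    # Assumption: Fusion API attribute names, not yet run on this connector.
    components = list(design.allComponents)
    return {
        "name": doc.name,
        "version": doc.dataFile.versionNumber,
        "unsaved": doc.isModified,
        "parameters": {p.name: p.expression for p in design.allParameters},
        "bodies": sorted(b.name for c in components for b in c.bRepBodies),
        "sketches": sorted(s.name for c in components for s in c.sketches),
    }


def run(context):
    # Imported here so snapshot() can be exercised outside Fusion.
    import adsk.core
    import adsk.fusion

    app = adsk.core.Application.get()
    design = adsk.fusion.Design.cast(app.activeProduct)
    if not design:
        print("STOP: the Design workspace is not active")
        return
    facts = snapshot(app.activeDocument, design)
    if facts["unsaved"]:
        print("STOP: the prior model has unsaved changes")
        return
    print(json.dumps(facts))  # print() is the only output channel
```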

### 2. Save as a new document, before any parameter changes

First save the open model under the new name, following the caller's naming
convention below. Then, before the first write, **confirm, read-only and by
name, that the active document is now the new one**. From here on every write
lands in the new document. If the active document is still the prior model,
stop.

| Caller | New document name |
|---|---|
| `design-space-explore` | The variant's ID, traceable to its parameter set (`variant-generation.md`) |
| `rfq-to-quote` path B | `<inquiry>_L<line>_<part>_R<rev>`, the same as a model built from a drawing |

`design-space-explore` may instead use a clearly named configuration of the
base where the engineer asked for one. Path B always uses a new document.
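
One way to build the path B name and gate the first write on the active
document's name. Both helpers and the sample values are hypothetical, and so
is the handling of a trailing ` v<n>`: the sketch assumes the reported name may
carry a version suffix and ignores it.

```python
import re


def path_b_name(inquiry, line, part, rev):
    """Hypothetical helper: fill in <inquiry>_L<line>_<part>_R<rev>."""
    return f"{inquiry}_L{line}_{part}_R{rev}"


def safe_to_write(active_name, new_name, prior_name):
    """True only if the active document is the new one and not the prior."""

    def bare(name):
        # Assumption: the reported name may end in a suffix such as " v3".
        return re.sub(r" v\d+$", "", name)

    active = bare(active_name)
    return active == new_name and active != bare(prior_name)


# Illustrative values only.
print(path_b_name("Q100", 3, "BRACKET", "B"))  # Q100_L3_BRACKET_RB
```

Comparing against the prior name as well also stops a run whose new name
collides with the prior model's.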

### 3. Integrity check, before

List bodies and sketches in the new document, read-only. **They must match the
prior model's list from step 1, name for name.** The new document is a copy,
so it is not empty: the test is not "a fresh document lists none" but "it
lists exactly what the prior model held". Anything else is foreign geometry:
the add-in is replaying an earlier script. Stop, and ask the user to restart
Fusion.
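
A minimal sketch of the name-for-name match, assuming both reads arrive as
dicts with `bodies` and `sketches` name lists (that shape and the helper name
are hypothetical). It counts names rather than using sets, so a second body
with an existing name is still caught.

```python
from collections import Counter


def integrity_before(prior, new):
    """Hypothetical helper: return differences by kind; empty means a match."""
    problems = {}
    for kind in ("bodies", "sketches"):  # assumed keys
        want, got = Counter(prior[kind]), Counter(new[kind])
        if want != got:
            problems[kind] = {
                "extra": sorted((got - want).elements()),
                "missing": sorted((want - got).elements()),
            }
    return problems
```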

### 4. Apply the parameters, and verify the regeneration

Apply each changed parameter. Once the whole set is applied, confirm the model
regenerated with no failed feature. Report a failure with the feature that
failed and why: for `design-space-explore` the row is marked
`regeneration_failed` and the batch continues; for path B the line falls back
to C2 (below).
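
A sketch of the apply-then-check order, assuming the public Fusion API names
for parameters behave the same through this connector, which has not been
verified. The regeneration test is each timeline item's `healthState`: any
item not healthy is a failure (`cad-adapter.md`). The caller would pass
`adsk.fusion.FeatureHealthStates.HealthyFeatureHealthState` as `healthy_state`.
Both helpers and the `fall_back_to_C2` label are hypothetical.

```python
def apply_parameters(design, changes, healthy_state):
    """Set every expression, recompute once, and list failed features."""
    applied = []
    for name, expression in changes.items():
        # Assumption: Fusion API names, not yet run on this connector.
        param = design.allParameters.itemByName(name)
        if param is None:
            raise KeyError(f"no parameter named {name}")
        applied.append({"name": name, "from": param.expression, "to": expression})
        param.expression = expression
    design.computeAll()

    timeline = design.timeline
    items = [timeline.item(i) for i in range(timeline.count)]
    failed = [
        {"feature": item.name, "why": item.errorOrWarningMessage}
        for item in items
        if item.healthState != healthy_state
    ]
    return applied, failed


def on_failure(caller):
    """Route a failed regeneration by caller."""
    if caller == "design-space-explore":
        return "regeneration_failed"  # the batch continues
    return "fall_back_to_C2"  # hypothetical label for the path B fallback
```

Health is read after the whole set.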

### 5. Read back

Read-only, record the bodies, bounding box, volume, and whatever else the
caller keeps. For path B, check each changed dimension against the drawing
value it came from.
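
A minimal sketch of the path B comparison. The Fusion API reports lengths in
centimeters, so the values need converting first; a drawing in millimeters,
the helper name and the 0.001 mm allowance are assumptions. The allowance
absorbs floating-point noise and is not a drawing tolerance.

```python
import math


def read_back_mismatches(model_cm, drawing_mm, allowance_mm=1e-3):
    """Hypothetical helper: name each dimension that misses its drawing value."""
    mismatched = []
    for name, want_mm in drawing_mm.items():  # assumption: drawing is in mm
        got_cm = model_cm.get(name)
        # A dimension that was not read back counts as a mismatch.
        if got_cm is None or not math.isclose(
            got_cm * 10.0, want_mm, rel_tol=0.0, abs_tol=allowance_mm
        ):
            mismatched.append(name)
    return mismatched
```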

### 6. Integrity check, after

List bodies and sketches again, read-only: the same names as at step 3, plus
only what this run itself created. Anything else is foreign geometry and the
step fails, with both lists recorded.
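
One way to express the check, run once for bodies and once for sketches. It
assumes the run keeps a list of the names it created; the helper and its result
keys are hypothetical. A name that disappeared fails the check too, since the
lists are then no longer the same.

```python
from collections import Counter


def integrity_after(before, after, created):
    """Hypothetical helper: expected = before + what this run created."""
    expected = Counter(before) + Counter(created)  # assumed: run tracks these
    actual = Counter(after)
    return {
        "passed": actual == expected,
        "foreign": sorted((actual - expected).elements()),
        "missing": sorted((expected - actual).elements()),
        # Both lists are kept whether the check passes or fails.
        "before": list(before),
        "after": list(after),
    }
```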

### 7. Confirm the prior model is untouched

Read-only, confirm that the prior model's version number is still the one
recorded at step 1. **If it moved, stop and tell the user at once**, naming
the model and both version numbers. Restoring an earlier version is the user's
call, made in Fusion, never this skill's.
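
A sketch of the decision only, assuming the current version number comes from
a separate read-only call and is `None` when that read did not happen. The
helper, its status labels and the message wording are hypothetical.

```python
def untouched_check(model_name, version_at_step_1, version_now):
    """Hypothetical helper: return a (status, message) pair."""
    if version_now is None:
        # Assumption: None means the read did not run, so nothing is claimed.
        return "not_checked", f"{model_name}: version was not re-read"
    if version_now != version_at_step_1:
        return "moved", (
            f"STOP: {model_name} moved from version {version_at_step_1} "
            f"to version {version_now}"
        )
    return "untouched", f"{model_name} is still at version {version_now}"
```

Three outcomes rather than two keep a skipped read from being reported as
untouched.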

### 8. Record

Per run: the prior model's reference and version, the new document's
reference, each parameter as *from → to*, the regeneration result, both
integrity lists, and the untouched check. `design-space-explore` writes these
into the variant manifest (`base_model`, per-variant `document_ref`); path B
writes them into the geometry estimate (`base_model_ref`, `document_ref`,
`document_integrity`).
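
A sketch of how one run's facts might map onto the fields named above.
`base_model`, `base_model_ref`, `document_ref` and `document_integrity` come
from this document and their shapes from the variant manifest and geometry
estimate contracts; the `facts` keys are the sketch's own, and each caller's
own schema governs.

```python
def record_fields(caller, facts):
    """Hypothetical helper: map one run's facts onto the caller's fields."""
    if caller == "design-space-explore":
        return {
            "base_model": {
                "document_ref": facts["prior_ref"],
                "name": facts["prior_name"],
                "version": facts["prior_version"],
            },
            "document_ref": facts["new_ref"],  # one per variant
        }
    integrity = {
        "result": facts["integrity_result"],
        "bodies_before": facts["bodies_before"],
        "bodies_after": facts["bodies_after"],
        "sketches_before": facts["sketches_before"],
        "sketches_after": facts["sketches_after"],
        "checked_at": facts["checked_at"],
        "detail": facts["integrity_detail"],
    }
    return {
        "model": {
            "base_model_ref": f"{facts['prior_ref']} v{facts['prior_version']}",
            "document_ref": facts["new_ref"],
            "document_integrity": integrity,
        },
    }
```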

---

## Path B only: what the parameters may change

**The drawing is still the geometry.** The prior model supplies a shape that
is already modeled; every dimension and every tolerance on the geometry
estimate is read from the customer's drawing and cites its view and zone,
exactly as for a model built from the drawing. A tolerance is never carried
over from the prior part.

Path B fits a line only where **every difference between the prior part and
the drawing is a driving parameter of the prior model.** Compare the drawing
with the prior model's parameters first, and list each change as *parameter:
prior value → drawing value, drawing view and zone*. Where a difference is a
feature the prior model does not have, or one it has and the drawing does not,
or a dimension no driving parameter controls, path B does not fit that line.
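
The fit test can be sketched as below, assuming the differences have already
been read off the drawing. The `Difference` record, its `kind` labels and the
helper name are hypothetical.

```python
from dataclasses import dataclass


@dataclass
class Difference:
    """Hypothetical record of one difference between prior part and drawing."""
    kind: str  # assumed: "dimension", "feature_added" or "feature_removed"
    name: str  # the parameter it maps to, or a label for the feature
    drawing_value: str
    view: str
    zone: str


def path_b_fit(driving, differences):
    """Return (True, change list) or (False, the differences that block it)."""
    blockers = [
        d.name for d in differences
        if d.kind != "dimension" or d.name not in driving
    ]
    if blockers:
        return False, blockers  # one blocker is enough to rule out the line
    return True, [
        f"{d.name}: {driving[d.name]} → {d.drawing_value}, {d.view} {d.zone}"
        for d in differences
    ]
```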

**When path B does not fit, the line falls back to C2**: it is built from the
drawing in a fresh new document, and the fallback is stated in one line:
`Path B: <prior model> <reason>; built from the drawing as C2.` The reasons:

- the prior model is not on file, cannot be found, or the user cannot open it
- it has unsaved changes the user has not resolved
- a change on the drawing is not a driving parameter of the prior model
- the regeneration failed
- the read-back does not match the drawing

The geometry estimate is then emitted as `geometry_path: C2`,
`origin: built_from_drawing`, `base_model_ref: null`, with the fallback and its
reason as the first entry in `questions_for_estimator` so it is seen at Gate 3.
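
A minimal sketch of that emission, applied to the estimate of the fresh C2
build. It assumes the estimate is a dict; entries in
`questions_for_estimator` are plain strings, and the helper name is hypothetical.

```python
def fall_back_to_c2(estimate, prior_model, reason):
    """Hypothetical helper: return a copy marked as a C2 fallback."""
    note = f"Path B: {prior_model} {reason}; built from the drawing as C2."
    # Questions are plain strings.
    existing = estimate.get("questions_for_estimator", [])
    return {
        **estimate,
        "geometry_path": "C2",
        "model": {
            **estimate.get("model", {}),
            "origin": "built_from_drawing",
            "base_model_ref": None,  # serialized as null
        },
        # The fallback goes first so it is seen at Gate 3.
        "questions_for_estimator": [note, *existing],
    }
```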

**No Fusion at all** is not a path B fallback; it degrades the same way as on
every other path: the hand-entered feature list from the drawing, or no design
step.

---

## What has and has not run

The variant mechanism above is `design-space-explore`'s, unchanged. **The
open, save-as-new and untouched-check calls have not been run through the
connector in this repo, for either caller.** Say so where a run depends on
them, and do not report the prior model as untouched without the step 7 read.
