# One backend, one interface

Fusion is the CAD backend this plugin reaches today. Nothing downstream of
this file should have to know that: build to the adapter surface below, not to
Fusion's command set directly, so a second CAD connector drops in later as an
implementation rather than a rewrite.

Three callers use this file:

- **`design-space-explore`** — variants of an existing model. It reads
  parameters, applies parameter sets, reads properties and creates variant
  documents. **It never designs from scratch.**
- **`rfq-to-quote`, step 7** — the design step. Path C2 (a drawing) and path A
  (text specs) build an estimating model in a **new** document with the
  create-from-scratch calls below. Path B adapts a prior part's model with the
  same open, apply and save-as-new mechanism `design-space-explore` uses (see
  `adapt-prior-model.md`). Path C1 imports a customer's STEP file, which is
  **unverified**.
- **`quote-build`, the CAM path** — setups, operations, toolpaths and machining
  time on the model `rfq-to-quote` built and the estimator confirmed.

---

## Fusion — desktop, live geometry

Real-time modeling and command-based operations against **whatever design
is currently open in the desktop app.**

- **Desktop app only.** Does not work with Fusion's web client at all.
- **No server-side fetch path.** The skill can only act on a document
  already open on the user's machine. There is no way to reach a Fusion
  document that isn't open in front of the person running this.
- If the document is not open, **say so and stop**. This is an unmet
  precondition, not a degradation to work around.
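A minimal sketch of that precondition check. The names `PreconditionNotMet` and
`require_open_document` are hypothetical, and the sketch assumes the active
document's name has already been read and can be compared exactly.

```python
class PreconditionNotMet(Exception):
    """Hypothetical: stop the run and report to the user. Nothing is retried."""


def require_open_document(active_name, wanted_name):
    """Hypothetical helper. active_name is None when no document is open."""
    if active_name is None:
        raise PreconditionNotMet(
            f"No document is open in Fusion. Open {wanted_name} and run again."
        )
    # Assumption: names are compared exactly, with no version suffix to strip.
    if active_name != wanted_name:
        raise PreconditionNotMet(
            f"{active_name} is active, not {wanted_name}. Switch and run again."
        )
    return active_name
```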

There is no fallback CAD backend. No connector currently reaches SolidWorks,
Creo, NX or Inventor; a plant on any of those runs the paths that need no CAD.

---

## What every backend implementation has to expose

### Variant operations — `design-space-explore`

| Operation | What it does |
|---|---|
| Read parameters | List the model's dimensions and which are driving geometry |
| Apply a parameter set | Regenerate the model against one set of values |
| Read computed properties | Mass, volume, bounding box and any other property the backend exposes |
| Create a variant document | A new document or named configuration, never the base |

Everything in `parametric-check.md` and `variant-generation.md` is written
against this surface.
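One way to write that surface down, as a sketch rather than the plugin's actual
interface. The class, method names, return shapes and `evaluate_variant` are
all assumptions; only the four operations come from the table.

```python
from typing import Mapping, Protocol


class VariantBackend(Protocol):
    """Hypothetical interface: one method per row of the table."""

    name: str  # the value recorded as cad_backend

    def read_parameters(self) -> Mapping[str, Mapping]: ...

    # Assumption: returns True only when the model regenerated cleanly.
    def apply_parameter_set(self, values: Mapping[str, str]) -> bool: ...

    def read_properties(self) -> Mapping[str, float]: ...

    # Assumption: the new document becomes active and its name is returned.
    def create_variant_document(self, name: str) -> str: ...


def evaluate_variant(backend: VariantBackend, name: str, values: Mapping[str, str]):
    """Hypothetical caller that knows nothing about Fusion."""
    unknown = set(values) - set(backend.read_parameters())
    if unknown:
        raise KeyError(f"not parameters of this model: {sorted(unknown)}")

    # Create the variant first so the base is never the document being changed.
    record = {
        "document": backend.create_variant_document(name),
        "cad_backend": backend.name,
    }
    if not backend.apply_parameter_set(values):
        return {**record, "status": "failed"}  # a failed variant is not measured
    return {**record, "status": "ok", "properties": dict(backend.read_properties())}
```

A second connector would then be one more class with these four methods, and
the caller would not change.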

### Open, apply, save as new — `design-space-explore` and `rfq-to-quote` path B

The sequence is defined in `adapt-prior-model.md`. The calls it needs:

| Operation | What it does | Notes |
|---|---|---|
| Read the open document | Name, document reference, version number, unsaved changes | Read-only. The user opens the prior model; opening it from the hub by script is not verified |
| Save as new document | Copy the open model to a new name and make the copy the active document | **Before** any parameter change. Read the active document's name back before the first write |
| Apply a parameter set | As above | In the new document only |
| Read the prior model's version | Confirm it did not move | Read-only, after the run. A moved version stops the run |

**This sequence has not been run through the connector in this repo.** The
prior model is never
saved, never edited in place, and never the active document during a write.
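The ordering of those four calls can be sketched as follows;
`adapt-prior-model.md` remains the authority. The `backend` object, its method
names, the dictionary keys and `RunStopped` are hypothetical.

```python
class RunStopped(Exception):
    """Hypothetical: a guard on the prior model failed."""


def adapt_from_prior(backend, new_name, values):
    """Hypothetical sequence: read, save as new, confirm, apply, re-check."""
    # Assumption: returns a dict with "name", "reference" and "version".
    prior = backend.read_open_document()

    # The copy is made before any parameter change.
    backend.save_as_new(new_name)

    # Read the active name back before the first write.
    active = backend.read_open_document()["name"]
    if active != new_name:
        raise RunStopped(f"active document is {active}, expected {new_name}")

    backend.apply_parameter_set(values)

    # The prior model's version must be the one read at the start.
    version = backend.read_version(prior["reference"])
    if version != prior["version"]:
        raise RunStopped(f"prior model went from v{prior['version']} to v{version}")
    return {"document": new_name, "prior": prior["name"], "prior_version": version}
```

The name check sits between the save and the write so that a save that did not
switch documents stops the run before the prior model can be touched.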

### STEP import — `rfq-to-quote` path C1 (unverified)

| Operation | What it does | Notes |
|---|---|---|
| Import STEP to a new document | The customer's STEP file as bodies in a new document, named like any estimating model | **Unverified.** It has never been run through the connector. The file has to be on the machine running Fusion |
| Read bodies and faces | Bounding box, volume, planar and cylindrical faces with their sizes | Read-only. A STEP file carries bodies, not a feature history: holes and pockets are recognized from faces, and each one is a reading to confirm at Gate 3 |

**Nothing is generated on path C1**: no sketch, no extrude, no change to the
imported bodies. The import is only read. This path reads no tolerances from a
STEP file; every tolerance comes from a drawing or the customer's text, or it
goes on `unreadables`. If the import fails or Fusion is not connected,
`rfq-to-quote` either reads the STEP file as text without CAD and labels the
result unverified, or takes a hand-entered feature list; see
`../../rfq-to-quote/reference/design-step.md`.
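As an illustration of what a text-only read can recover, this sketch collects
the radius argument of each `CYLINDRICAL_SURFACE` entity. The regular-expression
approach, the function name and the output keys are assumptions, not the method
`design-step.md` prescribes.

```python
import re
from collections import Counter

# CYLINDRICAL_SURFACE('name', #placement, radius); only the radius is captured.
CYLINDER = re.compile(
    r"CYLINDRICAL_SURFACE\s*\(\s*'(?:[^']|'')*'\s*,\s*#\d+\s*,\s*([-+0-9.Ee]+)\s*\)"
)


def cylinder_readings(step_text):
    """Hypothetical helper: diameters in the file's own length unit."""
    diameters = Counter(round(2 * float(r), 4) for r in CYLINDER.findall(step_text))
    return [
        {"diameter": d, "surfaces": n, "status": "unverified"}
        for d, n in sorted(diameters.items())
    ]
```

A cylindrical surface may belong to a hole, a boss or a fillet, and one hole
may be written as more than one surface, so the count is a list of readings to
confirm and not a hole count.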

### Create-from-scratch operations — `rfq-to-quote` step 7

Always build in a **new document the step creates itself**, named for the
inquiry, line, part and revision (`<inquiry>_L<line>_<part>_R<rev>`). This
holds **even when the open document is empty**: it is the user's document, and
a replayed script has been seen to land geometry in an "empty" one. Never build
in a document that holds anything else, and never in a customer's file. Report
the new document's name.
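A small sketch of the naming pattern. The function name, the rule that a blank
field is an error, and the example values are assumptions.

```python
def estimating_document_name(inquiry, line, part, rev):
    """Hypothetical helper for <inquiry>_L<line>_<part>_R<rev>."""
    fields = {"inquiry": inquiry, "line": line, "part": part, "rev": rev}
    # Assumption: a blank field is rejected rather than left out of the name.
    missing = [k for k, v in fields.items() if v is None or not str(v).strip()]
    if missing:
        raise ValueError(f"cannot name the document, missing: {missing}")
    return f"{inquiry}_L{line}_{part}_R{rev}"


# Placeholder values, for illustration only.
example_name = estimating_document_name("INQ-0001", 2, "BRACKET", "A")
# example_name == "INQ-0001_L2_BRACKET_RA"
```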

| Operation | What it does | Notes |
|---|---|---|
| Create sketch | A sketch on a named plane or face | Dimensions from the drawing, each with its view and zone |
| Extrude | Profile to a distance, new body or join | Stock and the main prismatic form |
| Hole / cut | Through, blind or counterbored, by extrude-cut or the hole feature | For example, a bore or a pocket |
| Fillet | Edge set and radius | Read the edges back to confirm the right ones were filleted |
| Chamfer | Edge set and distance | A "break all edges" note is a chamfer set, cited to the note |
| Read back | Bodies, bounding box, volume | Checked against a hand calculation from the drawing |

These calls are verified for prismatic features built from a drawing. Anything
else (threads, lofts, sheet metal) is unverified; build it if it works, and say
it was not verified. Path A uses the same calls with dimensions read from text;
that path has not been run.
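The read-back check against a hand calculation might look like this for a plate
with through bores. The plate dimensions, the 1% tolerance and both function
names are assumptions, as is a drawing dimensioned in millimeters; the Fusion
API reports volume in cubic centimeters.

```python
import math

MM3_PER_CM3 = 1000.0


def plate_volume_mm3(length, width, thickness, bore_diameters):
    """Hypothetical hand calculation: a block minus its through bores, in mm."""
    bores = sum(math.pi * (d / 2) ** 2 * thickness for d in bore_diameters)
    return length * width * thickness - bores


def read_back_matches(read_cm3, hand_mm3, rel_tol=0.01):
    """Compare in one unit. Assumption: 1% covers edge breaks left out by hand."""
    return math.isclose(read_cm3 * MM3_PER_CM3, hand_mm3, rel_tol=rel_tol)


# Illustrative part: 100 x 60 x 10 mm with one 20 mm through bore.
hand = plate_volume_mm3(100, 60, 10, [20])  # 60000 - 1000 * pi, about 56858 mm^3
```

A model that missed the bore would read back 60 cm³ and fail. A feature smaller
than the tolerance would not show up in the volume at all.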

### CAM operations — `quote-build` CAM path

| Operation | What it does | Notes |
|---|---|---|
| Create setup | Machine class, stock, work coordinate system | One per `setups` row of the geometry estimate. Stock-to-leave set explicitly |
| Create operation | Strategy, tool, geometry selection, feeds | In `op_seq` order — there is no reorder |
| `generateToolpath` | Start generation | Poll; do not wait on its return |
| Read toolpath | Points along the path | For the geometry check |
| `getMachiningTime` | Cycle time per operation | Ignores the tool-change time it is given; add tool changes yourself |
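Two rows of this table leave work to the caller: polling for the toolpath and
adding tool changes to the cycle time. A minimal sketch, assuming a
hypothetical `read_state` callable that makes one short read-only call and
returns `op.isGenerating` and `op.hasToolpath`. The function names, poll limits
and the choice to count the first tool load as a change are also assumptions.

```python
import time


def wait_for_toolpath(read_state, max_polls=20, interval_s=5.0, sleep=time.sleep):
    """Hypothetical caller-side poll: one connector call per iteration."""
    for _ in range(max_polls):
        state = read_state()
        if not state["isGenerating"] and state["hasToolpath"]:
            return True
        sleep(interval_s)  # the wait happens between calls, not inside one
    return False  # no toolpath yet, so the operation is not timed


def cycle_time_s(operations, tool_change_s):
    """Hypothetical total for (tool, seconds) pairs in op_seq order."""
    total, loaded = 0.0, None
    for tool, seconds in operations:
        if tool != loaded:
            # Assumption: the first tool load counts as a change.
            total += tool_change_s
            loaded = tool
        total += seconds
    return total
```

With illustrative values of 120 s and 60 s on one tool, 30 s on a second tool
and a 10 s change, the total is 210 + 2 × 10 = 230 s.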

---

## Connector behaviors that break a naive script

Observed on the live Fusion connector (`fusion_mcp_read` and
`fusion_mcp_execute`, script feature type). Each one has produced
a wrong answer or a lost call. **Read these before the first call.**

- **A script must define `run(context)`.** Top-level code fails. **Return
  values are discarded; `print()` is the only output channel**, so every value
  you need back is printed. **The tool calls `run()` itself: a script that also
  calls `run()` at the bottom executes twice**, and a write runs twice. Define
  it; never call it.
- **There is no read command for parameters, regeneration health or physical
  properties.** Every one is a `readOnly: true` script: the parametric check
  reads `userParameters` and what drives each feature; mass, volume and
  bounding box come from the body's `physicalProperties`. **The regeneration
  test is each timeline item's `healthState`**: any item not healthy after a
  parameter change is a failed variant, recorded as such, never measured.
- **`readOnly: true` is enforced server-side.** Use it on every inspection
  call — listing bodies, reading parameters, reading a toolpath.
- **A 60-second device timeout means the call was not delivered**, not that it
  ran silently. Keep each call under about 25 seconds and split long work
  across calls. Poll toolpath generation across calls.
- **The add-in can retain an earlier script and append it to every later
  call until Fusion restarts.** The symptom is geometry nobody asked for on a
  write, and read-only calls failing with "cannot modify." There is no fix from
  the script side: **stop, and ask the user to restart Fusion.**
- **The wrapper crashes when the active product is CAM.** Make every call
  with the Design workspace active and switch to Manufacture inside the
  script. After a crash, workspace sync is lost until a person clicks a
  workspace tab — ask them to.
- **The `generateToolpath` future is unreliable.** Poll `op.isGenerating` and
  `op.hasToolpath`.
- **A parameter edit does not invalidate an existing toolpath.** Call
  `clearToolpath` before regenerating, or the old path is read as new.
- **Operations cannot be reordered** through the API. Create them in order.
- **Flute count set through operation parameters fails silently.** Set it
  through `op.tool`, which resets the feeds — so set the tool first, feeds
  last, and read both back.
- **Chain side is controlled only through `isReverted`.**
- **A stock-contour slot cannot be cleared once set, and the setup's virtual
  stock cannot be selected as a boundary.** Sketch a circle for the boundary,
  or set `useStockContours = false`.
- **Fusion must be open with the document active.** There is no file-only
  path.
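Several of these rules meet in one inspection script. This is a sketch to send
with `readOnly: true`, not a script that has been run through the connector. It
assumes a parametric design (one with a timeline) whose bodies sit in the root
component; the JSON keys are also assumptions.

```python
def run(context):
    # Everything lives inside run(), and run() is never called in this script.
    import json

    import adsk.core
    import adsk.fusion

    design = adsk.fusion.Design.cast(adsk.core.Application.get().activeProduct)
    if design is None:
        print(json.dumps({"status": "no active design"}))
        return

    # Regeneration test: every timeline item must report healthy.
    healthy = adsk.fusion.FeatureHealthStates.HealthyFeatureHealthState
    timeline = design.timeline
    items = [timeline.item(i) for i in range(timeline.count)]
    unhealthy = [item.name for item in items if item.healthState != healthy]
    if unhealthy:
        # A failed variant is recorded and not measured.
        print(json.dumps({"status": "failed", "unhealthy": unhealthy}))
        return

    # Assumption: the bodies of interest are in the root component.
    bodies = design.rootComponent.bRepBodies
    report = []
    for i in range(bodies.count):
        body = bodies.item(i)
        props = body.physicalProperties
        report.append({
            "name": body.name,
            "mass_kg": props.mass,
            "volume_cm3": props.volume,
        })
    # print() is the only output channel.
    print(json.dumps({"status": "ok", "bodies": report}))
```

Printing a single JSON line keeps the result parseable by the caller.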

---

## Document integrity — before and after every design or CAM step

Because of the replayed-script behavior above, a write can land geometry from
an earlier call.

1. **Before**, read-only: list every body and sketch in the document. A fresh
   document should list none.
2. Run the step.
3. **After**, read-only: list them again. Every new body and sketch must be one
   this step created, by name.
4. **Anything else is foreign geometry and the step fails.** Record the
   result in the geometry estimate's `document_integrity` with both lists. If
   the foreign geometry turned up in a fresh document, the add-in is replaying:
   tell the user to restart Fusion, and do not retry until they have.

A clean result is recorded too. "Not checked" is a result, and it is reported
as one.
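The before-and-after comparison can be sketched as a difference of name lists.
The function name is a placeholder; the record's keys and `result` values are
those of `document_integrity` in the geometry estimate contract.

```python
from collections import Counter
from datetime import datetime, timezone


def check_integrity(before, after, created, fresh_document):
    """Hypothetical check; each listing is {"bodies": [...], "sketches": [...]}."""
    lists = {
        "bodies_before": before["bodies"] if before else None,
        "bodies_after": after["bodies"] if after else None,
        "sketches_before": before["sketches"] if before else None,
        "sketches_after": after["sketches"] if after else None,
    }
    if before is None or after is None:
        return {
            "result": "not_checked",
            **lists,
            "checked_at": None,
            "detail": "bodies and sketches were not listed both before and after",
        }

    foreign = []
    for kind in ("bodies", "sketches"):
        # A fresh document should list nothing, so nothing in it is excused.
        baseline = [] if fresh_document else before[kind]
        # Counters keep duplicates: a second entry with the same name is foreign.
        extra = Counter(after[kind]) - Counter(baseline) - Counter(created[kind])
        foreign += sorted(extra.elements())

    detail = None
    if foreign:
        detail = "foreign geometry: " + ", ".join(foreign)
        if fresh_document:
            detail += "; restart Fusion before retrying"
    return {
        "result": "foreign_geometry" if foreign else "clean",
        **lists,
        "checked_at": datetime.now(timezone.utc).isoformat(),
        "detail": detail,
    }
```

All three outcomes return a record, so a clean run and an unchecked run are
both written down.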

## Toolpath verification — by geometry, per operation

`isToolpathValid` says the path can be cut. It does not say it cuts the right
place: a path reported valid has cut the wrong region of a part.

After generation, read the toolpath points and test them against the
operation's intent — **outside the boss** for a profile, **inside the pocket**
boundary for a pocket, **within the hole** radius for a bore. Record per
operation the points read, how many satisfy the intent, and pass or fail. A
failed operation is fixed or dropped, never timed.
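A minimal sketch of those three tests, assuming a round boss, a rectangular
pocket, XY points only, and rapid and linking moves already filtered out. The
function names and record keys are hypothetical.

```python
import math


def outside_boss(cx, cy, radius):
    """Profile intent. Assumption: the boss is round."""
    return lambda x, y: math.hypot(x - cx, y - cy) >= radius


def inside_pocket(x_min, y_min, x_max, y_max):
    """Pocket intent. Assumption: the pocket is an axis-aligned rectangle."""
    return lambda x, y: x_min <= x <= x_max and y_min <= y <= y_max


def within_hole(cx, cy, radius):
    """Bore intent."""
    return lambda x, y: math.hypot(x - cx, y - cy) <= radius


def verify_operation(name, points, intent):
    """Hypothetical per-operation record for a list of (x, y) cutting points."""
    satisfied = sum(1 for x, y in points if intent(x, y))
    # An empty read proves nothing, so it fails.
    passed = len(points) > 0 and satisfied == len(points)
    return {
        "operation": name,
        "points_read": len(points),
        "points_satisfied": satisfied,
        "result": "pass" if passed else "fail",
    }
```

A profile generated on the wrong side of its chain should put points inside the
boss and fail here, whatever `isToolpathValid` reports.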

---

## Record which backend ran

`cad_backend` travels with every output that came from CAD — `fusion`, or
`none` for anything hand-authored — on the variant manifest and on the geometry
estimate alike. A record with no backend is indistinguishable from one nobody
thought to check, and when a second CAD connector appears, every existing
record must already carry the field it will be filtered on.
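A short sketch of stamping and auditing the field, assuming records are plain
dictionaries. `KNOWN_BACKENDS` and both function names are hypothetical.

```python
# Hypothetical allow-list; a second connector would add one entry.
KNOWN_BACKENDS = {"fusion", "none"}


def stamp_backend(record, backend):
    """Return a copy of the record with cad_backend set to a known value."""
    if backend not in KNOWN_BACKENDS:
        raise ValueError(f"unknown cad_backend: {backend!r}")
    return {**record, "cad_backend": backend}


def missing_backend(records):
    """Indexes of records whose cad_backend is absent or unrecognized."""
    return [
        i for i, record in enumerate(records)
        if record.get("cad_backend") not in KNOWN_BACKENDS
    ]
```

The string `"none"` is a recorded answer; a missing key or a null is not.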
