# The parametric check: the single biggest risk in the skill

**This runs before generation, not after.** Everything else in this skill
assumes the CAD model will actually regenerate when the requested parameters
change, and this is the step that finds out whether it does.

---

## What "driving" actually means

A parametric CAD model is built from dimensions that other geometry
depends on. Change `wall_thickness` from 3 mm to 4 mm, and every feature
defined relative to it (fillets, ribs, mounting bosses) regenerates
automatically. A parameter is *driving* when changing it moves geometry in
this way.
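
A toy sketch of that dependency, assuming each feature is a fixed ratio of
the wall. The `regenerate` function, the feature names, and the ratios are
hypothetical; a real CAD kernel solves the dependencies itself.

```python
def regenerate(wall_thickness: float) -> dict[str, float]:
    """Hypothetical stand-in for a rebuild; all dimensions in mm."""
    return {
        "wall": wall_thickness,
        # Assumed ratios, chosen only to show the dependency.
        "fillet_radius": 0.5 * wall_thickness,
        "rib_thickness": 0.75 * wall_thickness,
        "boss_wall": 1.0 * wall_thickness,
    }


before = regenerate(3.0)
after = regenerate(4.0)

# One input changed, and every dependent feature moved with it.
changed = sorted(name for name in before if before[name] != after[name])
print(changed)  # ['boss_wall', 'fillet_radius', 'rib_thickness', 'wall']
```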

**Not every dimension that looks like a parameter is actually driving
anything.** A hole pattern might be positioned by a sketch constraint that
ignores the `hole_spacing` parameter the engineer thinks controls it. A
fillet radius might be hard-coded on one feature and parametric on another
of the same name. The model *looks* parametric in the feature tree but is
not, and without this check the failure only surfaces once generation is
already running.
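
Both failure modes can be sketched in a toy model where the parameter table
looks complete but the rebuild ignores part of it. The `rebuild` function,
the feature names, and the starting values are hypothetical.

```python
def rebuild(params: dict[str, float]) -> dict[str, float]:
    """Hypothetical rebuild of a model that only looks parametric (mm)."""
    return {
        # Fixed sketch dimension: params["hole_spacing"] is never read.
        "hole_gap": 22.0,
        # One fillet follows the parameter...
        "fillet_left": params["fillet_radius"],
        # ...while the other was typed in by hand.
        "fillet_right": 2.0,
    }


base = {"hole_spacing": 22.0, "fillet_radius": 2.0}
original = rebuild(base)
wider_holes = rebuild({**base, "hole_spacing": 30.0})
bigger_fillet = rebuild({**base, "fillet_radius": 3.0})

print(wider_holes == original)  # True: nothing moved
print(bigger_fillet["fillet_left"], bigger_fillet["fillet_right"])  # 3.0 2.0
```

At the starting values the parameter table and the geometry agree, which is
why reading values alone cannot expose either problem.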

**Many real production models are not properly parametric.** This is not
an edge case to handle gracefully. It is the single biggest practical risk
in this skill, so treat every model as unverified until it has been checked.

---

## How to check it

For each parameter the engineer named:

1. **Read its current value and confirm it exists** as an actual model
   parameter, not a dimension typed into a sketch that happens to look
   similar.
2. **Test whether changing it regenerates dependent geometry.** Where the
   CAD tool supports it, this can be a small probe change and revert rather
   than a destructive test.
3. **Record the result** as `driving_parameters` (confirmed) or
   `requested_not_driving` (asked for, not actually driving) on the
   `parametric_check` block.
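
The three steps above can be sketched as a probe and revert. The `Model`
interface, `FakeBracket`, and the probe step size are hypothetical stand-ins
for whatever the CAD tool exposes. Filing a parameter that does not exist
under `requested_not_driving` is also an assumption.

```python
from typing import Protocol


class Model(Protocol):
    """Hypothetical adapter over a CAD tool; not a real API."""

    def parameters(self) -> dict[str, float]: ...
    def set_parameter(self, name: str, value: float) -> None: ...
    def fingerprint(self) -> tuple: ...  # summary of the rebuilt geometry


def is_driving(model: Model, name: str) -> bool:
    original = model.parameters()[name]
    # Assumed step: +1 for counts, about 1% (at least 0.01) for lengths.
    step = 1 if isinstance(original, int) else max(abs(original) * 0.01, 0.01)
    baseline = model.fingerprint()
    try:
        model.set_parameter(name, original + step)
        return model.fingerprint() != baseline
    finally:
        # Revert even if the rebuild raises, so the probe is non-destructive.
        model.set_parameter(name, original)


def check_parameters(model: Model, requested: list[str]) -> dict:
    driving, not_driving = [], []
    for name in requested:
        # Step 1: it must exist. Step 2: changing it must move geometry.
        ok = name in model.parameters() and is_driving(model, name)
        (driving if ok else not_driving).append(name)
    # Step 3: record both lists.
    return {
        "ran": True,
        "driving_parameters": driving,
        "requested_not_driving": not_driving,
    }


class FakeBracket:
    """Hypothetical model whose holes sit on a fixed 22 mm dimension."""

    def __init__(self) -> None:
        self._p = {"wall_thickness": 3.0, "rib_count": 4, "hole_spacing": 22.0}

    def parameters(self) -> dict[str, float]:
        return dict(self._p)

    def set_parameter(self, name: str, value: float) -> None:
        self._p[name] = value

    def fingerprint(self) -> tuple:
        return (self._p["wall_thickness"], self._p["rib_count"], 22.0)


bracket = FakeBracket()
parametric_check = check_parameters(
    bracket, ["wall_thickness", "rib_count", "hole_spacing"]
)
print(parametric_check["requested_not_driving"])  # ['hole_spacing']
```

A whole-model fingerprint only shows that *something* moved. Catching a
parameter that drives some of its intended features but not all of them
would need a per-feature comparison, and real geometry would be compared
within a tolerance rather than exactly.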

Also check, once, for the model as a whole:

- **External references:** does this model reference geometry in another
  document (an assembly context, a derived part)? These references can
  break silently when a parameter change propagates through them. Record
  `external_references_present`, and **say so to the engineer before
  generating**. This is a warning, not just a logged flag: name what is
  referenced and state that variant generation can break it. The engineer
  can then decide whether to proceed with that risk understood, rather than
  discover a broken assembly reference after the batch runs.
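
A minimal sketch of the difference between a flag and a warning, assuming
the CAD tool can list the referenced documents. Only
`external_references_present` comes from this skill; the function names, the
`warning` field, the wording, and the document names are hypothetical.

```python
def check_external_references(references: list[str]) -> dict:
    """Hypothetical helper: record the flag and build the warning text."""
    warning = None
    if references:
        names = ", ".join(references)
        warning = (
            f"This model references geometry in {names}. "
            "Variant generation can break those references. Proceed anyway?"
        )
    return {"external_references_present": bool(references), "warning": warning}


def may_generate(result: dict, engineer_accepted_risk: bool) -> bool:
    """Hypothetical gate: a warning blocks generation until it is answered."""
    return result["warning"] is None or engineer_accepted_risk


# Hypothetical document names.
result = check_external_references(["housing_assembly", "base_plate"])
print(may_generate(result, engineer_accepted_risk=False))  # False
print(may_generate(result, engineer_accepted_risk=True))  # True
```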

---

## When a requested parameter isn't driving

**Stop before generating anything for that parameter**, and say precisely
which one and why:

> *"`hole_spacing` is set on the sketch that positions the mounting holes,
> but the sketch also carries a fixed 22mm dimension that isn't tied to it
> — changing `hole_spacing` won't move the holes. I can vary
> `wall_thickness` and `rib_count`, which are both genuinely driving. Do
> you want to fix the sketch constraint first, or proceed on the two that
> work?"*

This is not a reason to abandon the run. **Generate variants for the
parameters that do drive geometry, and name the ones that were requested
but can't be honored.** List them under `requested_not_driving` on the
manifest, so `trade-study-report` can state that part of the requested
design space was not explored instead of reporting fewer rows with no
explanation.
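
One way to keep the gap visible, assuming a full-factorial grid over the
driving parameters. The grid strategy, `plan_variants`, and the sample
values are assumptions for illustration.

```python
from itertools import product


def plan_variants(requested: dict[str, list], driving: set[str]) -> dict:
    """Hypothetical planner: vary what drives, name what does not."""
    explored = {name: vals for name, vals in requested.items() if name in driving}
    # product() with no arguments yields one empty tuple, so guard that case.
    combos = product(*explored.values()) if explored else []
    return {
        "combinations": [dict(zip(explored, combo)) for combo in combos],
        "requested_not_driving": [n for n in requested if n not in driving],
    }


# Hypothetical ranges: 2 x 2 x 3 = 12 combinations were requested.
requested = {
    "wall_thickness": [3.0, 4.0],
    "rib_count": [2, 4],
    "hole_spacing": [20.0, 22.0, 24.0],
}
plan = plan_variants(requested, driving={"wall_thickness", "rib_count"})
print(len(plan["combinations"]), plan["requested_not_driving"])  # 4 ['hole_spacing']
```

Four combinations where twelve were requested is explainable because the
skipped name travels with the plan.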

---

## Report the check either way

`parametric_check.ran` is always `true` once this step executes, even when
every parameter checks out clean. **A model that passed the check and one
that was never checked look identical unless the check itself is on the
record.** Per `../../../shared/absent-is-not-zero.md`, an absent
verification is not the same fact as a confirmed one, and the manifest
needs to be able to tell them apart.
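
A sketch of why `ran` matters to whatever reads the manifest. The manifest
is assumed to load as a plain dictionary, and both functions and the status
strings are hypothetical.

```python
def naive_is_clean(manifest: dict) -> bool:
    """Hypothetical bad reader: treats an absent check as an empty result."""
    return not manifest.get("parametric_check", {}).get("requested_not_driving")


def check_status(manifest: dict) -> str:
    """Hypothetical reader that looks at `ran` before trusting the lists."""
    check = manifest.get("parametric_check")
    if check is None or check.get("ran") is not True:
        return "never checked"
    if check["requested_not_driving"]:
        return "checked, gaps found"
    return "checked, all driving"


passed = {"parametric_check": {"ran": True, "requested_not_driving": []}}
unchecked: dict = {}

print(naive_is_clean(passed), naive_is_clean(unchecked))  # True True
print(check_status(passed))  # checked, all driving
print(check_status(unchecked))  # never checked
```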
