# Confirming the plan, generating, and building the manifest

---

## Confirm before generating anything

**A live CAD connection makes 3,000 low-value variants exactly as easily as
30 good ones.** Unlike, say, a file export, it has no natural ceiling on
volume. The only check is asking first.

Show, before running anything:

- Each parameter and its range
- The step or sampling strategy — a fixed step, a set of named values, or a
  sampling method — and why
- **The resulting count, as a number**, not implied by the ranges

> *"wall_thickness 3.0 to 5.0mm in 0.5mm steps (5 values) × rib_count 2 to 4
> (3 values) = 15 variants. Confirm before I generate?"*

Five parameters at five values each is 3,125 combinations. **Always compute
and show the actual count** — a plan that sounds reasonable described in
words can be an unreasonable number of variants once multiplied out, and
the engineer needs the number, not the description, to make that call.
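
A minimal sketch of that arithmetic, assuming a full-factorial grid with
fixed steps (a sampling method would report its sample size instead). The
helper names `stepped_values` and `variant_count` are hypothetical; the
ranges come from the example prompt.

```python
from decimal import Decimal
from math import prod


def stepped_values(start, stop, step):
    """Hypothetical helper: inclusive fixed-step range, in Decimal so
    fractional steps do not drift the way binary floats can."""
    start, stop, step = Decimal(start), Decimal(stop), Decimal(step)
    n = int((stop - start) // step) + 1
    return [start + i * step for i in range(n)]


def variant_count(plan):
    """Assumes every value is crossed with every other (full factorial)."""
    return prod(len(values) for values in plan.values())


plan = {
    "wall_thickness": stepped_values("3.0", "5.0", "0.5"),
    "rib_count": stepped_values("2", "4", "1"),
}
print(f"{variant_count(plan)} variants. Confirm before I generate?")
# prints "15 variants. Confirm before I generate?"
```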

`variant_count_confirmed` on the manifest records that this happened.
Confirmation is a hard precondition for this skill, not a best practice:
nothing generates without it, per `SKILL.md`'s Approval gates, so on any
manifest this skill produces the field is always `true`. It can read
`false` only on a manifest `trade-study-report` receives from elsewhere,
namely a hand-authored manifest never routed through this skill. That is
why the consuming skill still has to check the field rather than assume it.
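
One way the two sides of that field could look, as a sketch.
`variant_count_confirmed` and the `variants` key come from the manifest
contract; the function names are the sketch's own.

```python
class NotConfirmedError(Exception):
    """Hypothetical: raised when generation is attempted without approval."""


def start_manifest(planned_count, confirmed_count):
    """Producer side: no manifest exists unless the shown count was approved.
    confirmed_count is None when the engineer has not answered."""
    if confirmed_count != planned_count:
        raise NotConfirmedError(f"{planned_count} variants not confirmed")
    return {"variant_count_confirmed": True, "variants": []}


def count_was_confirmed(manifest):
    """Consumer side: check the field, which the contract requires."""
    return manifest["variant_count_confirmed"] is True


produced = start_manifest(15, 15)
hand_authored = {"variant_count_confirmed": False, "variants": []}
```

Comparing the numbers, rather than storing a bare yes, means an approval of
15 variants does not carry over if the plan later grows.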

---

## Generate, and verify each one

Apply each confirmed parameter set, one variant at a time, following the
sequence in `adapt-prior-model.md`: open the base read-only, save as the
variant's new document (or its named configuration), apply, verify, and
confirm the base is unchanged. After each variant:

**Verify the model actually regenerated without error** before recording it
as successful. A silent failure that still produces *a* geometry — just not
the one the parameters describe — is worse than an explicit failure,
because nothing downstream will know to distrust it.
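
A sketch of a check that catches the silent case, assuming the CAD tool can
report rebuild errors and that the resulting values can be read back from
the rebuilt model. The function name, the tolerance, and the sample values
are illustrative assumptions.

```python
import math


def regeneration_problems(requested, read_back, rebuild_errors, rel_tol=1e-6):
    """Hypothetical check: an empty list means the variant can be recorded
    as successful. rel_tol is an assumed tolerance."""
    problems = list(rebuild_errors)  # explicit failures the tool reported
    for name, want in requested.items():
        got = read_back.get(name)
        if got is None:
            problems.append(f"{name}: no value readable after rebuild")
        elif not math.isclose(got, want, rel_tol=rel_tol):
            # Silent failure: a geometry exists, but not the requested one.
            problems.append(f"{name}: requested {want}, model has {got}")
    return problems


requested = {"wall_thickness": 4.5, "rib_count": 3}
silent = regeneration_problems(
    requested, {"wall_thickness": 4.0, "rib_count": 3}, []
)
print(silent)  # ['wall_thickness: requested 4.5, model has 4.0']
```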

### Regeneration failures are normal, not bugs

Geometry that self-intersects, or a feature that fails to rebuild, happens
routinely at range extremes — a wall thin enough to intersect a rib, a
fillet radius too large for the available edge length. **This does not
abort the batch.**

Record the variant as `status: regeneration_failed` with a specific
`status_detail` — which feature failed and why, where the tool reports it:

> *"Rib fillets self-intersect at 5.0mm wall thickness with 4 ribs; feature
> Fillet3 failed to rebuild."*

A vague `status_detail` like "failed to regenerate" is barely better than
omitting the row. The specific feature and the specific reason are what let
someone decide whether the failure is informative (the design genuinely
doesn't work at that extreme) or an artifact of how the model was built.
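
A minimal sketch of a loop that records the failure and keeps going.
`RebuildError`, `run_batch`, and `fake_cad` are hypothetical stand-ins, not
a real CAD API; the failing case mirrors the `status_detail` quoted earlier.

```python
class RebuildError(Exception):
    """Hypothetical: carries the specific feature and the specific reason."""

    def __init__(self, feature, reason):
        super().__init__(f"{reason}; feature {feature} failed to rebuild.")


def run_batch(param_sets, apply_variant):
    rows = []
    for params in param_sets:
        row = {"parameter_values": params}
        try:
            apply_variant(params)
            row["status"] = "generated"
        except RebuildError as err:
            # Record the failure and continue with the next variant.
            row["status"] = "regeneration_failed"
            row["status_detail"] = str(err)
        rows.append(row)
    return rows


def fake_cad(params):
    """Hypothetical stand-in that fails at one corner of the range."""
    if params["wall_thickness"] == 5.0 and params["rib_count"] == 4:
        raise RebuildError(
            "Fillet3",
            "Rib fillets self-intersect at 5.0mm wall thickness with 4 ribs",
        )


rows = run_batch(
    [
        {"wall_thickness": 5.0, "rib_count": 4},
        {"wall_thickness": 4.0, "rib_count": 3},
    ],
    fake_cad,
)
```

Only `RebuildError` is caught, so something like a dropped connection would
still surface instead of being mislabeled as a geometry failure.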

### A skipped variant is not a failed one

Where step 2's parametric check found a requested parameter that isn't
driving, the variants that would have varied only that parameter are
`status: skipped`, with `status_detail` pointing back to
`requested_not_driving`. Skipped and failed are different facts: a failed
variant is a model limitation discovered at generation time, while a skipped
variant is a configuration that was never viable to attempt.
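
A sketch of that decision, assuming "varied only that parameter" is judged
against the base model's values. `skip_detail`, the `boss_height` parameter,
the sample values, and the wording of the detail string are hypothetical.

```python
def skip_detail(params, base_values, requested_not_driving):
    """Return a status_detail if the variant should be skipped, else None.
    Assumption: changes are measured relative to the base model's values."""
    changed = {k for k, v in params.items() if v != base_values[k]}
    if changed and changed <= set(requested_not_driving):
        # Every change is to a non-driving parameter: nothing to attempt.
        return "requested_not_driving: " + ", ".join(sorted(changed))
    return None


# boss_height is a hypothetical non-driving parameter.
base = {"wall_thickness": 4.0, "boss_height": 10.0}
not_driving = ["boss_height"]

detail = skip_detail(
    {"wall_thickness": 4.0, "boss_height": 12.0}, base, not_driving
)
print(detail)  # requested_not_driving: boss_height
```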

---

## Long-running batches need progress, not silence

Applying and verifying a parameter set is not instant, and a batch of even
a few dozen variants can run for minutes. **Report progress as it happens**
rather than returning nothing until the whole batch completes — a stalled
connection and a slow-but-working one look identical from the outside
without it.
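
A minimal sketch of per-variant reporting. `run_with_progress`, its
callbacks, and the message format are assumptions for illustration.

```python
import time


def run_with_progress(param_sets, generate_one, report=print):
    """Hypothetical loop: report before and after each variant."""
    total = len(param_sets)
    started = time.monotonic()
    rows = []
    for i, params in enumerate(param_sets, start=1):
        # Reported first, so a stall shows which variant it stalled on.
        report(f"[{i}/{total}] starting {params}")
        row = generate_one(params)
        rows.append(row)
        elapsed = time.monotonic() - started
        report(f"[{i}/{total}] {row['status']} ({elapsed:.0f}s elapsed)")
    return rows


messages = []
rows = run_with_progress(
    [{"rib_count": 2}, {"rib_count": 3}],
    lambda params: {"status": "generated"},  # stand-in for the CAD call
    report=messages.append,
)
```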

---

## The base model is never touched

Every variant is a **new document, or a clearly-named configuration** —
never an edit to the base in place. State what was created and its
document reference as each one completes, not only at the end.

**Generation is idempotent.** Before creating a variant, look for an existing
document with the same name and the same parameter values; one may be left
over from a partial batch, a re-run, or a call that executed twice. If one
exists, reuse it and record it in the manifest as `reused_existing` with its
reference; never create a second copy. Two documents for one variant leave a
manifest that cannot say which is authoritative.
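
A sketch of that lookup, with a dict standing in for the document store.
`ensure_variant` is hypothetical. `document_ref`, `status_detail` and the
`reused_existing` status come from the manifest contract.

```python
def ensure_variant(name, params, documents):
    """Hypothetical: reuse a matching document, otherwise create one."""
    key = (name, tuple(sorted(params.items())))  # same name, same values
    existing = documents.get(key)
    if existing is not None:
        return {
            "document_ref": existing["ref"],
            "status": "reused_existing",
            "status_detail": "Same name and parameter values already existed.",
        }
    ref = f"doc-{len(documents) + 1}"  # stand-in for a real reference
    documents[key] = {"ref": ref, "parameter_values": dict(params)}
    return {"document_ref": ref, "status": "generated", "status_detail": None}


documents = {}
params = {"wall_thickness": 3.0, "rib_count": 2}
first = ensure_variant("wall3.0_ribs2", params, documents)
second = ensure_variant("wall3.0_ribs2", params, documents)  # repeated call
```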

**Why leaving the base untouched matters more than it might seem to:** the
base model is what the engineer will keep working from after this run.
Re-running this skill cannot undo an accidental edit to it, because the
input the next run needs would already be gone.
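
A sketch of one way to detect such an edit, assuming the base is a single
file on disk (a cloud or vault-managed model might expose a version
identifier to compare instead). The function names, file names, and the
plain file copy in place of a CAD "save as" are all assumptions.

```python
import hashlib
import shutil
import tempfile
from pathlib import Path


def fingerprint(path):
    return hashlib.sha256(path.read_bytes()).hexdigest()


def make_variant(base, name, apply_params):
    """Hypothetical: edit a copy, then confirm the base bytes are unchanged."""
    variant = base.with_name(name + base.suffix)
    if variant.exists():
        raise FileExistsError(variant)  # never overwrite, base included
    before = fingerprint(base)
    shutil.copyfile(base, variant)  # stand-in for the CAD tool's "save as"
    apply_params(variant)
    if fingerprint(base) != before:
        raise RuntimeError(f"base model {base.name} changed")
    return variant


with tempfile.TemporaryDirectory() as tmp:
    base = Path(tmp) / "base.model"  # hypothetical file name
    base.write_text("wall_thickness=4.0")
    made = make_variant(
        base, "wall4.5", lambda p: p.write_text("wall_thickness=4.5")
    )
    result = (base.read_text(), made.read_text())
```

The fingerprint only detects a change after the fact; opening the base
read-only is what prevents one.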

---

## Building the manifest

One row per variant, generated or not — per
`../../../shared/contracts/variant-manifest.md`:

- `variant_id`, stable and traceable to its parameter set
- `parameter_values`, one entry per parameter in `parameters_varied`
- `status`, one of `generated`, `regeneration_failed`, `skipped`,
  `hand_authored`
- `properties`, whatever the model could compute — **absent where it
  couldn't, never zero.** A `mass: 0` variant reads as massless and would
  win a lower-is-better weight criterion outright, which is exactly the
  wrong outcome for a variant nobody could actually measure.
- `source_ref`, so every downstream score can be traced back to this run
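
The fields in that list, plus `status_detail`, can be sketched as follows.
The hash-based `variant_id` scheme, the helper names, `run-001`, and the mass
figure are placeholders; the contract file is the authority on the real format.

```python
import hashlib
import json


def make_variant_id(params):
    """Placeholder scheme: same parameter set, same id, in any key order."""
    canonical = json.dumps(params, sort_keys=True)
    return "v-" + hashlib.sha256(canonical.encode()).hexdigest()[:8]


def manifest_row(params, status, measured, source_ref, status_detail=None):
    return {
        "variant_id": make_variant_id(params),
        "parameter_values": params,
        "status": status,
        # Required when the status is not "generated".
        "status_detail": status_detail,
        # Values that could not be computed are left out, never set to zero.
        "properties": {k: v for k, v in measured.items() if v is not None},
        "source_ref": source_ref,
    }


rows = [
    # 1.2 and "run-001" are placeholder values.
    manifest_row({"rib_count": 2}, "generated",
                 {"mass": {"value": 1.2, "uom": "kg"}}, "run-001"),
    manifest_row({"rib_count": 4}, "regeneration_failed", {"mass": None},
                 "run-001",
                 "Rib fillets self-intersect with 4 ribs; "
                 "feature Fillet3 failed to rebuild."),
]

# A lower-is-better ranking considers only rows with a measured mass.
measured = [r for r in rows if "mass" in r["properties"]]
lightest = min(measured, key=lambda r: r["properties"]["mass"]["value"])
```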

**Never drop a failed or skipped row.** A manifest that only lists what
worked describes a design space narrower than the one actually explored,
and `trade-study-report` would score against that narrower picture with no
way to know it was incomplete.
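
A small sketch of a final check for one row per variant, assuming the
confirmed plan's ids are still available when the manifest is written.
`row_gaps` and the sample ids are hypothetical.

```python
from collections import Counter


def row_gaps(planned_ids, rows):
    """Hypothetical check: return (missing ids, duplicated ids).
    Status is ignored, since failed and skipped rows count as rows."""
    seen = Counter(row["variant_id"] for row in rows)
    missing = sorted(set(planned_ids) - set(seen))
    duplicated = sorted(vid for vid, n in seen.items() if n > 1)
    return missing, duplicated


planned = ["v1", "v2", "v3"]  # placeholder ids
rows = [
    {"variant_id": "v1", "status": "generated"},
    {"variant_id": "v2", "status": "regeneration_failed"},
    {"variant_id": "v3", "status": "skipped"},
]
only_successes = [r for r in rows if r["status"] == "generated"]

print(row_gaps(planned, rows))            # ([], [])
print(row_gaps(planned, only_successes))  # (['v2', 'v3'], [])
```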
