---
name: inspection-to-capa
description: "Runs the quality chain end to end: writes the nonconformance against the requirement it violates, searches history at the moment of writing to say whether this has happened before and whether the last fix held, reads sensor and inspection data on one verified timeline, proposes ranked candidate causes with evidence for and against, drafts the 8D, and produces the customer pack behind a redaction diff. Use when someone says \"run the CAPA chain,\" \"take this nonconformance through to an 8D,\" \"inspection to CAPA,\" or asks for the full corrective-action workflow."
compatibility: "No connector is required. Chains ncr-writeup and root-cause-capa. Reads Microsoft 365 and the ERP (Oracle NetSuite or Infor M3) where connected; otherwise runs on pasted findings and file exports. Never asserts a requirement it cannot locate, never correlates across clocks it could not align, and never releases anything customer-facing without review of the redaction diff."
---

# Inspection to CAPA

Chain 2. `ncr-writeup` → `root-cause-capa`.

The chain runs from "we found a bad part" to "we fixed the reason, and we can
prove it." It ends with the 8D and its redacted customer pack.

**Quick start**

```
→ Write the NCR against a CITED requirement. Cannot find one? Block. Never invent
→ Search history AT CREATION, not on request. Did the earlier fix hold?
→ Gate 1: the quality owner confirms the NCR and its containment
→ Verify the clocks BEFORE correlating. Misaligned? Refuse, and say what survives
→ Ranked candidate chains with evidence FOR and AGAINST. Never one verdict
→ 8D: D1-D5 and D7 populated. D6 and D8 stay as unfilled, structured placeholders
→ Gate 2: nothing customer-facing leaves without the redaction diff reviewed
```

---

## Inputs

| Input | Source | Form |
|---|---|---|
| The finding | Inspector notes, an inspection export, an operator report, a customer complaint | Conversation, M365, pasted |
| Everything else | Whatever the two member skills read | See each skill |

---

## The seven steps

**1. An inspection result or a suspect lot starts it.**

**2. Write the nonconformance** against the requirement, with quantity and
location. All five containment locations are listed with a quantity, even when
that quantity is zero, because an omitted location reads as "none there" rather
than "not checked."
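
A minimal sketch of that completeness check, showing that an explicit zero
passes and a blank does not. The five location names come from the NCR
contract; the function name and the quantities are hypothetical stand-ins.

```python
from typing import Optional

# The five location values from the NCR contract.
LOCATIONS = ("wip_at_machine", "finished_goods", "in_transit", "at_customer", "installed_at_customer")


def unchecked_locations(containment: dict[str, Optional[int]]) -> list[str]:
    """Return the locations with no recorded quantity. An explicit 0 counts as addressed."""
    # Compare against None, not truthiness, so that 0 is not read as missing.
    return [loc for loc in LOCATIONS if containment.get(loc) is None]


# Illustrative draft: one location is blank and one is omitted entirely.
draft = {"wip_at_machine": 12, "finished_goods": 0, "in_transit": 0, "at_customer": None}
print(unchecked_locations(draft))  # ['at_customer', 'installed_at_customer']
```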

**Gate 1** — the quality owner confirms the NCR and the containment plan.
**This is a pause, and the chain says so:** *"Paused at Gate 1, after step 2.
The NCR is a draft. A quality owner confirms four things before step 4 — the
finding, the cited requirement, the suspect scope, and the containment plan."*
A missing citation is one reason the NCR is not ready; it is not the gate.
Fixing the citation does not unblock the chain; the owner's confirmation does.
The history search in step 3 is not held by the gate. It still runs at write
time, because it belongs to the NCR. Per `../../shared/approval-gates.md`.
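
One way to model the gate, as a sketch: the citation is necessary, but only the
owner's four confirmations release step 4. The class, field names and the
citation string are hypothetical.

```python
from dataclasses import dataclass, field
from typing import Optional

# The four items the quality owner confirms; the identifiers are hypothetical.
GATE1_ITEMS = frozenset(
    {"finding", "cited_requirement", "suspect_scope", "containment_plan"}
)


@dataclass
class NcrDraft:  # hypothetical record shape
    citation: Optional[str] = None
    owner_confirmed: set[str] = field(default_factory=set)


def may_start_step4(ncr: NcrDraft) -> bool:
    """True only when a citation exists and the owner has confirmed all four items."""
    return ncr.citation is not None and GATE1_ITEMS <= ncr.owner_confirmed


ncr = NcrDraft()
ncr.citation = "example drawing, note 3"  # illustrative citation
print(may_start_step4(ncr))  # False
ncr.owner_confirmed |= GATE1_ITEMS
print(may_start_step4(ncr))  # True
```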

**3. Search history for the same problem.** This runs automatically at write
time, not on request, because the moment of detection is the only moment anyone
is looking.

**Whether the earlier fix held is the single highest-value line in this
chain.** A recurrence after a *closed* CAPA is a materially different finding
from a first occurrence, and it changes what happens next. Surface it as a
recurrence, not as a new finding.
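
A sketch of how the search result might be turned into that line. It assumes
the matching has already been done, and it compares closure against the date
of the new finding. All names, references and dates are hypothetical.

```python
from dataclasses import dataclass
from datetime import date
from typing import Optional


@dataclass(frozen=True)
class PriorCapa:  # hypothetical record shape
    ref: str
    closed_on: Optional[date]  # None while the CAPA is still open


def recurrence_line(found_on: date, prior_ncrs: int, matches: Optional[list[PriorCapa]]) -> str:
    """None means the history could not be searched; [] means searched, no CAPA records found."""
    if matches is None:
        return "no searchable history available"
    if not matches and prior_ncrs:
        return f"{prior_ncrs} prior NCRs; no CAPA records, so whether a fix held cannot be judged"
    if not matches:
        return "no prior history found; not evidence of a one-off"
    # The fix did not hold if the problem recurred after the CAPA closed.
    failed = [m.ref for m in matches if m.closed_on and m.closed_on < found_on]
    if failed:
        return f"recurrence after closed {', '.join(failed)}: the earlier fix did not hold"
    refs = ", ".join(m.ref for m in matches)
    return f"recurrence of {refs}: no fix was closed before this finding"


history = [PriorCapa("CAPA-A", date(2024, 3, 1))]  # illustrative
print(recurrence_line(date(2024, 6, 10), 1, history))
# recurrence after closed CAPA-A: the earlier fix did not hold
```

Keeping `None` apart from `[]` stops an unavailable library from reading as a
clean history.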

**4. Read the prior tickets, inspection data and production history together**,
aligned on one zone-aware timeline. Verify the clocks first; where alignment
cannot be verified, refuse to correlate and say which conclusions survive
without the correlation.
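
A minimal sketch of verify-then-merge. Each source recorded one shared anchor
event whose timestamps can be compared, and the clocks pass when they agree
within recording granularity; the one-minute granularity, the names and the
sample events are illustrative.

```python
from datetime import datetime, timedelta, timezone
from typing import Optional

TOLERANCE = timedelta(minutes=1)  # illustrative recording granularity of the sources


def aligned_timeline(
    sources: dict[str, list[tuple[datetime, str]]],
    anchors: dict[str, datetime],
) -> Optional[list[tuple[datetime, str, str]]]:
    """Merge events in UTC order, or return None when alignment is unverified."""
    if set(anchors) != set(sources):
        return None  # a source without an anchor cannot be checked
    stamps = list(anchors.values())
    stamps += [t for events in sources.values() for t, _ in events]
    if any(t.utcoffset() is None for t in stamps):
        return None  # a naive timestamp has no known zone
    if max(anchors.values()) - min(anchors.values()) > TOLERANCE:
        return None  # the clocks disagree on the shared event
    return sorted(
        (t.astimezone(timezone.utc), name, label)
        for name, events in sources.items()
        for t, label in events
    )


utc, plant = timezone.utc, timezone(timedelta(hours=-5))  # illustrative offset
sources = {
    "inspection": [(datetime(2024, 6, 10, 9, 20, tzinfo=plant), "first reject")],
    "sensor": [(datetime(2024, 6, 10, 14, 5, tzinfo=utc), "temperature spike")],
}
anchors = {
    "inspection": datetime(2024, 6, 10, 8, 1, tzinfo=plant),
    "sensor": datetime(2024, 6, 10, 13, 0, tzinfo=utc),
}
timeline = aligned_timeline(sources, anchors)
print([label for _, _, label in timeline])  # ['temperature spike', 'first reject']
```

Read as wall-clock values, 09:20 would sort before 14:05 and reverse the
apparent order of cause and effect.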

**5. Propose ranked candidate causal chains.** Each one carries supporting *and
contradicting* evidence on every link, plus the cheapest test that would confirm
or kill it. Never one confident verdict: a confident wrong root cause closes
the investigation, and the fix then fails.
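
A sketch of a structure that keeps every candidate visible and exposes a tie.
The weakest-link count used for ranking is a deliberately crude assumption, not
the method `root-cause-capa` uses; the classes and the evidence are
hypothetical.

```python
from dataclasses import dataclass


@dataclass
class Link:  # hypothetical: one step in a causal chain
    claim: str
    supports: list[str]
    contradicts: list[str]


@dataclass
class Candidate:  # hypothetical: a chain plus its discriminating test
    name: str
    links: list[Link]
    cheapest_test: str

    @property
    def score(self) -> int:
        # Assumption: a chain is only as strong as its weakest link.
        return min(len(k.supports) - len(k.contradicts) for k in self.links)


def rank(candidates: list[Candidate]) -> tuple[list[Candidate], list[Candidate]]:
    """Return all candidates in order, and those sharing the top score."""
    ordered = sorted(candidates, key=lambda c: c.score, reverse=True)
    leaders = [c for c in ordered if c.score == ordered[0].score]
    return ordered, leaders


candidates = [  # illustrative evidence only
    Candidate("tool wear",
              [Link("insert worn", ["tool life log"], []),
               Link("wear shifts the size", ["drift in inspection data"], [])],
              "change the insert and remeasure"),
    Candidate("loose fixture",
              [Link("clamp slipped", [], ["torque check passed"])],
              "recheck clamp torque"),
    Candidate("material lot",
              [Link("new lot differs", ["receipt date", "hardness record"],
                    ["other parts from the lot passed"])],
              "run retained stock from the previous lot"),
]
ordered, leaders = rank(candidates)
print([c.name for c in leaders])  # ['tool wear', 'material lot']
```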

**6. Draft the 8D.** D1 to D5 and D7 populated from the evidence. D6 and D8
stay as structured placeholders, because they need a real-world outcome and a
human signature.
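
A sketch of the fill rule, using the eight-discipline headings from
`root-cause-capa` rather than the plant's controlled template. The placeholder
field names and the function are hypothetical.

```python
# Headings from root-cause-capa; the plant's controlled template takes precedence.
TITLES = {
    "D1": "Team",
    "D2": "Problem description",
    "D3": "Interim containment",
    "D4": "Root cause",
    "D5": "Chosen corrective actions",
    "D6": "Implement and verify",
    "D7": "Prevent recurrence",
    "D8": "Close and recognize",
}
# Hypothetical fields that a person completes later.
PLACEHOLDERS = {
    "D6": ("result", "verified_by", "verified_on"),
    "D8": ("signed_by", "signed_on"),
}


def draft_8d(evidence: dict[str, str]) -> dict[str, dict]:
    """Fill D1 to D5 and D7; leave D6 and D8 blank even if text is supplied."""
    report = {}
    for key, title in TITLES.items():
        if key in PLACEHOLDERS:
            body = dict.fromkeys(PLACEHOLDERS[key])  # every field starts as None
        else:
            body = evidence[key]  # a missing section raises KeyError
        report[key] = {"title": title, "body": body}
    return report


report = draft_8d({key: f"draft text for {key}" for key in TITLES})
print(report["D6"]["body"])
# {'result': None, 'verified_by': None, 'verified_on': None}
```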

**7. Produce the customer-facing pack with a redaction pass.** **Gate 2**
follows: the pack is held until the redaction diff has been reviewed.

---

## Approval gates

| Gate | Where | What it protects |
|---|---|---|
| 1 | After step 2 | The quality owner confirms the finding, the cited requirement, the suspect scope and the containment plan |
| 2 | After step 7 | Nothing customer-facing leaves without review of the **redaction diff** |

The redaction pass is a reviewable diff, never a silent filter. The internal 8D
carries cost data, other customers' names, supplier identity and internal
process detail; the customer version must not. **A recurrence stays in the
customer version**: removing it is misrepresentation, not redaction.
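
A minimal sketch of redaction as a diff, using the standard library's
`difflib`. The term list, the `Recurrence:` line prefix, the function names and
the sample text are assumptions made for illustration.

```python
import difflib

RECURRENCE = "Recurrence:"  # hypothetical prefix marking the recurrence line


def redact(lines: list[str], sensitive: list[str]) -> list[str]:
    """Replace each listed term in place; lines are never dropped."""
    redacted = []
    for line in lines:
        for term in sensitive:
            line = line.replace(term, "[redacted]")
        redacted.append(line)
    return redacted


def redaction_diff(internal: list[str], customer: list[str]) -> list[str]:
    """Return the diff for review, refusing a version that lost a recurrence line."""
    def count(lines: list[str]) -> int:
        return sum(line.startswith(RECURRENCE) for line in lines)

    if count(customer) < count(internal):
        raise ValueError("recurrence removed: misrepresentation, not redaction")
    return list(difflib.unified_diff(
        internal, customer, fromfile="internal", tofile="customer", lineterm=""
    ))


internal = [  # illustrative content
    "Supplier: Example Castings",
    "Scrap cost: 1200",
    "Recurrence: yes, after a closed CAPA",
]
customer = redact(internal, ["Example Castings", "1200"])
diff = redaction_diff(internal, customer)
print("\n".join(diff))
```

A term list only catches the terms someone thought to list, so the reviewer
reads the unchanged lines as well as the changed ones.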

---

## Output

**Every document this skill produces is printed in the reply, in full.**
Also saving a copy to a file is fine (Word or Excel per
`../../shared/replies.md`, never `.txt`); a file *instead of* the reply is not.
The person reads the reply, and every delimited block and outbound check lives
in it. A document that exists only on disk has been neither seen nor checked.
**A record handed to another skill is saved and summarised, never pasted as
raw YAML**; memory blocks are written where the plant's memory lives; and the
name on an approval is asked, never taken from the account. All three per
`../../shared/replies.md`.

The chain produces the NCR in the plant's controlled template, the containment
plan ordered by urgency, the recurrence finding (including whether the previous
fix held), the ranked candidate causes with their discriminating tests, the
drafted 8D, the evidence appendix, and the redacted customer pack.

**The figures block** is required and sits inside the evidence appendix. Every
measurement, control limit, ratio and count the chain states is printed from
the computation and listed alongside that computation, and the prose quotes the
block. Two member skills doing the same arithmetic must not arrive at two
different multiples of the same limit. Per `../../shared/computed-figures.md`.
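
A sketch of computing once and quoting everywhere. The keys, the two-decimal
rounding rule and the runout values are hypothetical;
`../../shared/computed-figures.md` governs the real block.

```python
from decimal import ROUND_HALF_UP, Decimal


def build_figures(measured: Decimal, limit: Decimal) -> dict[str, tuple[str, str]]:
    """Map each figure to (printed value, how it was obtained)."""
    # Assumption: ratios are rounded once, half up, to two decimals.
    ratio = (measured / limit).quantize(Decimal("0.01"), rounding=ROUND_HALF_UP)
    return {
        "measured_mm": (str(measured), "input"),
        "limit_mm": (str(limit), "input"),
        "multiple_of_limit": (str(ratio), f"{measured} / {limit}"),
    }


figures = build_figures(Decimal("0.070"), Decimal("0.030"))  # illustrative values
# The prose quotes the stored string and does no arithmetic of its own.
sentence = f"Runout was {figures['multiple_of_limit'][0]} times the limit."
print(sentence)  # Runout was 2.33 times the limit.
```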

Where the leading candidate points at purchased material, the **supplier-caused
flag** is raised, and that flag triggers Chain 5. See
`supplier-escape-to-alternate-source`.

**The Quality command-center page is the Quality Register.** It lists open
corrective actions, carries the NCR and the 8D by reference, and is updated in
place per
`../../shared/live-dashboard.md`. **The chain writes no register row of its
own.** `ncr-writeup` writes the row at step 2 and `root-cause-capa` adds the
8D fields at step 6, both keyed `<site>_<ncr_ref>`, so one chain run leaves
one row. The chain reports the register once, at the end: the dashboard line
with its URL and the sensitivity line, or the fallback with *"The Quality
Register was not updated: [reason]."* It is reported as updated only when a
publish returned a URL in this run, and never as shared. Read
`../../shared/command-center.md`.
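
A sketch of why two writers leave one row, with an in-memory dict standing in
for the register. The key format and the fallback sentence come from this
section, and the fields and the success wording from `ncr-writeup` and the
register record contract; the function names are hypothetical, and the
sensitivity line is left out.

```python
from typing import Optional


def upsert(register: dict[str, dict], site: str, ncr_ref: str, fields: dict) -> str:
    """Create the row if absent, then merge fields into it."""
    key = f"{site}_{ncr_ref}"
    register.setdefault(key, {}).update(fields)
    return key


def report_line(site: str, published_url: Optional[str], reason: str) -> str:
    """Say 'updated' only when a publish in this run returned a URL."""
    if published_url:
        return f"Updated **{site}: Quality Register**, {published_url}. Private to you until you share it."
    return f"The Quality Register was not updated: {reason}."


register: dict[str, dict] = {}
upsert(register, "siteA", "NCR-1", {"status": "awaiting_approval"})  # ncr-writeup, step 2
upsert(register, "siteA", "NCR-1", {"eight_d_step": "D5 drafted; D6 and D8 placeholders"})  # root-cause-capa, step 6
print(len(register))  # 1
print(report_line("siteA", None, "publish returned no URL"))
# The Quality Register was not updated: publish returned no URL.
```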

---

## Edge cases and failure modes

- **The requirement cannot be located**: the chain **blocks at step 2**. Never
  invent one. Blocking is a complete and honest outcome.
- **Traceability is incomplete**: the suspect scope **widens**, and the output
  says why. Never narrow it to make the number look better.
- **The clocks cannot be aligned**: step 4 refuses to correlate. Analysis that
  does not depend on timing still runs, and the output says which is which.
- **Two candidates are supported equally**: present both. A stated tie is a
  real finding, and it names the test that would settle it.
- **No prior history exists**: say so. Absence of a recorded recurrence is not
  evidence of a one-off.
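
The traceability rule can be sketched as follows, assuming each lot maps to one
material batch or to nothing when the trace is missing. The mapping, the
function and the lot names are hypothetical.

```python
from typing import Optional


def suspect_scope(lots: dict[str, Optional[str]], implicated: str) -> dict[str, str]:
    """Map each suspect lot to the reason it is in scope."""
    scope = {}
    for lot, batch in lots.items():
        if batch == implicated:
            scope[lot] = "traced to the implicated batch"
        elif batch is None:
            # A lot leaves the scope only on a positive trace to another batch.
            scope[lot] = "traceability incomplete, cannot be excluded"
    return scope


lots = {"LOT-A": "B7", "LOT-B": "B8", "LOT-C": None}  # illustrative
print(sorted(suspect_scope(lots, "B7")))  # ['LOT-A', 'LOT-C']
```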

---

## Degradation

| Not available | What happens |
|---|---|
| The quality document library | Report "no searchable history available" at step 3. **Never stay silent**, because silence reads as "no recurrence" |
| The sensor export, or it misses the event window | Say so. Do not reason from adjacent data as if it were the event |
| The plant's 8D template | Use the standard eight-discipline structure and flag that the controlled template was unavailable |
| A CMMS connector (Limble or any other) | See below |

**Check the freshness of every export before correlating on it.** A scheduled
export that silently stopped produces a timeline with a hole in it, and the
hole looks like an absence of evidence rather than an absence of data. State
the coverage window of each source in the evidence appendix.
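
A minimal sketch of finding such holes, including one at either end of the
event window. The two-hour threshold, the function name and the hourly sample
readings are assumptions.

```python
from datetime import datetime, timedelta, timezone


def coverage_gaps(
    stamps: list[datetime], start: datetime, end: datetime, max_gap: timedelta
) -> list[tuple[datetime, datetime]]:
    """Return the spans of [start, end] longer than max_gap that hold no data."""
    inside = sorted(t for t in stamps if start <= t <= end)
    # Adding the window edges catches an export that began late or stopped early.
    edges = [start, *inside, end]
    return [(a, b) for a, b in zip(edges, edges[1:]) if b - a > max_gap]


def at(hour: int) -> datetime:
    """Illustrative helper: a fixed day, in UTC."""
    return datetime(2024, 6, 10, hour, tzinfo=timezone.utc)


readings = [at(h) for h in range(6, 11)]  # the export stops after 10:00
gaps = coverage_gaps(readings, at(6), at(14), timedelta(hours=2))  # assumed threshold
for a, b in gaps:
    print(f"no data {a:%H:%M} to {b:%H:%M}")  # no data 10:00 to 14:00
```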

**If Limble isn't included, or no CMMS connector is live**, the impact here is
minor. Maintenance history arrives in the same scheduled export as everything
else, and the maintenance-correlation check runs on it unchanged. What changes
is freshness: name maintenance explicitly as an export-sourced input in the
evidence appendix rather than letting it read as live, because a repair logged
after the last export will not be on the timeline at all.

---

## Chain position

**This is Chain 2 itself.** Members: `ncr-writeup`, `root-cause-capa`.

**Metrics.** CAPA closure time and first-pass yield, both owned by
`root-cause-capa`. `ncr-writeup` also moves nonconformance closure time and
escape response time inside this chain; the chain does not claim them, because
it is named for the corrective-action loop.

---

## Reference files

| File | Load when |
|---|---|
| `../ncr-writeup/SKILL.md` | Steps 2 and 3 |
| `../root-cause-capa/SKILL.md` | Steps 4 to 7 |
| `../../shared/contracts/ncr.md` | The handoff, and what blocks `root-cause-capa` |
| `../../shared/command-center.md` | The Quality page, and when "updated" may be said |
| `../../shared/live-dashboard.md` | The Quality Register: one row per NCR, the banner, the fallback |
| `../../shared/computed-figures.md` | Before stating any figure — the figures block |
| `../../shared/approval-gates.md` | At both gates — a gate is a pause, and how to say where the chain stopped |
