---
name: morning-plant-pulse
description: "Runs the overnight chain that has the morning production report waiting before anyone asks for it: joins last night's planning, production and maintenance exports, flags the mismatched keys, then computes output against plan, OEE with its three components, downtime ranked two ways, priced losses and the exceptions needing a decision. Stores a record per production day and keeps one Operations Command Center dashboard per site up to date, with a 14 and 30 day trend. Safe to run unattended. Use when someone says \"run the morning pulse,\" \"do the overnight report,\" \"morning plant pulse,\" \"update the operations dashboard,\" or schedules the daily production run."
compatibility: "Requires none. Chains data-consolidate and daily-production-report, then publishes the site's Operations Command Center dashboard to the Claude artifact store where the artifact tools exist, else offers the page in the conversation. Reads M365 exports, NetSuite or Infor M3, and a CMMS connector where connected; runs on the export folder alone. Writes to no system of record, so it is safe to schedule. Asks nothing, is idempotent, reports its own gaps."
---

# Morning Plant Pulse

Chain 3. `data-consolidate` → `daily-production-report` → publish.

**The only scheduled chain, and the only one with no approval gate.** Those two
facts are the same fact: it reads, it produces a page, and it writes to no
system of record. The dashboard it publishes lives in the user's own Claude
artifact store, which is not a system of record either. That is precisely why
it is safe to run unattended, and why no other chain in this build should ever
be scheduled.

The page is rebuilt overnight so it exists before the morning meeting. A
supervisor otherwise spends sixty to ninety minutes assembling it by hand out
of the same four or five exports. **The first run creates one dashboard per
site; every later run updates that same dashboard**, so nobody has to save
over yesterday's page.

**Quick start**

```
→ Join last night's exports; flag mismatched keys by class
→ Compute output vs plan, OEE with its three components shown separately
→ Downtime ranked BOTH ways: by minutes and by frequency
→ Price the losses. Week-over-week movers come from the stored day records
→ Write the day record, keyed <site>_<YYYY-MM-DD>. Missing export? data_complete: false
→ Find the dashboard: stored URL, then exact title. Neither? Create it
→ Say "updated" ONLY when the publish returned a URL in this run
→ Can't publish? Page saved to pulse-output/ + "the dashboard was not updated"
→ Reply: ~150-word summary naming the page; full page in the reply only if nothing could be written
→ Export did not land? STILL RUN. Gap at the top, gap in the trend, never a zero
→ Ask nothing. There is nobody there at 4am
→ Idempotent: a re-run overwrites that day's record on the same dashboard
```

---

## Inputs

**First, find the plant setup.** From the task's own folder (never `cd` into
the plugin), run
`python3 -I <this skill's folder>/../../shared/scripts/plant_setup.py find`
and do its `setup_page_first` step. Then read the profile at `profile_path`
and any rate at `rates_path`, per `../../shared/replies.md`.

| Input | Source | Form |
|---|---|---|
| Planning, production and maintenance exports | The M365 export folder | CSV/XLSX |
| Standard cost, open work orders | The ERP (NetSuite or Infor M3) | Connector |
| Maintenance work orders in progress | CMMS | CMMS connector, else the maintenance export |
| Stored day records, for the trend and week-over-week | The dashboard's own `pulse_days` collection | `ArtifactData` `query`, per `../../shared/contracts/pulse-day-record.md` |
| The dashboard's URL | The `## Dashboards` line on the Open work page, then an exact-title lookup | Open work page, `Artifact` `list` |
| Source clocks, shift pattern, day boundary | `## Plant context` | Config |

---

## The three steps

**First, run the compute engine.** Steps 1 and 2 are done in code that ships
with this skill, so every run computes the same numbers the same way:

```
python3 -I <this skill's folder>/scripts/pulse_compute.py --exports <export folder> \
  --out pulse-output [--day YYYY-MM-DD] [--profile <profile_path>] [--rates <rates_path>]
```

It applies the ladder, the eight classes and the integrity flags of
`data-consolidate`, and the OEE, ranking, pricing and exception rules of
`daily-production-report`. It writes three files: `figures.csv` (the figures
block, one row per number with its filter), `pulse_model.json` (everything the
page shows, already computed) and `day_records.json` (one day record per
covered day). **Build the page from `pulse_model.json` and quote
`figures.csv`. Never recompute, retype or round a number they hold.** The
judgment stays yours: the wording, which exceptions are significant, the
reschedule move, the publish. What each key holds is in
`reference/compute-engine.md`. **If the engine cannot run** (no code
execution) **or exits non-zero**, do steps 1 and 2 as written below and say
which of the two happened; never mix engine output with hand-run steps.
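
A minimal sketch of that choice, showing that only a clean exit selects the
engine's output and that the reason is kept either way. `choose_path` and its
labels are hypothetical, not part of the skill's scripts, and a throwaway
command stands in for `pulse_compute.py`.

```python
import subprocess
import sys


# Hypothetical helper: not shipped with the skill.
def choose_path(cmd):
    """Return (path, reason). The path is 'engine' only on a clean exit."""
    try:
        result = subprocess.run(cmd, capture_output=True, text=True)
    except OSError as err:
        # The process never started, e.g. the executable is missing.
        return "manual", f"engine could not run: {err}"
    if result.returncode != 0:
        return "manual", f"engine exited {result.returncode}"
    return "engine", "engine exited 0"


# Stand-in command that exits non-zero, in place of pulse_compute.py.
path, reason = choose_path([sys.executable, "-c", "raise SystemExit(3)"])
print(path, "|", reason)
```

On the `manual` path the caller would read none of the files a failed run left
behind, which is what keeps the two sources from mixing.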

**The `safety:` lines the engine prints lead the reply and the page, word for
word without the prefix, on every run**, even when a check fails or the short
page is not written. Add a line in the same form for any machine that only a
CMMS connector shows as seized, down or under repair. If the engine printed
none, name each machine whose records show one of those states, then write *"Follow your
plant's lockout procedure before anyone works on a machine. This is not a
safety assessment, and a machine this report does not name is not cleared."*
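
One way to assemble those lead lines: the
engine prints each one on its own line starting with `safety:`, and the
CMMS-only lines arrive already worded and go above the engine's lines.
`lead_lines` and its parameters are hypothetical; the per-machine wording is
from `../daily-production-report/SKILL.md`, and the closing notice is quoted
from the rule.

```python
PREFIX = "safety:"
NOTICE = (
    "Follow your plant's lockout procedure before anyone works on a machine. "
    "This is not a safety assessment, and a machine this report does not name "
    "is not cleared."
)


# Hypothetical helper; reads one `safety:` line per printed line.
def lead_lines(engine_output, cmms_lines, flagged_machines):
    """Return the lines that open both the reply and the page."""
    printed = [
        line[len(PREFIX):].lstrip()  # drop the prefix, keep the wording
        for line in engine_output.splitlines()
        if line.startswith(PREFIX)
    ]
    if printed:
        return cmms_lines + printed
    # The engine printed none: name each machine, then the notice.
    named = [
        f"Lock out {machine} before anyone works on it. "
        f'Precaution, not a finding: {record} on {day} records "{words}".'
        for machine, record, day, words in flagged_machines
    ]
    return named + cmms_lines + [NOTICE]
```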

**A lockout line is an instruction, not a status.** On the page and
in any summary or message, write *lock it out*; never *it is locked out* or *keep
it locked out*, unless a person or a record says that it is. The lockout lines
stay on the page even then.
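
The wording rule can be checked mechanically before anything is emitted. A
rough sketch, assuming each drafted sentence is paired with the machine it is
about; the function name is hypothetical, and the pattern catches only the
phrasings named here and their plurals.

```python
import re

# Matches "is/are locked out" and "keep it/them locked out", not "lock it out".
STATUS_CLAIM = re.compile(
    r"\b(?:is|are|keep\s+(?:it|them))\s+locked\s+out\b", re.IGNORECASE
)


# Hypothetical check; `confirmed` is assumed to hold the machines that a
# person or a record says are locked out.
def unsupported_claims(sentences, confirmed):
    """Return sentences that state a lockout nobody has confirmed."""
    return [
        text
        for machine, text in sentences
        if machine not in confirmed and STATUS_CLAIM.search(text)
    ]
```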

**1. Join the exports** through `data-consolidate`, on the records the plant
already has, with mismatched keys flagged by class.

**2. Compute the report** through `daily-production-report`: output against
plan, equipment losses ranked by minutes and by frequency, priced in dollars,
and the exceptions that need a decision today. **Week-over-week movers come
from the stored day records**, read at the start of step 3 before the page is
built, never from a prior page. The pulse hands that history to step 6 of
`daily-production-report`.
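
The engine owns the real rankings; this sketch only shows why two are needed.
It assumes each stop is a `(reason, minutes)` pair, and the function name and
the stops are made up for illustration.

```python
from collections import Counter


# Hypothetical helper; not the engine's ranking code.
def rank_downtime(stops):
    """Return (by_minutes, by_frequency), each sorted highest first."""
    minutes, count = Counter(), Counter()
    for reason, mins in stops:
        minutes[reason] += mins
        count[reason] += 1
    return minutes.most_common(), count.most_common()


# Illustrative stops: one long failure and several short ones.
stops = [("Spindle fault", 90), ("Jam", 5), ("Jam", 6), ("Jam", 4)]
by_minutes, by_frequency = rank_downtime(stops)
```

The long failure leads one ranking and the repeated short stop leads the other,
so either ranking alone would hide a loss.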

**3. Publish the dashboard.** Per `../../shared/live-dashboard.md`, which names
every tool call. In order:

1. **Find the dashboard.** The `## Dashboards` line on the Open work page first; then
   `Artifact` `list` for the exact title *"<Site>: Operations Command
   Center"*; only when both find nothing does this run create it. A scheduled
   run starts with no memory of earlier runs, so it looks every time.
2. **Build the day record** for the production day, every field, per
   `../../shared/contracts/pulse-day-record.md`, keyed `<site>_<YYYY-MM-DD>`.
   A missing export makes it `data_complete: false` with the gap named. Its
   metrics are null, never zero.
3. **Existing dashboard:** `read` it, `query` `pulse_days`, `set` the day
   record, compute the trend from the stored records in code, then publish to
   the same `url`. **First run:** back-fill (below), publish with
   `capabilities: {db: {}}` and the fixed title, `batch` the records against
   the new URL, write the URL to the `## Dashboards` line on the Open work
   page, then `open` the dashboard so it is what the person sees.
4. **Render the short Operations page,** after the publish so it can link
   to the dashboard: `python3 -I <this skill's folder>/scripts/render_short.py
   --out pulse-output [--full-page-url <url>]`. It writes
   `operations-short-<site>-<day>.html` beside the figures and checks itself;
   on a failed check it writes nothing, and the reply says so. It is a
   separate page from the dashboard and never replaces it. Per
   `reference/short-page.md`.
5. **Report it,** as the last line of the run: *"Updated **Fairview:
   Operations Command Center**, `<url>`. Private to you until you share it."*
   Or the fallback: the page saved as
   `pulse-output/operations-<site>-<day>.html` (in the reply only when no
   file can be written), its placement line, and
   *"The dashboard was not updated: [reason]."*

**Say "updated" only when the publish returned a URL in this run.** Never
"shared," never "scheduled," never "posted." The dashboard is private until
the user shares it, and the pulse never shares it. A run that says "updated"
without a URL from this run has told the meeting to trust a page nobody
rebuilt.
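
A minimal sketch of tying the claim to the evidence: the success line is
reachable only through a URL returned in this run. `closing_lines`, its
parameters and the sentence saying where the page went are hypothetical; the
other wording follows this skill.

```python
# Hypothetical helper. `url` must come from this run's publish call,
# never from the stored `## Dashboards` line.
def closing_lines(site, url, page_path, reason):
    """Return the last line(s) of the reply."""
    if url:
        return [
            f"Updated **{site}: Operations Command Center**, {url}. "
            "Private to you until you share it."
        ]
    # Assumed wording for where the fallback page ended up.
    where = f"Page saved as {page_path}." if page_path else "Full page is in this reply."
    return [
        where,
        "Save it over yesterday's.",
        f"The dashboard was not updated: {reason}.",
    ]
```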

**Only the pulse publishes the Operations dashboard.** `daily-production-report`
run alone, and Chain 4, keep offering their page in the conversation. Two
dashboards showing the same numbers is how a meeting ends up arguing about
which one is right.

**Back-fill on the first run only.** When the exports cover several production
days, the run that creates the dashboard writes a record for every day the
planning, production and downtime exports fully cover, so the trend opens with
history. A day they only partly cover is written `data_complete: false`, so it
shows as a gap rather than as a bad day. Later runs write their own day.
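
A sketch of which days get a record and how a partial day is stored. The key
shape and `data_complete` come from this skill; the `record_key`, `gaps` and
`oee` fields come from `../../shared/contracts/pulse-day-record.md`, which has
the full field list. The function names and the sample days are illustrative.

```python
REQUIRED = ("planning", "production", "downtime")


# Hypothetical helpers; only some of the record's fields are shown.
def day_record(site, day, fully_covered, oee_by_day):
    """`fully_covered` maps each export to the days it covers in full."""
    missing = [name for name in REQUIRED if day not in fully_covered[name]]
    return {
        "record_key": f"{site}_{day}",
        "data_complete": not missing,
        "gaps": missing,
        "oee": None if missing else oee_by_day[day],  # null, never zero
    }


def records_to_write(site, first_run, own_day, seen_days, fully_covered, oee_by_day):
    """Back-fill every day seen on the first run; afterwards write one day."""
    days = sorted(seen_days) if first_run else [own_day]
    return [day_record(site, d, fully_covered, oee_by_day) for d in days]


# Illustrative coverage: the second day has no complete downtime export.
seen = {"2025-01-06", "2025-01-07"}
covered = {"planning": seen, "production": seen, "downtime": {"2025-01-06"}}
first = records_to_write("Fairview", True, "2025-01-07", seen, covered, {"2025-01-06": 0.71})
```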

What the page holds, panel by panel, is in `reference/operations-dashboard.md`.

---

## What "safe to run unattended" actually requires

Three properties. Each is a real constraint, not a nicety.

**It asks nobody anything.** There is no one at 4am to answer. Where an
attended run would ask which date range or which of several exports to use, the
unattended run takes the production-day range from the `## Plant context` block
and **says which it used**. **With no Plant context at all**, it uses the latest
complete production day present in the exports, says so in the freshness
banner, and lists *no plant profile* among the gaps. It never blocks on the
missing profile, and never picks today's date, which has no data. A run that
blocks on a question produces no report, and no report at all is worse than a
partial one, because the gap is only discovered at the meeting. The publish
step asks nothing either: where two artifacts carry the exact title, it uses
the one at the stored URL, else the most recently updated, and names both.
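
A minimal sketch of choosing the day without asking, simplified to a single day
rather than a range. `pick_day`, its parameters and the extra gap for exports
with no complete day are assumptions.

```python
from datetime import date


# Hypothetical helper; assumes the profile has already resolved to one day.
def pick_day(profile_day, complete_days, today):
    """Return (day, basis, gaps). The basis goes in the freshness banner."""
    if profile_day is not None:
        return profile_day, "from Plant context", []
    gaps = ["no plant profile"]
    earlier = [d for d in complete_days if d < today]  # never today's date
    if not earlier:
        # Assumed handling: still a reported gap, not a question.
        return None, "no usable day", gaps + ["no complete production day"]
    return max(earlier), "latest complete day in the exports", gaps


day, basis, gaps = pick_day(None, [date(2025, 1, 6), date(2025, 1, 7)], date(2025, 1, 8))
```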

**Asking nobody does not mean deciding for them.** Where plan and output spell
a part differently, the unattended run neither drops the row nor joins it
silently. It shows the variance **labelled provisional**, shows both spellings
verbatim, and lists each normalization it relied on as **proposed, awaiting
approval**, for whoever reads the page to accept or reject. Normalizations on
the profile's `### Approved normalizations` list are used as they stand; each
overnight run rebuilds the dataset, so that list is what carries a yes from one
night to the next. This is not a gate, because nothing is applied and nothing
is written. The rule is in `../../shared/approval-gates.md`, *When nobody is
there to ask*.
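
A sketch of the possible outcomes for a pair of spellings. It assumes the
approved list can be read as `(plan, output)` pairs, and it swaps in a simple
trim, case-fold and leading-zero strip for the real `data-consolidate` ladder;
all names here are hypothetical.

```python
# Stand-in normalization, not the data-consolidate ladder.
def normalize(key):
    return key.strip().casefold().lstrip("0")


# Hypothetical helper; `approved` is assumed to hold (plan, output) pairs.
def match_part(plan_key, output_key, approved):
    """Label a match without dropping the row or joining it silently."""
    if plan_key == output_key or (plan_key, output_key) in approved:
        return {"status": "matched"}
    if normalize(plan_key) == normalize(output_key):
        return {
            "status": "provisional",
            "spellings": (plan_key, output_key),  # verbatim, never cleaned
            "normalization": "proposed, awaiting approval",
        }
    return {"status": "unmatched", "spellings": (plan_key, output_key)}
```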

**A list of data problems holds problems, and it is built by class number.**
Take the classified mismatches from step 1 and route each class before any
row is numbered:

| Class | Where it goes |
|---|---|
| 1 orphan, 2 format drift, 3 leading zeros, 4 revision suffix, 5 case and whitespace, 8 duplicate key | The numbered **Data problems** table, and its count |
| 7 date window | The coverage line in the freshness banner. Not a numbered row |
| 6 genuine one-sided record | **"Checked, nothing wrong"**, a separate block after the table. Never a row number, never in the count |
| 6 with `contradicted_by` set | The numbered **Data problems** table, as *one-sided, contradicted by* the named record, and its count. Never "Checked, nothing wrong" |
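
The table reads as a short routing function. A minimal sketch that takes each
mismatch as a class number paired with its record; `contradicted_by` comes from the
table, while `route` and the other names are hypothetical.

```python
# Hypothetical helper; `mismatches` holds (class number, record) pairs.
def route(mismatches):
    """Return (numbered_problems, coverage, checked_nothing_wrong)."""
    problems, coverage, checked = [], [], []
    for cls, m in mismatches:
        if cls == 7:
            coverage.append(m)  # freshness banner only
        elif cls == 6 and not m.get("contradicted_by"):
            checked.append(m)  # never numbered, never counted
        else:
            problems.append(m)  # classes 1-5 and 8, plus contradicted 6
    # Number only after routing, so the last row number equals the count.
    return list(enumerate(problems, start=1)), coverage, checked
```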

A record's class comes from its own type and dates, never from a part number
someone recognises. A Class 6 record that appears in the table *and* in the
"Checked, nothing wrong" recap has still been counted as a problem; it belongs
in the recap only. **A duplicate key is counted by the rows that collide at the
tab's grain, from the query** (work order, shift and production day). If
WO-88201 has three rows, the two on the 07:00 shift (509 and 480 good) are the
duplicate; the 95 on the 23:00 shift is its own shift. Say both numbers, and
the figures block shows the filter.

A downtime record from `breakdown-diagnosis` with no `safety_flagged` is
**blocked**: listed first under "Blocked — safety status unknown," and held out
of both rankings, the totals and the pricing. MES and historian rows are
untouched. Both rules are in `../daily-production-report/SKILL.md`, steps 7
and 8. The day record carries the same split: `data_problems_count` is the
table's count, and a blocked record is outside every downtime figure stored.
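
A sketch of both checks, using the WO-88201 rows. The production date and
both function names are placeholders, and it reads "no
`safety_flagged`" as missing or null, so an explicit `False` counts as a known
status.

```python
from collections import defaultdict


# Hypothetical helpers; each row is (work order, shift, production day, good).
def colliding_rows(rows):
    """Return only the rows that share work order, shift and production day."""
    groups = defaultdict(list)
    for row in rows:
        groups[row[:3]].append(row)
    return [row for group in groups.values() if len(group) > 1 for row in group]


def split_blocked(downtime):
    """Return (blocked, usable). Only usable rows are ranked, totalled, priced."""
    blocked, usable = [], []
    for rec in downtime:
        unknown = rec.get("safety_flagged") is None  # missing or null
        is_blocked = rec["source_system"] == "breakdown_diagnosis" and unknown
        (blocked if is_blocked else usable).append(rec)
    return blocked, usable


rows = [  # the date is a placeholder
    ("WO-88201", "07:00", "2025-01-07", 509),
    ("WO-88201", "07:00", "2025-01-07", 480),
    ("WO-88201", "23:00", "2025-01-07", 95),
]
duplicates = colliding_rows(rows)
```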

**It is idempotent.** A re-run for the same production day overwrites that
day's record by key and updates the same dashboard, rather than adding a
second record or creating a second page. Somebody will re-run it, after a late
export lands or because the first run was mistrusted, and two reports for one
day is worse than one because the meeting then argues about which is right.
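
The property follows from writing by key rather than appending. A minimal
sketch with a plain dict standing in for the `pulse_days` collection;
`store_day` and the values are hypothetical.

```python
# A dict stands in for the dashboard's `pulse_days` collection.
pulse_days = {}


# Hypothetical helper: the key is derived from site and day, never generated.
def store_day(store, site, day, record):
    store[f"{site}_{day}"] = record


# The first run is missing an export; a late export lands and the day is re-run.
store_day(pulse_days, "Fairview", "2025-01-07", {"data_complete": False, "oee": None})
store_day(pulse_days, "Fairview", "2025-01-07", {"data_complete": True, "oee": 0.68})
```

After both runs the store holds one record for the day, and it is the complete
one.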

**It reports gaps rather than failing on them.** If last night's export did not
land, the run still completes and says so at the top. A missing export is a
finding, not an exception. Silence, stale data and a crashed run all read the
same way to a supervisor at 6am: nothing to look at. A publish that fails is a
gap of the same kind: the run falls back and says so.

---

## Approval gates

**None, by design.** This chain is read-only and writes to no system of record.
That is the whole reason it can be scheduled.

Anything that would need a gate does not belong in this chain. The reschedule
proposals it produces are drafted for the scheduler and **never applied**.

**Publishing the dashboard is not a gate.** It writes to the user's own
artifact store, not to M365 or any system of record, and the page is private
until the user shares it. The `## Dashboards` line on the Open work page is
written without a gate for the same reason; never say the Open work page was
saved unless `saved` returned ok in this run. The `## Plant context` block is
never touched by this chain: changing it takes two turns and an approval nobody
is there to give.

---

## Scheduling

**The plugin does not schedule itself.** It provides a run that is safe to
execute unattended; the host provides the trigger. Read
`../../shared/scheduling.md`.

Never tell a user the report has been scheduled. Describing the run as
overnight is accurate; claiming to have scheduled it is not.

**Whether an unattended, scheduled session can publish is unverified.** The
run checks for the `Artifact` and `ArtifactData` tools every time and falls
back when they are absent. It never claims a scheduled run published.

---

## Output

**The reply is a summary of about 150 words; the full page is on the
dashboard or in a file.** When the publish did not return a URL, save the full
page as `pulse-output/operations-<site>-<YYYY-MM-DD>.html` and name that path.
The summary is the one in `../../shared/replies.md` (200 words at most), plus
one line per day record: its key, `data_complete`, the gap if any, and whether
it was stored. A request that picks or skips sections is not a request for the
whole report, so the requested sections go in the reply in full. **With no way
to write a file and no publish, print the full page in the reply instead.**

**A record handed to another skill is saved and summarised, never pasted as
raw YAML**; memory blocks are written where the plant's memory lives; and the
name on an approval is asked for, never taken from the account. All three per
`../../shared/replies.md`.

**The Operations Command Center dashboard:** *"<Site>: Operations Command
Center"*, one per site, created on the first run and updated in place after
that, per `../../shared/live-dashboard.md` and
`reference/operations-dashboard.md`. Its header reads *Updated [timestamp] ·
data as of [timestamp]*. Two panels:

- **Today:** the `safety:` lines and any safety-flagged diagnosis record first, then the freshness
  banner, never a footnote, then today's actions (issue, impact, next step,
  owner role, and whether it is a decision, an investigation or an
  observation, per step 4 of the report order in
  `../daily-production-report/SKILL.md`), then output against plan, OEE with its three components shown separately, downtime ranked both
  ways, priced losses, exceptions with a traced reschedule move per
  significant exception, "Blocked — safety status unknown," the numbered
  data-problems table with its count, and "Checked, nothing wrong" outside
  that count.
- **Trend:** OEE and its three components, output against plan, and downtime
  minutes for the last 14 and 30 days, and the week-over-week movers, all
  from the stored day records. A day with no data is a gap, never a zero.
  With no history yet, the panel says so and week-over-week is skipped.
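
A sketch of a trend that keeps gaps as gaps. The key shape and `data_complete`
come from this skill, the `downtime_minutes_total` field from
`../../shared/contracts/pulse-day-record.md`, and the week-over-week window
(the last seven days against the seven before, `data_complete` records only)
from `reference/operations-dashboard.md`; the function names and the sample
records are illustrative.

```python
from datetime import date, timedelta
from statistics import mean


# Hypothetical helpers.
def trend(records, site, end, days, field):
    """Return one value per calendar day, oldest first. None marks a gap."""
    points = []
    for back in range(days - 1, -1, -1):
        key = f"{site}_{(end - timedelta(days=back)).isoformat()}"
        rec = records.get(key)
        points.append(rec[field] if rec and rec["data_complete"] else None)
    return points


def week_over_week(points):
    """Change in the weekly average; None (skip) when either week has no data."""
    prior = [v for v in points[-14:-7] if v is not None]
    latest = [v for v in points[-7:] if v is not None]
    if not prior or not latest:
        return None
    return mean(latest) - mean(prior)


records = {  # illustrative values only
    "Fairview_2025-01-01": {"data_complete": True, "downtime_minutes_total": 40},
    "Fairview_2025-01-02": {"data_complete": True, "downtime_minutes_total": 60},
    "Fairview_2025-01-13": {"data_complete": False, "downtime_minutes_total": None},
    "Fairview_2025-01-14": {"data_complete": True, "downtime_minutes_total": 30},
}
points = trend(records, "Fairview", date(2025, 1, 14), 14, "downtime_minutes_total")
```

Gaps are left out of the means. Counting them as zero would make a missing
export look like a day with no downtime.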

Plus the structured dataset behind it so the numbers can be checked,
**including the figures block**, which matters most here because nobody is
watching the run. Every count on the page, and every count in any list of data
problems, is printed from a computation and listed with its filter, and the
page quotes the block. Every trend point is in the block too, with the records
it came from. A problem count that does not equal the problems listed under it
is the defect to look for. Per `../../shared/computed-figures.md`.
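
That defect can be caught by comparing the quoted count with the rows listed
under it. A minimal sketch against the columns of `figures.csv` (`id`,
`figure`, `value`, `unit`, `period`, `source`, `filter`); the sample row is
placeholder data, and `count_agrees` is hypothetical.

```python
import csv
import io


# Hypothetical check; reads the figure and value columns of figures.csv.
def count_agrees(figures_text, figure, listed_rows):
    """True when the quoted count equals the number of rows listed under it."""
    figures = {
        row["figure"]: row["value"]
        for row in csv.DictReader(io.StringIO(figures_text))
    }
    return int(figures[figure]) == len(listed_rows)


# Illustrative figures block with a single placeholder row.
sample = (
    'id,figure,value,unit,period,source,filter\n'
    '<id>,Data problems,2,<unit>,<period>,<source>,"classes 1-5, 8, contradicted 6"\n'
)
```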

**The day record(s)** — per `../../shared/contracts/pulse-day-record.md`, on
every run, stored or not: one line each in the reply (key, `data_complete`,
the gap, stored or *computed, not stored*), and the field and value table of
`../../shared/replies.md` on the page.

**The short Operations page** — a file, never pasted into the reply. Name
its path and give its decisions, one line each, above the last line. With no
code execution there is no short page; say so in one line.

**The last line** — the dashboard line with its URL; or, when the dashboard
could not be published, the page in the conversation, its placement line
(*"save it over yesterday's"*), and *"The dashboard was not updated:
[reason]."* Read `../../shared/command-center.md`.

---

## Edge cases and failure modes

- **Last night's export did not land** — run anyway, and report the gap
  prominently. Never silently reuse yesterday's data. The day is stored
  `data_complete: false`, and the trend shows a gap, never a zero.
- **Partial data, one line's export missing** — report on what is there and
  name what is missing.
- **A re-run for a day already reported** — overwrite that day's record and
  update the same dashboard. Never a second record, never a second page.
- **A late export lands after the run** — a re-run for that day overwrites its
  `data_complete: false` record with the complete one.
- **First run, no stored history** — back-fill what the exports fully cover.
  With nothing to back-fill, the trend panel says there is no history yet and
  week-over-week is skipped rather than shown empty.
- **The dashboard was renamed** — the title lookup cannot find it, so a new one
  is created. Say so, per `../../shared/live-dashboard.md`.
- **The publish fails or the tools are absent** — fall back: page in the
  conversation, placement line, "the dashboard was not updated." The run
  never stalls on it.
- **Reason codes heavily "Other"** — that coverage problem is a finding of its
  own, not something to smooth over.

---

## Degradation

| Not available | What happens |
|---|---|
| The export folder | Run connector-only and name every tab that could not be built. Never treat a missing tab as empty |
| The downtime cost-per-hour | Price scrap only, and say downtime is unpriced |
| Stored day records | Skip week-over-week; the trend panel says there is no history yet |
| The `Artifact` or `ArtifactData` tools, including on an unattended run | The page in the conversation, its placement line, and "the dashboard was not updated." The day record is still in the structured output, marked not stored. Never "updated," "scheduled" or "shared" |
| The Open work page can't be written, for the `## Dashboards` line | Find the dashboard by exact title, report the URL, and say the link was not saved |
| A CMMS connector (Limble or any other) | See below |

**If Limble isn't included, or no CMMS connector is live**, the effect on this
chain is negligible. It is an overnight batch, so an export cadence is already
the correct cadence: the maintenance rows simply arrive in the same scheduled
drop as production and planning. The freshness banner must name maintenance as
an export-sourced input so nobody assumes it is live.

---

## Chain position

**This is Chain 3 itself.** Members: `data-consolidate`,
`daily-production-report`, then this skill's own publish step.

**Metric.** OEE visibility and supervisor hours, both owned by
`daily-production-report`. The scheduled delivery is what earns the supervisor
hours: the report exists before anyone builds it by hand.

---

## Reference files

| File | Load when |
|---|---|
| `reference/compute-engine.md` | Before building the page: what `pulse_model.json` holds and how each part is labelled |
| `reference/short-page.md` | Step 3.4 — the short Operations page: what it holds, and how it differs from the dashboard |
| `../data-consolidate/SKILL.md` | Step 1 — the join and the eight mismatch classes, when the engine cannot run |
| `../daily-production-report/SKILL.md` | Step 2 — OEE, the rankings, the reschedule scope boundary |
| `../../shared/live-dashboard.md` | Step 3 — finding, creating and updating the dashboard, the tool calls, the fallback |
| `../../shared/contracts/pulse-day-record.md` | Step 3 — every field of the day record, and the gap rule |
| `reference/operations-dashboard.md` | Step 3 — the Today and Trend panels |
| `../../shared/scheduling.md` | Before claiming anything about the trigger |
| `../../shared/command-center.md` | The Operations page, and when "updated" may be said |
| `../../shared/computed-figures.md` | Before emitting — the figures block |
| `../../shared/approval-gates.md` | When a match rests on a normalization nobody has approved |
