# The compute engine: what it writes and how to read it

Load this file before building the page. The engine is `../scripts/pulse_compute.py`,
standard-library Python, run once per pulse. It reads the export folder
(CSV, or XLSX with one table per sheet), recognises each file by its header, and
computes every figure the Operations page prints. The page code selects and
formats; it does no arithmetic.

```
python3 -I ../scripts/pulse_compute.py --exports exports --out pulse-output \
  [--day 2026-08-31] [--profile <profile_path>] [--rates <rates_path>] [--diagnoses exports/diagnoses] \
  [--manifest columns.json] [--run-time 2026-09-01T04:10:00-04:00] [--tz America/New_York]
```

- `--day` is the production day asked for. Without it the engine takes the
  `Production day` the plant context names, else the latest day the plan,
  output and downtime exports all cover, and says which rule it used.
- `--profile` is any file holding the `## Plant context` block: `profile_path`
  from `plant_setup.py find` or, for an older profile, the memory file or a
  `plant-context.md` in the drop. Without one, the time zone and the day start
  are assumed and listed in `context.assumptions`.
- `--rates` is the `## Plant rates` file at `rates_path`; its downtime cost per
  hour wins over a value left in an older profile.
- The figures use one file per kind of export (for maintenance, the newest).
  The lockout list reads every downtime, maintenance and output file.
- `--safety-only`, in place of `--out`, prints the `safety:` lines and writes
  nothing. `daily-production-report` runs it this way.
- Breakdown-diagnosis records (YAML or JSON) are read from
  `exports/diagnoses/` unless `--diagnoses` names another folder.
- `--manifest` is only for a plant whose headers the engine does not
  recognise: `{"roles": {"<file>": "output"}, "columns": {"output": {"qty_good": "<header>"}}}`.
  A file it cannot place is listed in `context.files_not_used` with the reason.
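
The order in which the production day is chosen can be sketched as below. This
is a minimal sketch of the `--day` rule, not the engine's code: `choose_day`,
its parameters and the reason strings are the sketch's own.

```python
from datetime import date


# Hypothetical helper.
def choose_day(cli_day, context_day, plan_days, output_days, downtime_days):
    """Return (production day, how it was chosen)."""
    if cli_day is not None:
        return cli_day, "--day"
    if context_day is not None:
        return context_day, "plant context"
    # Only a day present in all three exports qualifies.
    shared = set(plan_days) & set(output_days) & set(downtime_days)
    return max(shared), "latest day all three exports cover"


# Made-up coverage: the plan runs one day past the other two exports.
plan = [date(2026, 8, 30), date(2026, 8, 31), date(2026, 9, 1)]
output = [date(2026, 8, 30), date(2026, 8, 31)]
downtime = [date(2026, 8, 30), date(2026, 8, 31)]
print(choose_day(None, None, plan, output, downtime))
```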

The engine prints a short summary. When a subtotal does not reconcile, it lists
the failed checks and exits 2. On exit 2, use nothing it wrote except the
`safety:` lines it printed.
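
A minimal sketch of a caller that honours the exit-2 rule. It assumes the
`safety:` lines go to standard output, each starting with `safety:`, and it
treats any non-zero exit like exit 2. `run_engine` and `usable_output` are
hypothetical names.

```python
import subprocess
import sys


# Hypothetical helper: decides what a finished run leaves usable.
def usable_output(returncode, stdout):
    # Assumption: each safety line is on stdout and starts with "safety:".
    safety = [line for line in stdout.splitlines() if line.startswith("safety:")]
    # Assumption: any non-zero exit, not only 2, makes the written files unusable.
    return {"safety": safety, "use_files": returncode == 0}


# Hypothetical helper: runs the engine with only the export and output folders.
def run_engine(script, exports, out):
    done = subprocess.run(
        [sys.executable, "-I", script, "--exports", exports, "--out", out],
        capture_output=True,
        text=True,
    )
    return usable_output(done.returncode, done.stdout)
```

The safety lines are collected whatever the exit code, so they survive a run
whose figures are thrown away.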

---

## `figures.csv`: the figures block

One row per number: `id, figure, value, unit, period, source, filter`. A
value that could not be computed reads `not computable`, never 0. The page's
figures block is this file; the prose and every table quote it. A number on
the page with no row here is a defect.
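
A minimal sketch of quoting from the file without doing arithmetic, assuming
its first row is a header with those seven column names. `load_figures`,
`quote` and the two sample rows (ids, values and sources) are made up for
illustration.

```python
import csv
import io


# Hypothetical helper: indexes the rows by id (assumes a header row).
def load_figures(handle):
    return {row["id"]: row for row in csv.DictReader(handle)}


# Hypothetical helper: returns the value as written, with its unit.
def quote(figures, figure_id):
    row = figures[figure_id]  # a KeyError means a number with no row: a defect
    if row["value"] == "not computable":
        return "not computable"  # never replaced by 0
    return f"{row['value']} {row['unit']}".strip()


# Made-up rows in the documented column order.
sample = io.StringIO(
    "id,figure,value,unit,period,source,filter\n"
    "f1,Good output,120,pcs,day,output,\n"
    "f2,Site OEE,not computable,,day,output,\n"
)
figures = load_figures(sample)
print(quote(figures, "f1"))  # 120 pcs
print(quote(figures, "f2"))  # not computable
```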

## `pulse_model.json`: what the page is built from

| Key | Holds | Page rule it carries |
|---|---|---|
| `context` | Site, time zone and whether it was assumed, day start and the day-boundary rule, run time, `assumptions`, files used and not used, `part_reference`, `unit_reference` | Every assumption goes in the freshness banner or the run notes, in its own words |
| `freshness` | Production day and how it was chosen, newest day and its age, `data_as_of`, `data_complete`, `gaps`, per-source `coverage` (first, last, rows, `landed`), `activity_window`, `future_timestamps` | A gap is the banner's first row. A day whose MES output has fewer shifts than most days is a gap too (*only the 07:00 shift for …*), because it is not a complete plant day. A source in `future_timestamps` has untrusted dates |
| `normalizations` | Each spelling matched by a rung: verbatim, canonical, rule, class, rows, `status` | `approved` rules are used as they stand and never re-proposed. Everything else is *proposed, awaiting approval*, and its rows are provisional |
| `today` | The production day: `parts` (plan, good, variance, status, both spellings, held-out rows), `oee_by_asset` with `why_not`, site `availability` / `performance` / `quality` / `oee`, `quality_convention`, `scrap` by part, `scrap_priced_usd`, `downtime_usd`, `rate_source`, `unpriced`, `stops` | A part's `status` is the label: `comparable`, `not comparable, unit conflict` (no variance), `held out` (plan *not counted*, good *held out*), `no output recorded`. A null component is *not computable* with its `why_not`, never 1.0 |
| `periods` | `day`, `week` (Mon–Sun to date) and `month` (1st to the day) roll-ups: per-part totals, days under plan, scrap and priced scrap, held-out rows | A day whose output for a part is an unresolved duplicate is left out of that part's period totals |
| `downtime` | `day`, `week`, `month` and `window` rankings: `by_asset` and `by_code`, each with events, minutes, ongoing, held out, `rank_minutes`, `rank_events` (ties share a rank: 1, 2, 2, 4); `held_out` rows; uncoded events and minutes | Both rankings, always. `by_code` never holds `Other` or blank: state `uncoded_events` of `events` as its own finding first. An ongoing stop counts as an event with no minutes |
| `data_problems` | `numbered` (classes 1–5 and 8, class 6 contradicted, and unit conflicts, each with `n`), `count`, `waiting_on_decision` (unit conflicts, normalizations awaiting approval, provisional row count, NCR keys that disagree with the ERP), `class7`, `checked_nothing_wrong`, `integrity` | The numbered table is `numbered` and its count is `count`. `checked_nothing_wrong` is a separate block, never numbered, never counted |
| `exceptions` | `items` (late job, machine down, quality hold, one-sided contradicted), `late_jobs`, `late_undeterminable`, `so_link`, `maintenance_history` per asset | A null `commitment_impact` is yours to trace through `sales_order`; with `so_link` false say *"commitment impact not traceable: no work order to sales order link in the ERP"* once, with the count |
| `lockout` | `assets` and `down` (the machines to lock out, below), `cannot_tell` (a downtime or maintenance export is missing, unreadable, empty or may not be last night's), `always` (the standing lockout line) | Leads the page and the reply on every run, in the words of the `safety:` lines the engine prints |
| `diagnoses` | `safety_flagged` records (lead the page), `blocked_safety_unknown` (first list, outside every figure), `matched_to_mes_row` (records matched to an MES downtime row on asset plus start time, each with `matched_mes_row`; the stoppage is counted once), `assets_with_diagnosis` (assets with a record whose safety status is known; a blocked record does not count) | A record with the flag true or false is already in the rankings, as its own row or on the MES row it matched; a blocked one is in none |
| `week_over_week` | This week and last, from the exports, with the days each rests on; `skip` when last week has no data | Labelled *from this run's exports, not stored history* unless stored records were read |
| `checks` | How many self-checks ran, and any that failed | |
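
Two rules in the table can be sketched in a few lines: the 1, 2, 2, 4 pattern
of `rank_minutes` and `rank_events` (standard competition ranking), and the
label for a null OEE component. The engine already supplies the ranks, so this
only shows how to read them. Both function names, the largest-first order, the
0 to 1 scale of a component and the sample values are assumptions.

```python
# Hypothetical helper: standard competition ranking, largest first (assumed).
def competition_ranks(values):
    # A value's rank is one more than the count of strictly larger values,
    # so ties share a rank and the following rank is skipped.
    return [1 + sum(other > value for other in values) for value in values]


# Hypothetical helper: assumes a component is a fraction from 0 to 1, or None.
def show_component(value, why_not):
    if value is None:
        return f"not computable ({why_not})"  # never shown as 1.0
    return f"{value:.1%}"


# Made-up downtime minutes for four assets, and a made-up reason.
print(competition_ranks([90, 45, 45, 10]))  # [1, 2, 2, 4]
print(show_component(None, "no rate for this asset"))
```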

**The lockout list.** A machine is listed when a stop, maintenance order or
diagnosis record says it seized.

- *Crash* and *locked up* also count on orders and diagnoses. Those two, plus
  *jam*, *stuck*, *froze* and *locked*, count on an open repair order, an open
  stop or a stop of an hour or more.
- A machine comes off once it reports good output two or more days later. A
  machine with no output rows comes off after 7 days, or 30 while another
  record shows it down, unless the stop or order is still open.
- An open repair order or open stop that says *seized* in the newest export
  keeps the machine on. A diagnosis never takes it off.
- A closed record whose date cannot be read lists the machine when it is down
  or its output has stopped while other machines run; otherwise the machine is
  named in `cannot_tell`.
- A date like 12/4/2026 could mean 4 December or 12 April; it counts as the
  later of the two that is no later than tomorrow.
- Columns that name a line, cell, site, customer or product, and bare part
  numbers, are searched only for *seized*.
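
The wording rule and the ambiguous-date rule can be sketched as below, to help
read the list; the engine's `safety:` lines remain what the page prints. The
function names and parameters are hypothetical.

```python
from datetime import date, timedelta


# Hypothetical helper: kind is "stop", "order" or "diagnosis".
def wording_lists_machine(kind, word, *, is_open=False, minutes=0, is_repair=False):
    words = {"seized"}  # counts on every kind of record
    if kind in ("order", "diagnosis"):
        words |= {"crash", "locked up"}
    open_repair = kind == "order" and is_repair and is_open
    open_or_long_stop = kind == "stop" and (is_open or minutes >= 60)
    if open_repair or open_or_long_stop:
        words |= {"crash", "locked up", "jam", "stuck", "froze", "locked"}
    return word in words


# Hypothetical helper: resolves text such as "12/4/2026".
def resolve_slash_date(text, today):
    first, second, year = (int(part) for part in text.split("/"))
    tomorrow = today + timedelta(days=1)
    readings = []
    for month, day in ((first, second), (second, first)):
        try:
            reading = date(year, month, day)
        except ValueError:
            continue  # for example month 25: that reading does not exist
        if reading <= tomorrow:
            readings.append(reading)
    return max(readings)


print(wording_lists_machine("stop", "jam", minutes=75))  # True
print(resolve_slash_date("12/4/2026", date(2026, 9, 1)))  # 2026-04-12
```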

**Down or under repair.** Wording varies too much to rely on, so one more line
(`down`) names every other machine that is down, whatever its records say:

- an open stop in the newest export, until the machine reports good output 7
  or more days later;
- an open repair order there, until it reports good output two or more days
  later (for 30 days if it has no output rows); or
- a stop of an hour or more, an older stop with no end or an open diagnosis in
  the last 7 days, while it has made nothing since and others have (last
  night's only, if it has no output rows).

Last night's final stop, where its end time can be read, counts as open when it
ran an hour or more on one machine alone, because some systems close every stop
at the end of a shift. A stop whose end is more than a year ahead counts as
open even when machines share it.
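
When a stop counts as open can be sketched as below. `counts_as_open` and its
parameters are hypothetical, and the sketch assumes that `end=None` stands for
a stop with no end in the newest export and that a year is 365 days from the
run time.

```python
from datetime import datetime, timedelta


# Hypothetical helper: machines is how many machines share the stop.
def counts_as_open(start, end, machines, is_last_nights_final, run_time):
    if end is None:
        return True  # assumption: no end in the newest export means open
    if end > run_time + timedelta(days=365):  # assumption: a year is 365 days
        return True  # open even when machines share it
    # Some systems close every stop at the end of a shift, so a long final
    # stop on a single machine is treated as still open.
    return is_last_nights_final and machines == 1 and end - start >= timedelta(hours=1)


# Made-up times: a 90-minute final stop.
run_time = datetime(2026, 9, 1, 4, 10)
start, end = datetime(2026, 8, 31, 21, 30), datetime(2026, 8, 31, 23, 0)
print(counts_as_open(start, end, 1, True, run_time))  # True
print(counts_as_open(start, end, 3, True, run_time))  # False
```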

## `periods.json` and `figures-short-page.csv`

Both are written for the short Operations page (`short-page.md`) and read by
`../scripts/render_short.py`, not by you. `periods.json` holds a Day, Week
(Monday to Sunday) and Month-to-date roll-up for every production day, with
its partial marking; `figures-short-page.csv` holds every value in them. The
full page does not need either file; do not read them into the reply.
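
A minimal sketch of the date spans those roll-ups cover. `period_bounds` and
`to_date` are hypothetical names; `to_date=True` is assumed to match the
*Mon–Sun to date* week in `pulse_model.json`. Partial marking is left out.

```python
from datetime import date, timedelta


# Hypothetical helper: inclusive (first day, last day) for each period.
def period_bounds(day, to_date=False):
    monday = day - timedelta(days=day.weekday())  # weekday() is 0 on Monday
    week_end = day if to_date else monday + timedelta(days=6)
    return {
        "day": (day, day),
        "week": (monday, week_end),
        "month": (day.replace(day=1), day),  # month to date
    }


# Wednesday 2 September 2026: its week starts in August, its month does not.
print(period_bounds(date(2026, 9, 2)))
```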

## `day_records.json`

One record per production day the exports cover, with every field of
`../../../shared/contracts/pulse-day-record.md`, keyed `<site>_<YYYY-MM-DD>`.
The day asked for has `backfilled: false`; the rest are the first-run
back-fill. Store them as they are.

In the reply, give the day's record one line (key, `data_complete`, the gap,
stored or not). On the page, and in a reply that prints the page in full, show
it as the field and value table `../../../shared/replies.md` asks for, with
plain values (`data_complete | false`), never as a YAML or JSON block.

Until a `set` has returned in this run, a record is *computed, not stored*:
never write that a day "is stored" or "was saved" on a run that could not
publish. Add commitment impact to the day's `exceptions` where you traced it;
change nothing else.
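
A minimal sketch of the record key and the one-line reply. The key shape and
the *computed, not stored* wording come from this section; the function names,
the punctuation of the line, the site name and the gap text are assumptions.

```python
from datetime import date


# Hypothetical helper: builds <site>_<YYYY-MM-DD>.
def record_key(site, day):
    return f"{site}_{day.isoformat()}"


# Hypothetical helper: the layout of the line is an assumption.
def reply_line(key, data_complete, gap, set_returned):
    # "stored" is only true once a `set` has returned in this run.
    state = "stored" if set_returned else "computed, not stored"
    complete = "true" if data_complete else "false"
    return f"{key}: data_complete {complete}; gap: {gap or 'none'}; {state}"


# Made-up site name and gap.
key = record_key("plant-a", date(2026, 8, 31))
print(reply_line(key, False, "no downtime export", set_returned=False))
```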
