# The Operations Command Center — what each panel holds

Loaded at step 3. The mechanism (finding the dashboard, the tool calls, the
fallback) is defined in `../../../shared/live-dashboard.md`. This file covers
only what the page shows.
House style is `../../../shared/artifact-style.md`; components named below are
defined there.

**The page is static.** Every number is computed in code during the run and
written into the HTML. The page never reads the database when someone opens
it, so it works for anyone it is shared with, and the figures block covers
every number on it.
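
One way to hold to that rule is to fill the page from a single mapping of
precomputed figures. A minimal sketch; `PAGE`, `render_static`, the key names
and the values are all hypothetical.

```python
from html import escape
from string import Template

# Hypothetical template; the real page follows the house style file.
PAGE = Template("<p>OEE $oee_pct%, downtime $downtime_min min</p>")


def render_static(figures):
    """Write precomputed figures into the HTML as plain text."""
    # substitute() raises KeyError for any placeholder missing from figures,
    # so a placeholder cannot be filled from anywhere else.
    return PAGE.substitute({k: escape(v) for k, v in figures.items()})


# Illustrative values only, not plant data.
print(render_static({"oee_pct": "71.4", "downtime_min": "95"}))
# <p>OEE 71.4%, downtime 95 min</p>
```

The output holds no script and no query, so it reads the same for every
viewer.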

---

## Header

```
<Site>: Operations Command Center
Fairview Plant · Updated Sep 1, 2026 04:12 · data as of Sep 1, 2026 03:52
Production day: Aug 31, 2026 · day starts 07:00
```

"Updated" is the publish time of this run. On a fallback page, offered in the
conversation, the same line says "Generated" instead. The production day and the
day-boundary convention are always on the page, because the third shift
crossing midnight changes which day a number belongs to.
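
A minimal sketch of that boundary, using the 07:00 start from the sample
header. It takes plant-local timestamps with their time zone attached, as
`data_as_of` is stored, and a production day takes the calendar date on which
it starts; `production_day` is a hypothetical function name.

```python
from datetime import datetime, time, timedelta, timezone


def production_day(ts, day_start=time(7, 0)):
    """Return the production day a plant-local timestamp belongs to."""
    # A day is labelled with the date on which it starts.
    if ts.time() < day_start:
        # Before the boundary: still the previous day's production.
        return ts.date() - timedelta(days=1)
    return ts.date()


plant_tz = timezone(timedelta(hours=-4))  # illustrative offset
print(production_day(datetime(2026, 9, 1, 3, 52, tzinfo=plant_tz)))  # 2026-08-31
print(production_day(datetime(2026, 9, 1, 7, 0, tzinfo=plant_tz)))   # 2026-09-01
```

Under that convention, data as of Sep 1 03:52 falls in the Aug 31 production
day, as in the sample header.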

---

## Panel 1 — Today

The items appear in this order, the same order as the morning report in
`../../daily-production-report/SKILL.md`; the dashboard is where that report
now lives.

1. **The engine's `safety:` lines** (`lockout` in `compute-engine.md`), then
   **safety-flagged diagnosis records**, when there are any, above everything
   else, including the freshness banner.
2. **"Blocked — safety status unknown"**, when any: each record held out of
   both rankings, the totals and the pricing, with its asset, start time and
   the reason.
3. **Freshness banner.** Directly under any safety block, and first when
   there is none; never a footnote. A missing or stale export is the banner's
   first row, with a `--critical` or `--warn` pill. A day stored with
   `data_complete: false` says so here in one sentence: *"Downtime export did
   not land. Availability, OEE and downtime are not computed for Aug 31."*
4. **Today's actions**: issue, impact, next step, owner role, and whether
   it is a decision (waiting on an approval), an investigation or an
   observation, per step 4 of the report order. When no decision is waiting,
   it says *"No decisions waiting today"*.
5. **Output against plan**, by line, cell and product, with variances.
   Provisional rows marked, with the proposed normalizations listed.
6. **OEE** per asset or line, three components in separate columns, and the
   quality-convention line under the table.
7. **Downtime**, ranked both by minutes and by frequency. The `Other` share is
   stated as its own finding, never ranked.
8. **Priced losses**, with the rate source named and every unpriced quantity
   listed with its reason.
9. **Exceptions**, each with its commitment impact, and one traced reschedule
   move per significant exception, drafted, never applied.
10. **Data problems**, a numbered table with its count: Classes 1 to 5 and 8
    only, two or three example rows per finding.
11. **"Checked, nothing wrong"**, after the table, outside its count: Class 6
    records, one line each.
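
Items 2 and 7 interact: blocked records leave both rankings and the totals,
and `Other` is reported but never ranked. A minimal sketch: records are ranked
by reason code, a diagnosis record (`source_system` is `breakdown_diagnosis`)
with no `safety_flagged` is blocked, and the `Other`
share counts events and minutes coded `Other` or left blank;
`downtime_panel` and the flat sample rows are hypothetical.

```python
from collections import Counter


def downtime_panel(records):
    """Split records into blocked, two rankings and the Other share."""
    # A missing safety_flagged holds a diagnosis record out.
    def is_blocked(r):
        return (r.get("source_system") == "breakdown_diagnosis"
                and r.get("safety_flagged") is None)

    blocked = [r for r in records if is_blocked(r)]
    counted = [r for r in records if not is_blocked(r)]

    minutes, frequency = Counter(), Counter()
    uncoded_events = uncoded_minutes = 0
    for r in counted:
        if r["reason_code"] in ("Other", "", None):
            # kept as a finding, left out of rankings
            uncoded_events += 1
            uncoded_minutes += r["minutes"]
            continue
        minutes[r["reason_code"]] += r["minutes"]
        frequency[r["reason_code"]] += 1

    # Blocked records stay outside every total.
    return {
        "blocked": blocked,
        "by_minutes": minutes.most_common(),
        "by_frequency": frequency.most_common(),
        "uncoded_share": {
            "events": uncoded_events,
            "minutes": uncoded_minutes,
            "of_events": len(counted),
            "of_minutes": sum(r["minutes"] for r in counted),
        },
    }


# Illustrative rows only, not plant data.
rows = [
    {"reason_code": "Jam", "minutes": 10, "safety_flagged": False},
    {"reason_code": "Jam", "minutes": 5, "safety_flagged": False},
    {"reason_code": "Changeover", "minutes": 45, "safety_flagged": False},
    {"reason_code": "Other", "minutes": 20, "safety_flagged": False},
    {"reason_code": "Jam", "minutes": 30, "source_system": "breakdown_diagnosis"},
]
panel = downtime_panel(rows)
print(panel["by_minutes"])    # [('Changeover', 45), ('Jam', 15)]
print(panel["by_frequency"])  # [('Jam', 2), ('Changeover', 1)]
print(panel["uncoded_share"])
# {'events': 1, 'minutes': 20, 'of_events': 4, 'of_minutes': 80}
```

The two rankings disagree on first place in these rows, which is the case for
showing both.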

---

## Panel 2 — Trend

Drawn from the `pulse_days` records, never from a prior page.

**Series, each over the last 14 and the last 30 production days:**

- OEE, and availability, performance and quality as separate lines
- Output against plan, one series per unit of measure, never summed across
  units
- Downtime minutes, ranked records only
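
The per-unit rule for output can be sketched as follows. It assumes production
days run on consecutive calendar dates and that complete days have already
been reduced to `{unit: (actual, plan)}`; `output_series`, that shape and the
unit names are hypothetical, not the `pulse_days` schema.

```python
from datetime import date, timedelta


def output_series(by_day, end, days):
    """Return one series per unit of measure over the last `days` days."""
    # Assumption: production days are consecutive calendar dates.
    window = [end - timedelta(days=n) for n in range(days - 1, -1, -1)]
    units = sorted({u for d in window for u in by_day.get(d, {})})
    # Each unit keeps its own list; a day without a value stays None.
    return {u: [by_day.get(d, {}).get(u) for d in window] for u in units}


# Hypothetical shape and illustrative values: {day: {unit: (actual, plan)}}.
by_day = {
    date(2026, 8, 30): {"each": (940, 1000), "kg": (510, 500)},
    date(2026, 8, 31): {"each": (980, 1000)},
}
for days in (14, 30):
    series = output_series(by_day, date(2026, 8, 31), days)
    print(days, series["kg"][-2:])  # last two days: [(510, 500), None]
```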

**Charts are inline SVG built in code**, with the numbers baked in, using the
house tokens: `--accent` for the measured series, `--line` for gridlines,
`--warn` for a partial day's marker. A table under each chart lists the same
values, because a chart cannot be checked against the figures block and a
table can.
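
A minimal sketch of a chart and its table built from the same list, so the two
cannot disagree. It assumes the house tokens are CSS custom properties on the
page and that every day has a value; partial-day markers and gaps are left
out. `chart_and_table` and the dimensions are hypothetical.

```python
from html import escape

W, H = 300, 100  # hypothetical viewBox size


def chart_and_table(points, y_max):
    """Render (label, value) points as inline SVG plus a matching table."""
    step = W / max(len(points) - 1, 1)
    # SVG's y axis grows downward, so values are subtracted from H.
    coords = " ".join(
        f"{i * step:.1f},{H - v / y_max * H:.1f}"
        for i, (_, v) in enumerate(points)
    )
    # Assumption: --line and --accent are CSS custom properties.
    grid = "".join(
        f'<line x1="0" x2="{W}" y1="{y}" y2="{y}" style="stroke:var(--line)"/>'
        for y in (0, H // 2, H)
    )
    svg = (
        f'<svg viewBox="0 0 {W} {H}" role="img">{grid}'
        f'<polyline points="{coords}" '
        'style="fill:none;stroke:var(--accent)"/></svg>'
    )
    rows = "".join(
        f"<tr><td>{escape(label)}</td><td>{v}</td></tr>" for label, v in points
    )
    return f"{svg}<table>{rows}</table>"


# Illustrative values only.
print(chart_and_table([("Aug 30", 50), ("Aug 31", 75)], y_max=100))
```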

**A gap is drawn as a gap.** A day with no record, a record with
`data_complete: false`, or a null metric breaks the line there. It is never
plotted as zero and never interpolated across. The table cell reads *not
computed* or *no run for this day*, with the reason from the record's `gaps`.
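
One way to draw the break is to split the series into runs of consecutive
values and plot each run as its own line. A minimal sketch, where `gaps` is
the record's list of strings naming each missing, stale or partial input;
`split_on_gaps` is hypothetical.

```python
def split_on_gaps(days, records, metric):
    """Return (line segments, table cells) for one metric."""
    segments, current, cells = [], [], []
    for x, day in enumerate(days):
        rec = records.get(day)
        usable = rec is not None and rec["data_complete"]
        value = rec.get(metric) if usable else None
        if value is not None:  # a measured 0 is a value, not a gap
            current.append((x, value))
            cells.append(str(value))
            continue
        if current:  # a gap closes the run in progress
            segments.append(current)
            current = []
        if rec is None:
            cells.append("no run for this day")
        else:
            # gaps is a list of strings.
            reason = "; ".join(rec["gaps"])
            cells.append(f"not computed: {reason}" if reason else "not computed")
    if current:
        segments.append(current)
    return segments, cells


# Illustrative records only.
days = ["Aug 27", "Aug 28", "Aug 29", "Aug 30", "Aug 31"]
records = {
    "Aug 27": {"data_complete": True, "gaps": [], "downtime_minutes_total": 40},
    "Aug 28": {"data_complete": True, "gaps": [], "downtime_minutes_total": 0},
    "Aug 30": {"data_complete": True, "gaps": [], "downtime_minutes_total": 25},
    "Aug 31": {"data_complete": False, "downtime_minutes_total": None,
               "gaps": ["downtime export did not land"]},
}
segments, cells = split_on_gaps(days, records, "downtime_minutes_total")
print(segments)  # [[(0, 40), (1, 0)], [(3, 25)]]
```

A run of one point has no line to draw, so it would need a dot to stay
visible.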

**Week-over-week movers.** Compare the seven production days ending on the
report day against the seven before, from `data_complete` records only, for all
four metrics: output against plan, OEE by component, downtime minutes and scrap
dollars.
Each mover names the metric, last week's value, this week's and the change,
and says how many days of seven each side rests on (*"5 of 7 days"*). When
the earlier window has no complete record, skip the section and say why.
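
A minimal sketch of one mover. It assumes consecutive calendar dates and takes
each week's value as the mean per complete day, so a 5-day side and a 7-day
side stay comparable; `mover` is a hypothetical name.

```python
from datetime import date, timedelta
from statistics import fmean


def mover(records, report_day, metric):
    """Compare the 7 days ending on report_day with the 7 before them."""

    def window(end):
        recs = (records.get(end - timedelta(days=n)) for n in range(7))
        # Complete records with a value for this metric only.
        return [r[metric] for r in recs
                if r and r["data_complete"] and r.get(metric) is not None]

    this_week = window(report_day)
    last_week = window(report_day - timedelta(days=7))
    if not last_week:
        return None  # the caller skips the section and says why

    # A week's value is its mean per complete day; no value is None, never 0.
    last = fmean(last_week)
    this = fmean(this_week) if this_week else None
    return {
        "metric": metric,
        "last": last,
        "this": this,
        "change": this - last if this is not None else None,
        "last_days": f"{len(last_week)} of 7 days",
        "this_days": f"{len(this_week)} of 7 days",
    }


# Illustrative records only; Aug 30 is incomplete and is ignored.
records = {
    date(2026, 8, 20): {"data_complete": True, "downtime_minutes_total": 100},
    date(2026, 8, 24): {"data_complete": True, "downtime_minutes_total": 80},
    date(2026, 8, 25): {"data_complete": True, "downtime_minutes_total": 60},
    date(2026, 8, 30): {"data_complete": False, "downtime_minutes_total": 999},
    date(2026, 8, 31): {"data_complete": True, "downtime_minutes_total": 40},
}
print(mover(records, date(2026, 8, 31), "downtime_minutes_total")["change"])  # -40.0
```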

**No stored history yet**, and nothing to back-fill: the panel says *"First
run: no stored history yet. The trend starts with tomorrow's run."* and holds
no empty chart.

**On a fallback run** the trend cannot read stored records. Where the exports
themselves cover earlier days, the panel may be built from them in this run,
labelled *"from this run's exports, not stored history"*; otherwise it says
the trend is unavailable because the dashboard could not be read.
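
The first-run and fallback cases reduce to a short decision. A minimal sketch,
assuming back-filled days are already counted in `history_days`; `trend_state`,
its parameters and the exact wording of the "unavailable" message are
hypothetical.

```python
def trend_state(fallback, history_days, export_earlier_days):
    """Return (draw a chart?, text the panel shows)."""
    if fallback:
        # Stored records cannot be read, so history_days is ignored.
        if export_earlier_days > 0:
            return True, "from this run's exports, not stored history"
        # Hypothetical wording for this message.
        return False, "Trend unavailable: the dashboard could not be read."
    # Assumption: history_days includes any back-filled days.
    if history_days == 0:
        return False, ("First run: no stored history yet. "
                       "The trend starts with tomorrow's run.")
    return True, ""


print(trend_state(fallback=True, history_days=0, export_earlier_days=6))
```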

---

## Footer

```
Generated by morning-plant-pulse — Manufacturing · <N> production days stored
```

The stored-day count is printed from the `query` result and sits in the figures
block with the rest.
