# The short Operations page

Loaded at step 3.4. The page is rendered by `../scripts/render_short.py`
from the engine's output in the same run. You run the script and report the
result; you do not write the page yourself.

**It is a second page, not a replacement.** The Operations Command Center
dashboard (`operations-dashboard.md`) stays exactly as it is: one per site,
updated in place, trend panel and all. The short page is one HTML file per
production day, `operations-short-<site>-<day>.html`, written beside the
figures. Its footer says so: *"The full Operations page is separate; keep
both."* It never tells anyone to save over the full page.
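
A minimal sketch of that naming rule. The function name and its parameters
are hypothetical, not taken from `render_short.py`.

```python
from pathlib import Path


def short_page_path(figures_dir: Path, site: str, day: str) -> Path:
    """Hypothetical helper: one file per site and day, beside the figures."""
    return figures_dir / f"operations-short-{site}-{day}.html"
```

Because the day is part of the name, a new production day gets a new file
instead of replacing the previous day's page.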

---

## What is on it, in order

1. **Header**: site, production day, generated time, *"Generated from the
   morning-plant-pulse run of <date>. Read-only, nothing written to any
   system."*
2. **Safety**, always: each machine to lock out, each diagnosis record that
   is safety-flagged or blocked for a missing flag, why a seized machine may
   be missing, and the standing lockout line (`lockout` in
   `compute-engine.md`). It sits above the freshness line, as on the full
   page, because the safety rule in `../../daily-production-report/SKILL.md`,
   step 7, outranks every other ordering rule.
3. **Freshness line**: one line, not a table, unless sources disagree. With
   no plant profile, it ends *"Times are plant local, assumed <zone>; no plant
   profile."* When the day holds fewer shifts than most days, it says *"Not a
   complete plant day: …"* and names the shifts that are in.
4. **Today's decisions**: three at most, in this order: export failure, the
   machine decision for the worst asset by downtime month to date, a customer
   quality hold, then anything else, ranked by what is at stake. One line
   after them names the fixes still waiting and links to the full page.
   - **The machine decision** is four sentences at most: *"Safety status: not
     assessed"* whenever there is no diagnosis since the last failure; the
     actions; one evidence line; and, only with lockout advice,
     *"Precaution, not a finding: …"*.
   - **Lockout** appears here when the asset is on the lockout list or under
     repair, or when its records show a repeat failure or a seizure and it
     has not been diagnosed since.
5. **Exceptions**, the whole data window, one card each.
6. **Day / Week / Month**, controlling only these: Output; Downtime; and
   Scrap, cost and quality. Week is Monday to Sunday around the selected day;
   Month is the 1st through the selected day, marked *Partial month* until
   the last day of the month. Clicking a day in any breakdown opens that day.
7. **What this report can't show yet**: exactly three items.
8. **Data problems**, collapsed, last: waiting on a decision; other gaps; run
   assumptions; part-number normalizations; *Mismatched records · N*
   (classes 1–5 and 8 only); integrity flags; checked, nothing wrong.
9. **Footer**: where the figures live, with row counts, and the placement line.
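
Items 4 and 6 carry the rules that are easiest to misread. A minimal sketch of
the decision order, the lockout trigger and the Week and Month windows, with
every name hypothetical (none is taken from `render_short.py`). It assumes the
caller has already built a single machine decision for the worst asset, and
that "what is at stake" is one comparable number.

```python
import calendar
from dataclasses import dataclass
from datetime import date, timedelta

# Hypothetical labels for the three fixed decision kinds, in page order.
FIXED_ORDER = {"export_failure": 0, "machine": 1, "quality_hold": 2}


@dataclass
class Decision:
    kind: str        # hypothetical: a FIXED_ORDER key, or any other label
    at_stake: float  # assumption: larger means more at stake


def todays_decisions(candidates: list[Decision]) -> list[Decision]:
    """Item 4: fixed kinds first, then the rest by stake, three at most."""
    ranked = sorted(
        candidates,
        key=lambda d: (FIXED_ORDER.get(d.kind, len(FIXED_ORDER)), -d.at_stake),
    )
    return ranked[:3]


def shows_lockout(on_list: bool, under_repair: bool, repeat_failure: bool,
                  seized: bool, diagnosed_since: bool) -> bool:
    """Item 4: whether lockout appears in the machine decision."""
    if on_list or under_repair:
        return True  # a later diagnosis does not clear these two triggers
    return (repeat_failure or seized) and not diagnosed_since


def week_window(day: date) -> tuple[date, date]:
    """Item 6: Monday to Sunday around the selected day."""
    monday = day - timedelta(days=day.weekday())  # weekday(): Monday is 0
    return monday, monday + timedelta(days=6)


def month_window(day: date) -> tuple[date, date, bool]:
    """Item 6: the 1st through the selected day, plus the Partial month flag."""
    days_in_month = calendar.monthrange(day.year, day.month)[1]
    return day.replace(day=1), day, day.day < days_in_month
```

The Week window can cross into the next or previous month; the Month window
never runs past the selected day.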

## The checks it runs before writing anything

- No new numbers: each printed number is a figures row, and the page carries
  the row id.
- No draft wording.
- The assumed zone is named when there is no profile.
- The safety label, the lockout trigger and the four-sentence cap hold.
- The decisions are in order.
- The Month view on the last day equals the full page's month.
- The Provisional label appears in every view a normalization touched.

If any check fails, no page is written, and the reply says the short page was
not written and why.
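
A minimal sketch of that all-or-nothing gate, using two of the checks. The
function names, the `(row id, value)` pairs, the figures mapping and the reply
wording are assumptions for illustration, not the script's actual interface.

```python
from pathlib import Path


def check_no_new_numbers(printed: list[tuple[str, str]],
                         figures: dict[str, str]) -> list[str]:
    """Hypothetical: every printed value must match its figures row by id."""
    return [
        f"{value} does not match figures row {row_id}"
        for row_id, value in printed
        if figures.get(row_id) != value  # an unknown id also fails here
    ]


def check_month_matches(is_last_day: bool, short_month: dict[str, str],
                        full_month: dict[str, str]) -> list[str]:
    """Hypothetical: on the last day, Month must equal the full page's month."""
    if is_last_day and short_month != full_month:
        return ["Month view differs from the full page"]
    return []


def write_if_clean(path: Path, html: str, failures: list[str]) -> str:
    """Write the page only when no check failed; return the reply line."""
    if failures:
        # Nothing touches the disk; the reply wording is an assumption.
        return "Short page not written: " + "; ".join(failures)
    path.write_text(html, encoding="utf-8")
    return f"Short page written: {path.name}"
```

Collecting failures into one list, rather than stopping at the first, lets the
reply give every reason at once.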

## A stop whose duration disagrees with its timestamps

This page holds such a stop's minutes out, as the full page does
(`../../daily-production-report/SKILL.md`, step 4), so the Month view always
equals the full page. The conflict is listed on the stop's row and under each
table.
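
A minimal sketch of the hold-out. The `Stop` fields are hypothetical; step 4
of the daily report skill is the rule that applies.

```python
from dataclasses import dataclass
from datetime import datetime


@dataclass
class Stop:
    start: datetime          # hypothetical field names
    end: datetime
    recorded_minutes: float  # the duration written on the record


def split_downtime(stops: list[Stop]) -> tuple[float, list[Stop]]:
    """Return the counted minutes and the stops held out as conflicts."""
    total = 0.0
    conflicts = []
    for stop in stops:
        from_timestamps = (stop.end - stop.start).total_seconds() / 60
        # A conflicting stop's minutes are held out of the total.
        if from_timestamps != stop.recorded_minutes:
            conflicts.append(stop)
        else:
            total += stop.recorded_minutes
    return total, conflicts
```

Returning the conflicts alongside the total keeps them available for the
stop's row and the note under each table.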
