---
name: ncr-writeup
description: "Writes the nonconformance report: what was found and measured, the specific requirement it violates cited to its document and locator, how many parts are actually suspect and why that scope rather than a narrower one, and where every one of them physically is across all five locations. Searches prior NCRs and CAPAs at the moment of writing and reports whether the earlier fix held. Where containment places parts at a customer, drafts the escape notification automatically against its contractual clock. Never asserts a requirement it cannot locate. Keeps the site's Quality Register of open NCRs up to date, and closes an NCR there when told to. Use when someone says \"write up this nonconformance,\" \"we found bad parts,\" \"raise an NCR,\" \"the inspector rejected this lot,\" \"a customer is complaining about a part,\" or \"close NCR-2026-0141.\""
compatibility: "Requires none. Reads the consolidated dataset for work orders, lots and on-hand inventory by location; the ERP (Oracle NetSuite or Infor M3) for shipments, which the workbook never carries; and Microsoft 365 for drawings, specs and the quality document library. Runs on pasted findings, inspection exports and uploaded drawings with no connector. The NCR uses the plant's or the customer's controlled template, never the house style."
---

# NCR Writeup

The formal record that something did not meet its requirement, written by
whoever found it — an inspector, an operator, a customer complaint landing in
somebody's inbox.

**It has to answer four questions**, and the skill is built around them in
order, because each one depends on the last:

1. **What was found** — the observed condition, measured where possible.
   "Hole diameter 0.512 in," not "hole too big."
2. **Against which requirement** — cited to a document and a locator.
3. **How many parts** — rarely just the one somebody found.
4. **Where they physically are** — which is containment.

**Quick start**

```
→ Capture the finding, structured: part, WO, lot, operation, condition, who, when
→ Cite the requirement. Cannot locate one? Flag blocking. Never invent one
→ Scope the suspect quantity, and show the reasoning behind the scope
→ Locate the parts across all five locations
→ Recommend containment per location, ordered by urgency
→ Search history NOW: prior NCRs and CAPAs, and whether the fix held
→ Parts at a customer? Draft the escape notification against its clock
→ Write the register row, keyed <site>_<ncr_ref>, and update the Quality Register
→ "Close NCR-…"? The user's decision: set the row closed and republish
```

---

## Inputs

**First, find the plant setup:** from the task's own folder (never `cd` into the plugin), run
`python3 -I <this skill's folder>/../../shared/scripts/plant_setup.py find`, do its `setup_page_first` step, then read the profile at
`profile_path` and any rate at `rates_path`, per `../../shared/replies.md`.

| Input | Source | Form |
|---|---|---|
| The finding | Inspector notes, operator report, customer complaint email | Conversation, M365 mail, pasted text |
| Inspection measurements | Quality system export to the M365 folder | CSV/XLSX |
| The requirement | Drawing, spec, standard clause, customer PO flow-down | M365 documents |
| Work order, lot, quantity produced | `data-consolidate` workbook, then the ERP | `../../shared/contracts/consolidated-dataset.md` |
| Where the parts are, on-hand | `inventory` tab — one row per part per location | Same workbook |
| Where the parts are, shipped | ERP shipment records. Infor M3 delivery lines carry no lot (`../../shared/erp-connectors.md`): they give candidate shipments by part and date, each unverified until confirmed | Connector |
| Prior NCRs and CAPAs | M365 quality document library | Documents |
| The plant's NCR template | `## Plant context`, captured during `onboarding` | Template |

**The inspection measurements come from the quality export rather than the
workbook**, because an NCR quotes the condition as measured — "hole diameter
0.512 in" — and that is the value the gage wrote, not the normalized one.
Everything about *identity* still comes from the dataset: which work order,
which lot, where the parts are. See *What this dataset is authoritative for* in
`../../shared/contracts/consolidated-dataset.md`.

Read the plant's vocabulary, sites, standards and template location from the
`## Plant context` block. A plant that says "traveler" gets an NCR that says
traveler.

---

## Workflow

### Step 1 — Capture the finding, structured

Record the part and revision, production work order, lot, the operation it was
found at, quantity found, the measured or observed condition, who found it, and
when, with the timezone.

Take the measurement as recorded, with its gage. A characteristic measured on a
gage whose calibration has lapsed is a finding of its own, so check the
calibration date if one is available.
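
A minimal sketch of the captured finding, showing the two checks this step
implies: the timestamp carries a timezone, and the gage's calibration date is
compared against the finding. The field names follow
`../../shared/contracts/ncr.md`, which governs the real shape; the class, the
two gage fields and the sample values are hypothetical. It assumes the
measurement was taken on the day of the finding and that a gage is valid
through its due date.

```python
from dataclasses import dataclass
from datetime import date, datetime, timedelta, timezone
from typing import Optional


@dataclass(frozen=True)
class Finding:
    # Contract field names, except gage_id and gage_cal_due.
    part_number: str
    part_revision: str
    production_wo: str
    lot_number: Optional[str]
    operation: str
    qty_found: Optional[int]
    condition_found: str  # quoted as recorded, never normalized
    found_by: str
    found_at: datetime
    gage_id: Optional[str] = None
    gage_cal_due: Optional[date] = None

    def __post_init__(self):
        # A naive datetime has no UTC offset, so reject it.
        if self.found_at.utcoffset() is None:
            raise ValueError("found_at needs its timezone")

    def calibration_status(self) -> str:
        if self.gage_cal_due is None:
            return "not available"
        # Assumption: the gage is valid through its due date.
        if self.found_at.date() > self.gage_cal_due:
            return "lapsed"
        return "current"


# Hypothetical sample: measured two days after the gage fell due.
finding = Finding(
    part_number="PN-100", part_revision="C", production_wo="WO-1",
    lot_number="L-7",
    operation="Op 30", qty_found=4, condition_found="Hole diameter 0.512 in",
    found_by="Inspector",
    found_at=datetime(2026, 3, 2, 9, 15, tzinfo=timezone(timedelta(hours=-5))),
    gage_id="G-12", gage_cal_due=date(2026, 2, 28),
)
print(finding.calibration_status())  # lapsed
```

A missing date reports "not available" rather than "current", so an unchecked
gage never passes as a calibrated one.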

### Step 2 — Cite the requirement

Locate the drawing, spec or clause and cite the **document, the locator inside
it, the characteristic, and the stated value.** Cite it at the revision the part
was actually built to, not the current one.

**If the requirement cannot be located, flag the NCR as blocking and say what
was searched.** Never assert one. Read `reference/requirement-citation.md` —
this is the field the whole chain gates on, and blocking here is a normal,
correct outcome.
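
One way the cite-or-block rule could look in code. `requirement_cited`, its
fields and `requirement_not_locatable` come from
`../../shared/contracts/ncr.md`; the function, the other keys and the sample
drawing are hypothetical.

```python
# The fields requirement_cited carries.
REQUIRED = ("source", "document", "locator", "characteristic", "stated_value")


def cite_requirement(located, searched):
    """Return a full citation, or a blocking result listing what was searched."""
    blocked = {"blocking": True, "requirement_cited": None,
               "requirement_not_locatable": True, "searched": list(searched)}
    # Nothing found, or a partial citation: block rather than fill the gap.
    if located is None or any(not located.get(field) for field in REQUIRED):
        return blocked
    citation = {field: located[field] for field in REQUIRED}
    return {"blocking": False, "requirement_cited": citation,
            "requirement_not_locatable": False, "searched": list(searched)}


# Hypothetical drawing callout, at the revision the part was built to.
drawing = {
    "source": "customer drawing", "document": "DWG-100 Rev C",
    "locator": "Sheet 2, zone B4",
    "characteristic": "Hole diameter", "stated_value": "0.500 +/- 0.005 in",
}
cited = cite_requirement(drawing, ["DWG-100"])
missing = cite_requirement(None, ["DWG-100", "customer PO"])
```

There is no branch that builds a citation from anything other than what was
located, which is the property the step depends on.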

### Step 3 — Scope the affected quantity

Start from the work order quantity, the lot, and the production window. Reason
explicitly from the suspected mechanism outward, and **state the assumption**.

Where traceability is incomplete, the scope widens and says why. Never narrow it
to make the number look better. **Where the widened number is still only what
can be counted, it is a floor**: set `qty_suspect_is_minimum` and print it as a
minimum (*at least 660*, not *660*) everywhere it appears. Where the source
records no count of parts found, `qty_found` is null with a `qty_found_reason`,
never a guessed number.
Read `reference/scope-and-containment.md`.
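
A simplified sketch of widening, the floor flag and the null count. It covers
only two candidate scopes, the lot and the production window, where a real
mechanism may suggest others. `qty_suspect_is_minimum`, `qty_found` and
`qty_found_reason` come from this skill, and `qty_suspect` and
`scope_reasoning` from `../../shared/contracts/ncr.md`; every other name is
hypothetical.

```python
def scope_suspect_qty(lot_qty, confined_to_lot, window_qty, window_fully_counted):
    """Pick the scope and record the reasoning behind it (hypothetical helper)."""
    # The lot is the scope only if it is recorded and the mechanism stops there.
    if lot_qty is not None and confined_to_lot:
        return {"qty_suspect": lot_qty, "qty_suspect_is_minimum": False,
                "scope_reasoning": "mechanism confined to the recorded lot"}
    reason = "no lot recorded" if lot_qty is None else "mechanism spans lots"
    # Widened; if some of the window could not be counted, the total is a floor.
    return {"qty_suspect": window_qty,
            "qty_suspect_is_minimum": not window_fully_counted,
            "scope_reasoning": f"{reason}; widened to the production window"}


def format_qty(scope):
    """The single place the suspect quantity is turned into text."""
    prefix = "at least " if scope["qty_suspect_is_minimum"] else ""
    return f"{prefix}{scope['qty_suspect']}"


def found_fields(count, reason=None):
    """A missing count stays null and must say why."""
    if count is not None:
        return {"qty_found": count}
    if not reason:
        raise ValueError("a null qty_found needs a qty_found_reason")
    return {"qty_found": None, "qty_found_reason": reason}


scope = scope_suspect_qty(None, False, 660, window_fully_counted=False)
print(format_qty(scope))  # at least 660
```

Routing every printout through one formatter is what keeps "at least" from
dropping off in one of the places the number is printed.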

### Step 4 — Locate the parts

**Read the workbook first.** Place on-hand quantity from the `inventory` tab —
one row per part per location — and from `production_output` for what is still
at the machine. Map each location into the five containment types using the
plant's vocabulary from the `## Plant context` block.

Then read shipment records for in-transit and at-customer quantities, which the
`inventory` tab does not carry. Use the ERP when it is connected.

**If the `inventory` tab is absent**, do not treat that as zero on hand. Ask
location by location, or read the ERP / an inventory export, and record each
answer as unverified until confirmed. That is the missing-tab behavior defined
in `../../shared/contracts/consolidated-dataset.md`.

**Address all five locations, including those with a zero quantity.** An omitted
location reads as "none there" rather than "not checked," and `checked: false`
is not the same statement as a checked `qty: 0`.

**Two shapes, one meaning.** In the structured record every entry carries a
number, because `../../shared/contracts/ncr.md` requires `qty` and `uom`: an
unchecked location is written `qty: 0`, `uom: <the part's unit>`,
`checked: false`, never `null`. In the human-readable containment table the
same row reads **"not checked"** and never "0 parts" — a zero in the table is
the false statement `absent-is-not-zero.md` exists to prevent. If "unknown"
ever needs to be representable in the payload itself, that is a contract
change raised with its owner, not a null emitted quietly.
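
A sketch of building the structured entries so that all five locations appear
and none carries a null quantity. The five location names and `qty`, `uom` and
`checked` come from this skill, and the `location` key from
`../../shared/contracts/ncr.md`; the function, the plant vocabulary
and the sample rows are hypothetical.

```python
LOCATIONS = ("installed_at_customer", "at_customer", "in_transit",
             "wip_at_machine", "finished_goods")


def containment_entries(rows, vocabulary, sources_read, uom):
    """rows: (plant location, qty) pairs; sources_read: types actually checked."""
    totals = dict.fromkeys(LOCATIONS, 0)
    checked = set(sources_read)
    for plant_location, qty in rows:
        # An unmapped plant location raises KeyError instead of being dropped.
        kind = vocabulary[plant_location]
        totals[kind] += qty
        checked.add(kind)
    # All five types appear; an unchecked one is qty 0 with checked False.
    # Not shown: customer locations take one entry per customer.
    return [{"location": loc, "qty": totals[loc], "uom": uom,
             "checked": loc in checked} for loc in LOCATIONS]


# Hypothetical plant vocabulary; no shipment records were read on this run.
vocabulary = {"Cell 4": "wip_at_machine", "Cell 5": "wip_at_machine",
              "FG rack": "finished_goods"}
entries = containment_entries(
    [("Cell 4", 40), ("Cell 5", 12)], vocabulary,
    sources_read={"wip_at_machine", "finished_goods"}, uom="EA")
```

Here `finished_goods` and `at_customer` both carry `qty: 0`, and only `checked`
tells them apart.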

**The table's quantity cell is built from `checked`, not from `qty`:**

| Location | Suspect qty | Action | Urgency |
|---|---|---|---|
| Installed at customer | **not checked** | Confirm with the customer whether any of the lot was installed | immediate |
| Finished goods | 0 (checked, none on hand) | — | routine |

A checked location with none on hand says "0 (checked)"; an unchecked one says
"not checked" and no number. The two are never the same cell.
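
A minimal sketch of that cell, testing `checked` before it ever reads `qty`.
The function name is hypothetical, and printing the unit after a nonzero
quantity is an assumption.

```python
def qty_cell(entry):
    """Render the Suspect qty cell (hypothetical helper)."""
    # Test checked first: an unchecked entry's qty of 0 is only a placeholder.
    if not entry["checked"]:
        return "**not checked**"
    if entry["qty"] == 0:
        return "0 (checked, none on hand)"
    # Assumption: a nonzero quantity is printed with its unit.
    return f"{entry['qty']} {entry['uom']}"


unchecked = qty_cell({"qty": 0, "uom": "EA", "checked": False})
empty = qty_cell({"qty": 0, "uom": "EA", "checked": True})
```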

### Step 5 — Recommend containment per location

Ordered by urgency, with the action for each and the owner left blank for
assignment. Containment happens before anyone knows the root cause — the point
is to stop the bleeding.

**The order is customer side first, always:** `installed_at_customer`,
`at_customer`, `in_transit`, `wip_at_machine`, `finished_goods`. Parts already
in a customer's product are the escape with a contractual clock running; parts
on our own shelf can wait an hour. Every entry carries its `urgency`
(`immediate`, `same_day`, `routine`), and the table is sorted by it, not by
where the parts happen to be easiest to find.
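
One plausible reading of the two ordering rules as a single sort key: urgency
first, with the customer-first location order breaking ties. That combination
is an assumption of this sketch, and it relies on customer-side entries being
given an urgency at least as high as plant-side ones. The function is
hypothetical; the `location` and `owner` keys come from
`../../shared/contracts/ncr.md`.

```python
URGENCY = ("immediate", "same_day", "routine")
LOCATION_ORDER = ("installed_at_customer", "at_customer", "in_transit",
                  "wip_at_machine", "finished_goods")


def order_plan(actions):
    """Sort by urgency, then location order; leave every owner blank."""
    # Assumption: location order breaks ties within one urgency level.
    ranked = sorted(actions, key=lambda a: (URGENCY.index(a["urgency"]),
                                            LOCATION_ORDER.index(a["location"])))
    return [{**action, "owner": None} for action in ranked]


# Hypothetical entries, listed in the order they were easiest to find.
plan = order_plan([
    {"location": "finished_goods", "urgency": "routine"},
    {"location": "wip_at_machine", "urgency": "same_day"},
    {"location": "at_customer", "urgency": "immediate"},
    {"location": "installed_at_customer", "urgency": "immediate"},
])
```

`tuple.index` raises `ValueError` on an unknown urgency or location, so a typo
fails loudly instead of sorting to an arbitrary position.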

### Step 6 — Search history, now

Search prior NCRs and CAPAs on the same part, defect, process or
supplier. **This runs when the NCR is written, not on request**, because
the moment of detection is the only moment anyone is looking.

Report **whether the earlier corrective action held**, the single highest-value
line in Chain 2. With no searchable library, say "no searchable history
available" rather than nothing. **Prior NCRs with no CAPA records are reported
as two facts**: `prior_ncrs_found` counts them, and the line states that nobody
can judge whether a fix held. Read `reference/recurrence-and-escape.md`.
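
A sketch of the distinct outcomes the recurrence line has to keep apart.
`prior_ncrs_found` and the no-library wording come from this skill, and
`history_searched` from `../../shared/contracts/ncr.md`; the function and the
other wording are hypothetical. Whether each fix held is taken as an input, not
computed.

```python
def recurrence(searchable, prior_ncrs, capa_held):
    """capa_held maps a CAPA reference to whether its fix held (hypothetical)."""
    if not searchable:
        # prior_ncrs_found is a required integer; history_searched marks the gap.
        return {"prior_ncrs_found": 0, "history_searched": False,
                "line": "no searchable history available"}
    count = len(prior_ncrs)
    if not capa_held:
        line = ("searched; no prior NCRs found" if count == 0 else
                f"{count} prior NCR(s), no CAPA records; "
                "whether a fix held cannot be judged")
    else:
        failed = sorted(ref for ref, held in capa_held.items() if not held)
        outcome = (f"fix did not hold: {', '.join(failed)}" if failed
                   else "earlier fix held")
        line = f"{count} prior NCR(s); {outcome}"
    return {"prior_ncrs_found": count, "history_searched": True, "line": line}


# Hypothetical references.
no_capa = recurrence(True, ["NCR-A", "NCR-B"], {})
repeat = recurrence(True, ["NCR-A"], {"CAPA-1": False})
```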

**A prior NCR's part label is checked before it counts as same-part
history.** Where the dataset's `ncrs` tab flags it `ncr_part_differs` or
`ncr_dated_before_wo`, or where the ERP holds a different part for the work
order the NCR cites, it is not same-part history: list it as unreliable, with
both parts, and say what it would take to settle which one is right.
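
A minimal sketch of that check. The two flag names come from the `ncrs` tab,
and `part_number`, `production_wo` and `integrity_flags` from the shared
contracts; the other record keys, the `erp_part_differs` label, the lookup
table standing in for the ERP and the sample records are hypothetical.

```python
UNRELIABLE_FLAGS = {"ncr_part_differs", "ncr_dated_before_wo"}


def split_history(priors, erp_part_by_wo):
    """Separate same-part history from NCRs whose part label is in doubt."""
    same_part, unreliable = [], []
    for ncr in priors:
        erp_part = erp_part_by_wo.get(ncr["production_wo"])
        reasons = sorted(UNRELIABLE_FLAGS & set(ncr.get("integrity_flags", ())))
        if erp_part is not None and erp_part != ncr["part_number"]:
            reasons.append("erp_part_differs")  # hypothetical label
        if reasons:
            # Keep both parts so the reader can see the disagreement.
            unreliable.append({"ref": ncr["ref"], "ncr_part": ncr["part_number"],
                               "erp_part": erp_part, "reasons": reasons})
        else:
            same_part.append(ncr["ref"])
    return same_part, unreliable


same_part, unreliable = split_history(
    [{"ref": "NCR-A", "part_number": "PN-100", "production_wo": "WO-1"},
     {"ref": "NCR-B", "part_number": "PN-100", "production_wo": "WO-2"},
     {"ref": "NCR-C", "part_number": "PN-100", "production_wo": "WO-3",
      "integrity_flags": ["ncr_dated_before_wo"]}],
    {"WO-1": "PN-100", "WO-2": "PN-200", "WO-3": "PN-100"})
```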

### Step 7 — Draft the escape notification

If containment placed any suspect parts at or past a customer, draft the
customer notification **as the immediate next output**, with the required
content and the contractual clock stated at the top.

**If the customer locations are unchecked and shipment is plausible** (orders
for the suspect parts promised before today, a customer named on the NCR), the
escape is possible, not ruled out: set `escape_possible`, leave
`escape_detected_at` null, draft the notification **marked conditional on the
shipment check**, and name that check as an action with an owner to fill:
*"Confirm whether any of WO-88412/413/414 shipped on Example Hydraulics's 7 and 19 Sep
orders."* Saying nothing because nothing was verified is how the clock runs out.

The draft is chained straight off containment so nobody has to remember it
separately, under time pressure, against a 24-to-48-hour window. Missing that
window is a bigger problem than the defect.
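
A sketch of the three outcomes: confirmed escape, possible escape, and none.
`escape_possible`, `escape_detected_at` and `found_at` come from this skill, and
`notification_deadline` and the entry keys from
`../../shared/contracts/ncr.md`; the other names are hypothetical. "At or past
a customer" means `at_customer` and `installed_at_customer`. The deadline is
`found_at` plus the contractual window, so both are inputs.

```python
from datetime import datetime, timedelta, timezone

# These two locations are "at or past a customer".
CUSTOMER_SIDE = ("installed_at_customer", "at_customer")


def escape_state(entries, shipment_plausible, now,
                 found_at, window_hours=None):
    """Decide which notification to draft, and its deadline if terms are known."""
    side = [e for e in entries if e["location"] in CUSTOMER_SIDE]
    if any(e["checked"] and e["qty"] > 0 for e in side):
        # No contractual terms on file means no deadline, never a guessed one.
        deadline = (None if window_hours is None
                    else found_at + timedelta(hours=window_hours))
        return {"draft": "firm", "escape_possible": False,
                "escape_detected_at": now, "notification_deadline": deadline}
    if shipment_plausible and any(not e["checked"] for e in side):
        return {"draft": "conditional on the shipment check",
                "escape_possible": True, "escape_detected_at": None}
    return {"draft": None, "escape_possible": False, "escape_detected_at": None}


now = datetime(2026, 3, 2, 10, 0, tzinfo=timezone.utc)  # hypothetical
found_at = datetime(2026, 3, 2, 8, 0, tzinfo=timezone.utc)  # hypothetical
shipped = [{"location": "at_customer", "qty": 30, "checked": True}]
unknown = [{"location": "at_customer", "qty": 0, "checked": False}]
firm = escape_state(shipped, True, now, found_at, window_hours=24)
possible = escape_state(unknown, True, now, found_at)
```

An unchecked location cannot reach the "none" outcome while shipment is
plausible, which is the silence this step is meant to prevent.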

### Step 8 — Write the register row, and update the Quality Register

A single run knows one NCR. The Quality Register lists all of them, so this
run leaves a row behind. Per `../../shared/live-dashboard.md`, which names
every tool call:

1. **Find the register.** Check the `## Dashboards` line on the Open work page,
   then `Artifact` `list` for the exact title *"<Site>: Quality Register"*, and
   create it only if neither finds it.
2. **Build the row** per `../../shared/contracts/quality-register-record.md`,
   keyed `<site>_<ncr_ref>`: status, containment summary, the escape clock,
   the recurrence finding and whether the previous fix held. `status` is
   `blocked` when no requirement could be located, `awaiting_approval` until
   the quality owner approves the NCR, then `open`.
3. **Read the existing row first, if there is one,** and carry forward every
   field this skill does not own. A second run on the same NCR overwrites its
   row and keeps the 8D fields `root-cause-capa` wrote. **One NCR, one row.**
4. `set` the row, `list` the collection, compute the register in code and
   publish it, per the register layout in `../../shared/live-dashboard.md`.
5. **Report it:** *"Updated **Fairview: Quality Register**, `<url>`. Private
   to you until you share it."* followed by the sensitivity line, *"Internal:
   it lists customer names and notification deadlines. Check who you share it
   with."* On a fallback, give the Quality page in the conversation, its
   placement line, and *"The Quality Register was not updated: [reason]."* The
   run could not read the other rows, so that page shows this NCR only and says
   so; it never prints an open count it could not compute. The row is still in the
   reply's summary table, marked not stored.
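
The status rule and the carry-forward in items 2 and 3 can be sketched as
follows, with a plain dictionary standing in for the stored collection. The key
pattern and status values come from this skill. The field names come from
`../../shared/contracts/quality-register-record.md`, which has the full list of
fields this skill writes; the list here is a subset.

```python
# A subset of the fields this skill writes.
OWNED = {"status", "containment_summary", "escape_clock", "recurrence"}


def row_status(requirement_located, approved):
    if not requirement_located:
        return "blocked"
    return "open" if approved else "awaiting_approval"


def write_row(store, site, ncr_ref, fields):
    """Overwrite owned fields and carry forward everything else."""
    key = f"{site}_{ncr_ref}"
    existing = store.get(key, {})
    carried = {k: v for k, v in existing.items() if k not in OWNED}
    store[key] = {**carried, **fields}
    return key


store = {}
key = write_row(store, "Fairview", "NCR-2026-0141",
                {"status": row_status(True, False),
                 "containment_summary": "first pass"})
store[key]["leading_cause"] = "Candidate: worn drill"  # 8D field, not ours
write_row(store, "Fairview", "NCR-2026-0141",
          {"status": row_status(True, True),
           "containment_summary": "second pass"})
```

Dropping the old owned fields before merging keeps a stale containment summary
from surviving a second run, while the 8D field is untouched.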

**The register banner says what it is not:** *"Tracks NCRs run through this
plugin since [date]. Not your full quality library."* A manager reading
"3 open" will otherwise assume that is everything.

**Not a gate.** The register is not a system of record, the row carries the
NCR's own approval state, and nothing in it reaches a customer. The NCR's two
gates are unchanged.

### Closing an NCR

**Closing is the user's decision, never this skill's.** When the user says
*"close NCR-2026-0141,"* read that row, set `status: closed` with `closed_at`
and `closed_by` as the user gave them, and republish. The NCR drops out of every
open count and moves to the closed section. Say that this closes it in the register
only; the NCR in the plant's quality system is closed by whoever owns it.

**If the register cannot be read or written this run, the close was not
recorded.** Say so plainly: *"NCR-2026-0141 was not closed in the register:
[reason]. The Quality Register was not updated."* Never report an NCR closed
that was not written closed. There is no in-page editing.
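
A sketch of a close that reports success only after the write returns.
`read_row` and `write_row` are hypothetical stand-ins for the tool calls in
`../../shared/live-dashboard.md`; in this sketch `write_row` covers both the
write and the republish, and the stand-ins signal a failure with `OSError`.

```python
def close_ncr(ncr_ref, key, closed_at, closed_by, read_row, write_row):
    """Close one register row and return the message for the reply."""
    try:
        row = read_row(key)
        if row is None:
            return f"{ncr_ref} is not in the register. Nothing was closed."
        write_row(key, {**row, "status": "closed",
                        "closed_at": closed_at, "closed_by": closed_by})
    except OSError as err:  # how this sketch's stand-ins signal a failure
        return (f"{ncr_ref} was not closed in the register: {err}. "
                "The Quality Register was not updated.")
    # Reached only when the write succeeded.
    return f"{ncr_ref} is closed in the register only."


def unavailable(key, row):
    # Hypothetical failing writer, to exercise the failure path.
    raise OSError("register unavailable")


KEY = "Fairview_NCR-2026-0141"
rows = {KEY: {"status": "open"}}
failed = close_ncr("NCR-2026-0141", KEY, "2026-03-09", "J. Doe",
                   rows.get, unavailable)
status_after_failure = rows[KEY]["status"]
done = close_ncr("NCR-2026-0141", KEY, "2026-03-09", "J. Doe",
                 rows.get, rows.__setitem__)
```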

---

## Approval gates

**Two gates, and neither is a formality.**

**Before the NCR is final** — a quality owner confirms the finding, the cited
requirement, the suspect scope and the containment plan. This is the Chain 2 and
Chain 5 gate. The NCR carries `approval_state`, and `root-cause-capa` blocks
anything customer-facing until it reads `approved`.

**Before anything reaches a customer** — the escape notification is drafted,
shown, and sent by a person. Nothing goes to a customer unattended, ever. Speed
is the point of drafting it automatically; unattended sending is not.

Nothing is written back to the ERP or to the quality system. The NCR is a
document the quality owner files.

---

## Output

**Every document this skill produces is printed in the reply, in full.**
Saving a copy to a file as well is fine (Word or Excel per
`../../shared/replies.md`, never `.txt`); a file *instead of* the reply is not.
The person reads the reply, and every delimited block and outbound check lives
in it — a document only on disk has been neither seen nor checked.
**A record handed to another skill is saved and summarized, never pasted as
raw YAML**; memory blocks are written where the plant's memory lives; and the
name on an approval is asked, never taken from the account. All three per
`../../shared/replies.md`.

**Report depth follows the plant's preference.** The `## Plant context`
block's **Report depth** line is `summary-first` or `full` (absent means
`full`). Summary-first puts a short summary — what was found, what it
affects, what happens next — above the full document; it moves nothing out and
drops nothing. Every required field is still in the document below it.
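
A minimal sketch of that rule: the summary is only ever prepended, and the
document passes through unchanged. The two depth values come from this skill;
the function is hypothetical.

```python
def render_reply(document, summary, report_depth=None):
    """Apply the plant's report depth without altering the document."""
    depth = report_depth or "full"  # an absent line means full
    if depth == "summary-first":
        return f"{summary}\n\n{document}"
    return document


reply = render_reply("NCR body", "Short summary", "summary-first")
```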

**The NCR**, in the plant's or the customer's controlled template captured
during `onboarding` — identification, requirement cited, condition found with
measurements, affected quantity with its reasoning, and the disposition-pending
flag.

Per `../../shared/artifact-style.md`, **a controlled document is never
house-styled.** An NCR has a contractual shape and restyling it would make it
wrong, not nicer.

**Containment plan** — actions by location, ordered by urgency, owners blank.

**Recurrence finding** — prior related records, and whether the previous fix
held.

**Escape notification draft** — when applicable.

**The structured NCR** — per `../../shared/contracts/ncr.md`, in exactly the
shape `root-cause-capa` consumes with no transformation between.

**The register row** — per `../../shared/contracts/quality-register-record.md`,
with its key `<site>_<ncr_ref>`, in the reply's summary table on every run, stored
or not.

**The Quality Register** — *"<Site>: Quality Register"*, the Quality
command-center page, updated in place per `../../shared/live-dashboard.md`.
It carries this NCR by reference, never the document. The run ends with the
dashboard line and the sensitivity line, or with the fallback and *"The
Quality Register was not updated."* Never "shared," never "posted." Read
`../../shared/command-center.md`.

---

## Edge cases and failure modes

- **The requirement genuinely cannot be found** — flag as blocking, list what was
  searched. Do not invent it.
- **Traceability is incomplete, no lot recorded** — widen the suspect scope and
  say why it had to widen.
- **The finding is subjective** — "surface looks wrong." Capture as observed, set
  the subjective flag, note that no measurable requirement was cited.
- **Parts shipped to multiple customers** — separate containment and a separate
  notification per customer. Never merge.
- **Multiple defects on one part** — one NCR with multiple findings, not several
  NCRs, unless the customer's template requires otherwise.
- **The inspection export is stale or does not cover the run** — say so at the
  top. A containment scope computed from data that stops before the event is
  wrong in the dangerous direction.
- **Two revisions of the print in circulation** — record both, say which the part
  was built to. This is often the finding itself rather than a nuisance.
- **The same NCR written up twice** — the second run overwrites its register
  row by key. One NCR, one row, and the 8D fields already on it are kept.
- **Asked to close an NCR that has no register row** — say it is not in the
  register, and close nothing. The register only knows NCRs run through this
  plugin.
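
For the multiple-customer case, a sketch of splitting shipments so each
customer gets its own containment and notification, and sees only its own
quantities. All names and sample rows are hypothetical. Keeping unverified
candidate shipments in a separate total is an assumption, in line with how
Infor M3 delivery lines are treated.

```python
from collections import defaultdict


def split_by_customer(shipments):
    """One bucket per customer; buckets are never merged."""
    buckets = defaultdict(lambda: {"confirmed": 0, "unverified": 0, "refs": []})
    for shipment in shipments:
        bucket = buckets[shipment["customer"]]
        # Assumption: candidate shipments are totaled apart from confirmed ones.
        field = "confirmed" if shipment["verified"] else "unverified"
        bucket[field] += shipment["qty"]
        bucket["refs"].append(shipment["ref"])
    return dict(buckets)


per_customer = split_by_customer([
    {"customer": "Customer A", "ref": "S-1", "qty": 30, "verified": True},
    {"customer": "Customer B", "ref": "S-2", "qty": 10, "verified": True},
    {"customer": "Customer A", "ref": "S-3", "qty": 20, "verified": False},
])
```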

---

## Degradation

The skill runs on a pasted finding and an uploaded drawing with no connector at
all.

| Not available | What happens |
|---|---|
| Consolidated dataset, or no `inventory` tab | Ask where the parts are, location by location, or read the ERP / an inventory export. Record each answer as unverified until confirmed. Never treat a missing tab as zero on hand |
| The ERP (NetSuite or Infor M3) | On-hand can still come from the workbook. In-transit and at-customer cannot. Ask about shipments, and record those two locations as unverified until confirmed |
| Inspection export | Work from the finding as described. Measurements are whatever the inspector reports |
| Quality document library | `no_searchable_history`. Never presented as a first occurrence |
| The plant's or the customer's template | Use a neutral NCR structure covering the four questions, and flag that the controlled template was not available |
| Customer contractual terms | Draft the notification without a computed deadline and ask where the terms are recorded. Do not guess a window |
| The `Artifact` or `ArtifactData` tools | The NCR is unaffected. The Quality page is offered in the conversation, showing this NCR only, with *"The Quality Register was not updated."* A close request is not recorded, and the reply says so |

---

## Chain position

**Chain 2, inspection to CAPA** — step 1, feeding `root-cause-capa`.

**Chain 5, supplier escape to alternate source** — step 1. Where the cause turns
out to trace to purchased material, the chain runs on through `root-cause-capa`
into sourcing.

**Metric.** Nonconformance closure time, and escape response time: the clock
from detection to customer notified, which step 7 moves.

**Chain 5's escape-to-RFQ metric is segmented, and this skill opens it.** That
window runs escape detected → supplier-caused determination → RFQ issued, and no
single skill controls it. This skill owns detection and containment speed in the
first segment, alongside `root-cause-capa`'s investigation time; the second
segment belongs to `supplier-quote-request`.

**Stamp `escape_detected_at` on the NCR when containment first places parts at
or past a customer.** That is the start of the window, it is not the same moment
as `found_at`, and it cannot be reconstructed afterwards. `root-cause-capa`
carries it forward onto the supplier-caused flag.
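
A sketch of the write-once stamp and the two segments measured from it.
`escape_detected_at` and `found_at` come from this skill,
`determination_made_at` is stamped by `root-cause-capa` and `rfq_issued_at` by
`supplier-quote-request`; the functions and the sample times are hypothetical.

```python
from datetime import datetime, timedelta, timezone


def stamp_escape(ncr, parts_at_customer, now):
    """Stamp once, when containment first places parts at or past a customer."""
    if parts_at_customer and ncr.get("escape_detected_at") is None:
        return {**ncr, "escape_detected_at": now}
    return ncr  # never overwritten, never backfilled from found_at


def escape_to_rfq(detected_at, determination_made_at, rfq_issued_at):
    """Return the two segments of the escape-to-RFQ window."""
    return (determination_made_at - detected_at,
            rfq_issued_at - determination_made_at)


utc = timezone.utc
ncr = {"found_at": datetime(2026, 3, 1, 8, 0, tzinfo=utc),
       "escape_detected_at": None}
ncr = stamp_escape(ncr, True, datetime(2026, 3, 2, 10, 0, tzinfo=utc))
ncr = stamp_escape(ncr, True, datetime(2026, 3, 4, 10, 0, tzinfo=utc))  # no change
first, second = escape_to_rfq(ncr["escape_detected_at"],
                              datetime(2026, 3, 5, 10, 0, tzinfo=utc),
                              datetime(2026, 3, 6, 16, 0, tzinfo=utc))
print(first == timedelta(days=3), second == timedelta(hours=30))  # True True
```

A later run that restamped the field would shorten the first segment and
flatter the metric, which is why the second call leaves it alone.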

---

## Reference files

| File | Load when |
|---|---|
| `reference/requirement-citation.md` | Step 2 — what counts as a requirement, revisions, and what to do when there is none |
| `reference/scope-and-containment.md` | Steps 3 to 5 — reasoning the scope outward, and the five locations |
| `reference/recurrence-and-escape.md` | Steps 6 and 7 — searching at creation, and the contractual clock |
| `../../shared/contracts/consolidated-dataset.md` | Step 4 — the `inventory` tab, and what to do when it is absent |
| `../../shared/contracts/ncr.md` | On emit — the exact shape `root-cause-capa` consumes |
| `../../shared/live-dashboard.md` | Step 8 and on a close — finding and updating the Quality Register, the banner, the fallback |
| `../../shared/contracts/quality-register-record.md` | Step 8 — the register row, and which fields this skill owns |
| `../../shared/command-center.md` | When "updated" may be said |
