# Recurrence and escape

Both steps exist because of the same problem: everyone agrees they should
happen, and they do not, because the moment they need to happen is the moment
everybody is busy.

---

## Recurrence — searched at creation, not on request

**The search runs automatically when the NCR is written,** not when somebody
thinks to ask for it. The moment of detection is the only moment anyone is
looking at this part and this defect. If "has this happened before?" is not
answered then, it is not answered at all.

### Search four ways

| Search | Finds |
|---|---|
| Same part number | Whether this part has done this before |
| Same defect on any part | A process problem wearing a different part number |
| Same process, operation or cell | A machine or a setup that keeps producing this |
| Same supplier or material lot | The signal that routes into Chain 5 |

Search prior NCRs and closed CAPAs in the plant's quality document library.
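
A minimal sketch of the four searches, assuming the library can be read as a
list of records. The `Record` fields and `search_four_ways` are hypothetical
names, and exact string matching stands in for whatever search the library
actually offers.

```python
from dataclasses import dataclass
from typing import Dict, List, Optional


@dataclass(frozen=True)
class Record:
    """Hypothetical shape for an NCR or a closed CAPA."""
    ref: str
    part_number: str
    defect: str
    process: Optional[str] = None  # process, operation or cell
    supplier: Optional[str] = None
    lot: Optional[str] = None


def same(a: Optional[str], b: Optional[str]) -> bool:
    """Two missing values are not a match."""
    return a is not None and a == b


def search_four_ways(new: Record, library: List[Record]) -> Dict[str, List[str]]:
    """Return the matching references, kept separate per search."""
    # The new NCR must not match itself if it is already filed.
    prior = [r for r in library if r.ref != new.ref]
    # Assumption: exact matching; a real library may need fuzzier search.
    return {
        "same_part": [r.ref for r in prior
                      if same(r.part_number, new.part_number)],
        "same_defect": [r.ref for r in prior if same(r.defect, new.defect)],
        "same_process": [r.ref for r in prior if same(r.process, new.process)],
        "same_supplier_or_lot": [r.ref for r in prior
                                 if same(r.supplier, new.supplier)
                                 or same(r.lot, new.lot)],
    }
```

The results stay separate because each search answers a different question, and
the supplier or lot match is the one that routes into Chain 5.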

### The highest-value line in the whole chain

For any match, report **whether the earlier corrective action held.**

A recurrence after a closed CAPA is a materially more serious finding than a
first occurrence. Unless the cause turns out to be new, it says the fix did not
work, was never really implemented, or addressed only a symptom. It changes what
happens next, it changes who needs to know, and in an audit it is the difference
between a minor observation and a systemic finding.

Three distinct outcomes, and they must not be collapsed:

- `first_occurrence` — searched, nothing found
- `recurrence_prior_capa_held` — it happened before, the fix worked, this is
  something new
- `recurrence_prior_capa_failed` — it happened before, the fix did not hold

### "No searchable history" is its own answer

`no_searchable_history` is a separate value from `first_occurrence` on purpose.

If there is no quality document library, or it holds nothing for this part, say
**"no searchable history available."** Never stay silent on it. Per
`../../../shared/absent-is-not-zero.md`, silence reads as "no recurrence," which
is a far stronger claim than the evidence supports and exactly the wrong thing to
tell a quality manager.
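
One possible way to keep all four values apart is sketched here. The function
and its parameters are hypothetical, and so is one ordering choice: a single
failed CAPA outweighs any that held.

```python
from typing import List, Optional


def classify_recurrence(library_available: bool,
                        part_has_records: bool,
                        capa_held: List[Optional[bool]]) -> str:
    """Hypothetical helper. `capa_held` has one entry per match:
    True (held), False (did not hold) or None (no CAPA record to judge)."""
    if not library_available or not part_has_records:
        return "no_searchable_history"
    # Assumption: one failed fix is enough to report the failure.
    if any(held is False for held in capa_held):
        return "recurrence_prior_capa_failed"
    # Prior NCRs with no CAPA records to judge are no_searchable_history.
    if any(held is None for held in capa_held):
        return "no_searchable_history"
    if capa_held:
        return "recurrence_prior_capa_held"
    return "first_occurrence"
```

`first_occurrence` comes last so that it can only be reached once there was
something to search and nothing matched.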

---

## Escape — the clock starts without you

**An escape is a nonconforming part that reached a customer.** It is triggered
the moment containment places any suspect quantity at `at_customer` or
`installed_at_customer`.
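
The trigger can be sketched as a small check. Containment is a list of entries,
each with a `location`, a `qty` and a `checked` flag. `is_escape` is a
hypothetical name. A `False` result does not clear a location whose entry is
`qty: 0, checked: false`, because nobody has looked there.

```python
from typing import Any, Dict, List

CUSTOMER_LOCATIONS = ("at_customer", "installed_at_customer")


def is_escape(containment: List[Dict[str, Any]]) -> bool:
    """Hypothetical helper: True if suspect parts are placed at a customer."""
    for entry in containment:
        if entry["location"] not in CUSTOMER_LOCATIONS:
            continue
        if entry["qty"] > 0:
            return True
    return False
```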

An escape usually starts a contractual notification window, often 24 to 48 hours
in automotive and aerospace. **Missing that window is a bigger problem than the
defect itself.** A defect is a quality event. A missed notification is a breach,
and it is what costs a supplier its approved status.

### Chained straight off containment

The notification draft is produced **automatically**, as the immediate next
output after containment finds parts at a customer. Nobody has to remember it,
under time pressure, against a clock they are not watching.

This is the single most valuable piece of automation in the skill, and it is
valuable precisely because it is boring.

### What the draft contains

- Part, revision, quantity shipped and the shipments involved
- What the nonconformance is, in plain terms, against the cited requirement
- What we are asking the customer to do: usually quarantine the parts received
  and confirm whether any have been installed or shipped onward
- What we are doing about it and when they will hear next
- The NCR reference
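
A rough sketch of a draft built from that list, refusing to render while an item
is missing. The field names, labels and layout are all hypothetical, and the
deadline line covered in the next section is left out.

```python
from typing import Dict

# Hypothetical field names and labels, in the order they appear in the draft.
FIELDS = [
    ("part", "Part"),
    ("revision", "Revision"),
    ("quantity_shipped", "Quantity shipped"),
    ("shipments", "Shipments involved"),
    ("nonconformance", "Nonconformance"),
    ("requirement", "Cited requirement"),
    ("customer_request", "What we are asking you to do"),
    ("our_action", "What we are doing"),
    ("next_update", "When you will hear next"),
    ("ncr_ref", "NCR reference"),
]


def render_draft(values: Dict[str, str]) -> str:
    """Return one labelled line per field, or raise listing what is missing."""
    missing = [key for key, _ in FIELDS if not values.get(key, "").strip()]
    if missing:
        raise ValueError("draft incomplete: " + ", ".join(missing))
    return "\n".join(f"{label}: {values[key]}" for key, label in FIELDS)
```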

### The clock, stated

Record `notification_deadline` as a **timestamp with its zone**, computed from
`found_at` plus the contractual window, and put it at the top of the draft.

Where the contractual window is not known, say so and do not guess one. An
invented 48 hours that is really 24 is worse than an open question. Ask where the
customer's terms are recorded.
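
A minimal sketch of both rules, assuming the window is stated in elapsed hours
(a contract written in business days would need different arithmetic).
`compute_deadline`, `window_hours` and the sample timestamp are hypothetical.

```python
from datetime import datetime, timedelta, timezone
from typing import Optional


def compute_deadline(found_at: datetime,
                     window_hours: Optional[int]) -> Optional[datetime]:
    """Hypothetical helper: found_at plus the window, or None if it is unknown."""
    if found_at.utcoffset() is None:
        raise ValueError("found_at must carry its time zone")
    if window_hours is None:
        return None  # no default window: the question stays open
    # Assumption: elapsed hours. Adding in UTC keeps a daylight-saving change
    # from shifting the deadline by an hour.
    due = found_at.astimezone(timezone.utc) + timedelta(hours=window_hours)
    return due.astimezone(found_at.tzinfo)


# Illustrative values only.
found_at = datetime(2025, 3, 4, 14, 30, tzinfo=timezone(timedelta(hours=-5)))
notification_deadline = compute_deadline(found_at, 24)
print(notification_deadline.isoformat())  # 2025-03-05T14:30:00-05:00
```

`window_hours` has no default value, so a caller has to pass either the real
window or an explicit `None`.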

### It still does not send

The draft is a draft. Nothing customer-facing leaves without a quality owner
approving it. This is the Chain 2 and Chain 5 approval gate, and an escape
notification is the most consequential thing this plugin will ever put in front
of a person. Speed is the point; unattended sending is not.
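
One way the gate might look, as a sketch: `Draft`, `approve`, `send` and the
`deliver` callback are hypothetical.

```python
from dataclasses import dataclass
from typing import Callable, Set


@dataclass
class Draft:
    """Hypothetical customer notification awaiting approval."""
    body: str
    approved: bool = False


def approve(draft: Draft, person: str, quality_owners: Set[str]) -> None:
    """Record approval of the draft, by a quality owner only."""
    if person not in quality_owners:
        raise PermissionError("only a quality owner can approve")
    draft.approved = True


def send(draft: Draft, deliver: Callable[[str], None]) -> None:
    """Hand the text to `deliver` only if a quality owner approved it."""
    if not draft.approved:
        raise PermissionError("draft is not approved")
    deliver(draft.body)
```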
