# Citing the requirement: the field the whole chain gates on

**Nonconformance is always against a specific requirement, never just "it looked
wrong."** An NCR without a cited requirement is not an NCR, and
`root-cause-capa` blocks on such a record and points back to this file.

A missing citation is the single most common defect in a nonconformance record.
It is worth being strict about, because a quality manager reads the citation
before anything else.

---

## What counts as a requirement

A requirement is **stated, measurable, and locatable in a document.** There are
four sources, listed roughly in order of how often each is the right one:

| Source | Where it lives | The locator you need |
|---|---|---|
| Customer drawing | M365 document library | Page, view or datum, and the feature |
| Internal specification | M365 controlled documents | Section number |
| Standard clause | The standards the plant is certified to, captured in `## Plant context` | Clause number, e.g. AS9100 8.5.1 |
| Customer purchase-order requirement | The ERP, or the PO document | The line that flows the requirement down |

Whatever the source, a citation has four parts: **the document, the locator
inside it, the characteristic, and the stated value.** A citation missing the
locator is not usable: "it's on the drawing somewhere" sends the next person back
to do the search again.
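
The four-part rule can be sketched as a completeness check. This is a minimal
sketch, not the NCR schema: the class, its field names, `missing_parts`, and the
bore-diameter values are all hypothetical.

```python
from dataclasses import dataclass, fields


@dataclass(frozen=True)
class RequirementCitation:
    """Hypothetical shape: one field per part of a citation."""

    document: str        # e.g. a drawing, spec, standard, or PO
    locator: str         # page/view/datum, section, clause, or PO line
    characteristic: str  # the feature or property being controlled
    stated_value: str    # the value exactly as the document states it


def missing_parts(citation: RequirementCitation) -> list[str]:
    """Hypothetical helper: names of the fields that are empty or blank."""
    return [
        f.name for f in fields(citation)
        if not getattr(citation, f.name).strip()
    ]


# Made-up values: "it's on the drawing somewhere", so no locator.
vague = RequirementCitation(
    document="Drawing 4471-B",
    locator="",
    characteristic="bore diameter",
    stated_value="12.00 +/- 0.05 mm",
)
print(missing_parts(vague))  # ['locator']
```

Returning the missing field names, rather than a yes or no, tells the writer
exactly what to go and find.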

---

## Get the revision right

**Cite the requirement at the revision the part was actually built to**, not the
current one.

Having two revisions of a print in circulation is a genuine root cause, and one
of the most common in the industry. If the shop copy was Rev A and the library
holds Rev C, that discrepancy is not a nuisance to resolve quietly. It is
probably the finding, and it belongs in the NCR.

Where the shop copy and the library copy disagree, record both revisions and say
which one the part was made against. Do not silently take the newer one.
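
One way to sketch that rule, assuming the built-to and library revisions are
available as strings. The function and every key it returns are hypothetical,
and refusing to proceed when the built-to revision is unknown is an assumption
extended from "do not silently take the newer one".

```python
from typing import Optional


def revision_record(built_to: Optional[str], library: str) -> dict:
    """Hypothetical helper: cite the built-to revision and keep both on record."""
    if not built_to:
        # Assumption: an unknown built-to revision is a question to ask,
        # never a reason to fall back to the library copy.
        raise ValueError("confirm which revision the part was built to")
    return {
        "cited_revision": built_to,                # hypothetical key
        "library_revision": library,               # hypothetical key
        "revision_mismatch": built_to != library,  # hypothetical key
    }


record = revision_record(built_to="A", library="C")
print(record["cited_revision"], record["revision_mismatch"])  # A True
```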

---

## When the requirement cannot be found

This happens, and it happens most often on the parts where it matters most.

**Never invent one.** Set `requirement_not_locatable: true`, leave
`requirement_cited` null, and flag the NCR as blocking. Per
`../../../shared/absent-is-not-zero.md`, a plausible-looking tolerance that
nobody can trace is worse than an admitted gap, because it will be believed and
then defended to a customer.

State what was searched, so the next person does not repeat it:

> *"I could not locate a requirement for surface finish on this feature. I
> searched the 4471-B drawing package (Rev B and Rev C), the internal spec
> QS-114, and the Example Aerospace flow-down on PO-4471. The drawing calls surface
> finish on two other features but not this one. Either it is uncontrolled here,
> or the requirement lives somewhere I cannot see. This NCR is blocked until
> someone confirms which."*

That is a complete, honest, useful outcome.
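
As structured data, the same outcome might look like the sketch below.
`requirement_cited` and `requirement_not_locatable` are the fields named in this
section; the function and the `blocking`, `characteristic`, and `searched` keys
are hypothetical.

```python
import json


def blocked_on_requirement(characteristic: str, searched: list[str]) -> dict:
    """Hypothetical helper: NCR fields for a requirement that was not found."""
    if not searched:
        # Assumption: "not locatable" is only claimed after a recorded search.
        raise ValueError("state what was searched")
    return {
        "requirement_cited": None,          # left null, never a guessed value
        "requirement_not_locatable": True,
        "blocking": True,                   # hypothetical key
        "characteristic": characteristic,   # hypothetical key
        "searched": list(searched),         # hypothetical key
    }


ncr = blocked_on_requirement(
    "surface finish",
    [
        "4471-B drawing package (Rev B and Rev C)",
        "internal spec QS-114",
        "Example Aerospace flow-down on PO-4471",
    ],
)
print(json.dumps(ncr, indent=2))
```

The function takes no tolerance argument, so there is no path by which a
plausible-looking number ends up in a blocked record.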

---

## Subjective findings

"The surface looks wrong." "It sounded rough." "The colour is off."

These are real observations, and they are often correct: an experienced
inspector's eye is genuine evidence. Capture the finding **as observed**, set
`is_subjective: true`, and state explicitly that no measurable requirement was
cited.

The downstream consumer needs that flag before it starts: `root-cause-capa`
cannot run a computed pattern check against a characteristic that was never
measured, and it should learn that from the flag rather than partway through the
analysis.

Do not convert a subjective finding into a measured one by inventing a number
for it. Do ask whether the characteristic *could* be measured, because often it
can be and nobody has measured it.
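
A minimal sketch of both sides of the flag: how the finding is captured, and how
a consumer could test it first. `is_subjective` comes from this section and
`measurements` from the NCR contract. The two functions are hypothetical, and the
check is an illustration rather than what `root-cause-capa` actually runs.

```python
def subjective_finding(observation: str) -> tuple[str, dict]:
    """Hypothetical helper: keep the inspector's words and attach no number."""
    return observation, {          # the words are kept verbatim
        "is_subjective": True,
        "measurements": [],        # empty rather than an invented number
    }


def can_run_pattern_check(finding: dict) -> bool:
    """Hypothetical consumer-side gate: needs a real measurement to proceed."""
    return not finding["is_subjective"] and len(finding["measurements"]) > 0


observation, finding = subjective_finding("The surface looks wrong.")
print(can_run_pattern_check(finding))  # False
```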

---

## Blocking is a normal outcome

An NCR blocked on a missing requirement is not a failed run. The skill is doing
the one thing it exists to do: refusing to record a nonconformance against
nothing. It hands back a specific, answerable question instead of a document
that would not survive an audit.
