# Scope, then containment

Scope and containment are two steps that have to happen in that order, because
the scope decides how many parts containment has to go find.

Containment happens **before anyone knows the root cause.** The point is to stop
the bleeding, not to explain it. A containment plan that waits on a diagnosis is
not containment.

---

## Part 1 — How many parts are actually suspect

The quantity somebody found is almost never the quantity that is suspect.

An inspector pulls three parts for a first-article recheck and two fail. The
suspect quantity is not "2." The question is what else the same cause could have reached,
and the honest starting position is that **if the cause could have affected the
whole run, the whole run is suspect until proven otherwise.**

### Reason from the cause outward

Work through what the suspected mechanism could touch:

- **One setup, no intervening tool change** → the whole run made on that setup
- **One material lot** → every part made from that lot, which may span several
  work orders and several weeks
- **A drifting process** → a time window, bounded at each end by whatever
  evidence you actually have, not by convenience
- **A gage whose calibration lapsed** → every inspection that gage performed
  since the lapse. This is one of the most common audit findings there is, and
  the scope is usually much larger than anyone first assumes
- **A genuinely one-off event** (a dropped part, a single mis-load) → that part
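
These five cases can be read as five filters over the same population of parts.
A minimal sketch, assuming per-part records exist; the `Part` fields, the `cause`
dictionary keys, `suspect_parts`, and the sample values are all hypothetical.

```python
from dataclasses import dataclass
from datetime import date


# Hypothetical record shape: every field name here is an assumption.
@dataclass(frozen=True)
class Part:
    serial: str
    setup: str  # assumed to change whenever there is a tool change
    lot: str
    made_on: date
    gage: str
    inspected_on: date


def suspect_parts(parts, cause):
    """Return every part the suspected cause could have reached."""
    kind = cause.get("kind")
    if kind == "setup":
        return [p for p in parts if p.setup == cause["setup"]]
    if kind == "lot":
        # No work-order filter: a lot may span several work orders.
        return [p for p in parts if p.lot == cause["lot"]]
    if kind == "drift":
        # Both bounds are inclusive and should come from evidence.
        return [p for p in parts if cause["start"] <= p.made_on <= cause["end"]]
    if kind == "gage":
        return [p for p in parts
                if p.gage == cause["gage"] and p.inspected_on >= cause["lapsed_on"]]
    if kind == "one_off":
        return [p for p in parts if p.serial == cause["serial"]]
    # Unknown mechanism: nothing can be ruled out, so everything stays suspect.
    return list(parts)


# Illustrative data only.
parts = [
    Part("A1", "S1", "L1", date(2024, 3, 1), "G1", date(2024, 3, 2)),
    Part("A2", "S1", "L2", date(2024, 3, 4), "G1", date(2024, 3, 5)),
    Part("A3", "S2", "L2", date(2024, 3, 8), "G2", date(2024, 3, 9)),
]
print([p.serial for p in suspect_parts(parts, {"kind": "lot", "lot": "L2"})])  # ['A2', 'A3']
```

The fallback matters most: when the mechanism is unclear, the sketch returns the
whole population rather than the parts somebody happened to find.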

### Show the reasoning, always

`scope_reasoning` is a required field and it is required for a reason. The
consumer needs it because **a run-wide cause and a single-part cause point at
completely different root causes**, and the number alone does not say which was
assumed.

> *"All 480 parts on WO-88201 were machined from LOT-77219 on one setup with no
> intervening tool change, so the whole lot is suspect until sampled. The 3 found
> were a first-article recheck, not a full inspection."*

### Where traceability is incomplete, widen — and say so

When no lot number was recorded, or the lot was recorded only at the pallet
rather than the part, the suspect scope **widens** and `traceability_complete`
is set to false with the reason attached.

**Never narrow the scope to make the number look better.** That is the failure
mode this pair of fields exists to prevent, and it is the one that turns a
contained problem into a recall. A widened scope with an honest explanation is a
defensible position; a narrow one built on traceability nobody has is not.

Downstream, `root-cause-capa` carries the widened scope forward and never
re-narrows it.
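
One way to picture the widening rule for a suspect material lot, as a sketch
rather than the skill's actual logic. `qty_suspect`, `traceability_complete` and
`scope_reasoning` are fields of the NCR contract; the group records, both
function names, and the sample quantities are hypothetical.

```python
def scope_for_lot(groups, lot):
    """Count every part that cannot be ruled out of `lot`.

    Assumed group shape: qty, the set of lots it could contain, and
    traced_to, which is "part", "pallet", or None (no lot recorded).
    """
    suspect = [g for g in groups if g["traced_to"] is None or lot in g["lots"]]
    # Parts included only because their lot is not traced to the part.
    widened_by = sum(g["qty"] for g in suspect if g["traced_to"] != "part")
    total = sum(g["qty"] for g in suspect)
    return {
        "qty_suspect": total,
        "traceability_complete": widened_by == 0,
        "scope_reasoning": (
            f"{total} parts cannot be ruled out of {lot}; "
            f"{widened_by} of them lack part-level lot traceability."
        ),
    }


def carry_forward(recorded_qty, proposed_qty):
    """A downstream step never narrows the recorded scope."""
    return max(recorded_qty, proposed_qty)


# Illustrative data only.
groups = [
    {"qty": 300, "lots": {"A"}, "traced_to": "part"},
    {"qty": 100, "lots": {"B"}, "traced_to": "part"},
    {"qty": 60, "lots": {"A", "B"}, "traced_to": "pallet"},  # mixed pallet
    {"qty": 20, "lots": set(), "traced_to": None},           # no lot recorded
]
scope = scope_for_lot(groups, "A")
print(scope["qty_suspect"], scope["traceability_complete"])  # 380 False
```

Only the 100 parts traced individually to another lot drop out. The mixed pallet
and the unrecorded parts stay in, and the reasoning says why.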

---

## Part 2 — Where the parts physically are

Suspect parts can be in five locations. **Every one is addressed in every NCR**,
even when its quantity is zero, because an omitted location reads as *"no parts
there"* rather than *"nobody has checked."*

Ordered by urgency, which is roughly the reverse of how easy each location is to reach:

| Location | Where to look | Typical action | Usual urgency |
|---|---|---|---|
| `installed_at_customer` | Not visible in our records at all — you have to ask | Ask the customer whether any have been installed or shipped on | Immediate |
| `at_customer` | Shipment records, delivered — the ERP, not the `inventory` tab | Notify, request quarantine of the receipt | Immediate |
| `in_transit` | Shipment records, not yet delivered — the ERP | Intercept at the carrier while it is still ours to stop | Immediate |
| `wip_at_machine` | `inventory` rows at the cell or machine, plus `production_output` | Stop the next operation, hold at the cell | Immediate |
| `finished_goods` | `inventory` rows at a warehouse or cage location | Move to quarantine, tag with the NCR reference | Same day |
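
A simple way to make sure no location is omitted is to start from all five and
fill them in. In this minimal sketch the location names and urgencies come from
the table, and the field names and `urgency` values come from the NCR contract;
both function names are hypothetical.

```python
# Location names and urgencies as listed in the table, most urgent first.
URGENCY = {
    "installed_at_customer": "immediate",
    "at_customer": "immediate",
    "in_transit": "immediate",
    "wip_at_machine": "immediate",
    "finished_goods": "same_day",
}


def blank_plan():
    """Start with all five locations, each marked as not yet checked."""
    # The contract's other required fields are left out here.
    return [
        {"location": loc, "qty": 0, "checked": False, "urgency": urgency}
        for loc, urgency in URGENCY.items()
    ]


def missing_locations(plan):
    """List the locations a plan fails to address."""
    present = {entry["location"] for entry in plan}
    return [loc for loc in URGENCY if loc not in present]


print(missing_locations(blank_plan()))      # []
print(missing_locations(blank_plan()[1:]))  # ['installed_at_customer']
```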

Read the `inventory` tab before the ERP. It lists on-hand quantity by part and
location. If the tab is missing, the on-hand quantity is unknown, not zero.
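
A sketch of keeping "unknown" apart from "zero", assuming the workbook has been
loaded as a dictionary of tab name to rows. The column names (`part`, `location`,
`qty`), `on_hand`, and the sample rows are hypothetical.

```python
def on_hand(workbook, part, locations):
    """Sum on-hand quantity, or return None if the tab is missing."""
    rows = workbook.get("inventory")
    if rows is None:
        return None  # unknown, which is different from a counted zero
    # Column names are assumptions about the tab's layout.
    return sum(
        row["qty"] for row in rows
        if row["part"] == part and row["location"] in locations
    )


# Illustrative data only.
workbook = {"inventory": [
    {"part": "P-100", "location": "CELL-4", "qty": 35},
    {"part": "P-100", "location": "CAGE-1", "qty": 120},
]}
print(on_hand(workbook, "P-100", {"CAGE-1"}))  # 120
print(on_hand(workbook, "P-200", {"CAGE-1"}))  # 0
print(on_hand({}, "P-100", {"CAGE-1"}))        # None
```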

### `checked: false` is not `qty: 0`

The most dangerous entry in a containment plan is a location nobody has walked
yet, and it must not read as clear.

- `qty: 0, checked: true` — somebody looked, there are none there.
- `qty: 0, checked: false` — nobody has looked. **Not clear. Not contained.**

`installed_at_customer` is very often the second kind, because our records
genuinely cannot answer it. Write it that way rather than leaving it out.
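
In code terms, `checked` has to be tested before `qty` means anything. A minimal
sketch using those two fields; the `status` helper and its labels are
hypothetical.

```python
def status(entry):
    """Classify a containment entry. The labels are illustrative."""
    if not entry["checked"]:
        return "not checked"  # qty says nothing until somebody has looked
    return "clear" if entry["qty"] == 0 else "parts found"


print(status({"qty": 0, "checked": True}))   # clear
print(status({"qty": 0, "checked": False}))  # not checked
print(status({"qty": 12, "checked": True}))  # parts found
```

A test on `qty == 0` alone would report the first two entries identically.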

### Every entry cites where the quantity came from

The source is a row on the `inventory` tab, a shipment record, or a row in
`production_output`. Per rule 6 in `../../../shared/contracts/README.md`, a
derived number carries its provenance, because someone will need to go stand in
front of that quantity.
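
One way to keep the number and its sources together is to build both from the
same rows. `source_ref` is the contract's required string field for this; the
row `id` and `derive_qty` are hypothetical.

```python
def derive_qty(source, rows):
    """Sum rows and record which rows the total came from."""
    return {
        "qty": sum(row["qty"] for row in rows),
        # source_ref is a single string in the contract.
        "source_ref": ", ".join(f"{source}:r{row['id']}" for row in rows),
    }


# Illustrative data only.
rows = [{"id": 14, "qty": 35}, {"id": 15, "qty": 10}]
print(derive_qty("inventory", rows))
# {'qty': 45, 'source_ref': 'inventory:r14, inventory:r15'}
```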

### Owners are left blank

`owner` is a required field whose value is left null. Containment actions are
assigned by a person who knows who is on shift; the skill does not guess at names.
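
"Required but null" means the key is present and empty, which is not the same as
leaving it out. A minimal sketch; `location` and `owner` are fields of the NCR
contract, and `owner_left_blank` is hypothetical.

```python
def owner_left_blank(entry):
    """True only when the owner key exists and holds no value."""
    return "owner" in entry and entry["owner"] is None


# Partial containment entry; None stands for null.
entry = {"location": "wip_at_machine", "owner": None}
print(owner_left_blank(entry))                           # True
print(owner_left_blank({"location": "wip_at_machine"}))  # False
```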

---

## Multiple customers

Write separate containment entries and a separate notification for each
customer. Never merge them: the contractual clocks differ, the contacts differ,
and one customer must not appear in another's notification.
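
Splitting the shipment records by customer first keeps each notification limited
to that customer's own data. A sketch under assumed ERP fields: `customer`, `id`,
`qty`, `delivered`, the `per_customer` helper, and the sample records are
hypothetical.

```python
from collections import defaultdict


def per_customer(shipments):
    """Tally delivered and undelivered quantity separately for each customer."""
    result = defaultdict(lambda: {"at_customer": 0, "in_transit": 0, "shipments": []})
    for s in shipments:  # field names are assumptions about the ERP export
        bucket = result[s["customer"]]
        location = "at_customer" if s["delivered"] else "in_transit"
        bucket[location] += s["qty"]
        bucket["shipments"].append(s["id"])
    return dict(result)


# Illustrative data only.
shipments = [
    {"id": "SH-1", "customer": "X", "qty": 40, "delivered": True},
    {"id": "SH-2", "customer": "Y", "qty": 25, "delivered": True},
    {"id": "SH-3", "customer": "X", "qty": 15, "delivered": False},
]
print(per_customer(shipments)["X"])
# {'at_customer': 40, 'in_transit': 15, 'shipments': ['SH-1', 'SH-3']}
```

Each notification is then drafted from one customer's bucket alone.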
