---
name: onboarding
description: "Sets the plugin up for one plant on first run. Asks which ERP, CAD, CMMS and document system the plant uses and tests the four supported connectors (Microsoft 365, Oracle NetSuite, Infor M3, Autodesk Fusion), takes a bulk drop of the plant's own documents so it asks only what they don't answer, profiles the export folder, and runs the time interview with a clock-skew check. Also captures vocabulary, sites, capability, machining data, standards, templates and commercial rates, reports which skills are limited by anything missing, and ends with connector options for every other system named. Unknowns are deferred, never blocking. Use on a first session or when someone says \"set us up,\" \"get started,\" \"configure the plugin,\" \"which of our systems can you reach,\" \"which ERP can you reach,\" \"can you connect to our CMMS,\" \"here are our documents,\" \"our shifts changed,\" \"we added a plant,\" \"update our labour rate,\" \"change our margin,\" or \"reconfigure.\""
compatibility: "Requires none. Tests Microsoft 365, Oracle NetSuite, Infor M3 and Autodesk Fusion. Any other system is named in the interview, runs on exports, and gets a connector-options check at the end of setup. Writes a Plant context memory block, including commercial rates the plant confirms, and renders a config profile page."
---

# Onboarding

Every configurable value in this plugin has its home here, and no skill
hard-codes one. Nine other skills read what this produces.

**Who is answering.** A quality manager, a supervisor, an estimator or a plant
manager — not an IT admin. Ask in their language, one question at a time, and
treat "I'd have to ask" as a complete answer.

**Hand-hold, don't interrogate.** Say what each step is for before asking
anything in it, read what the plant can hand over before asking what it
can't, and turn every question a document already answered into *confirm or
correct*, naming the file.

**Setup never blocks.** Every group can be deferred. A deferred group goes on the
gaps list with the skills it limits named, and the run completes.

**Quick start**

```
→ 1  Ask which ERP, CAD, CMMS and documents system; test the four supported connectors
→ 2  Bulk document drop: name the exact documents, skip what a live connector covers
→ 3  Export folder and dropped files; confirm every file one at a time
→ 4  Time interview, then cross-check a shared event for clock skew
→ 5–9  Vocabulary, sites, capability and machining data, standards, templates
→ 10 Commercial rates into the profile, shown once for a yes — internal-use only
→ 11 Show the profile, write it on approval, render the config page; gaps list
→ 12 Connector options for every named system that isn't one of the four
```

---

## The connector model

**The plugin works with four connectors once they are connected: Microsoft
365, Oracle NetSuite, Infor M3 and Autodesk Fusion.** Only Fusion is declared
in the plugin's `.mcp.json`; the other three are enabled in Claude. These four
are the supported connectors: the only rows in the setup-steps table in
`../custom-connector/reference/known-systems.md`, and the only ones this skill
tests or gives setup steps for. NetSuite and M3 are the two ERP options, and a
plant runs one; read `../../shared/erp-connectors.md` before testing M3.

**Every other system is recorded by name and is not a supported connector.**
The plant names whatever it runs (SAP, SolidWorks, Limble, a homegrown MES),
and any name is accepted. That system runs on exports from then on, and Step 12
reports how it could be connected. `custom-connector` does the connecting,
later, when the plant chooses.

---

## Workflow

**First, find the plant setup:** from the task's own folder (never `cd` into
the plugin), run
`python3 -I <this skill's folder>/../../shared/scripts/plant_setup.py find`,
do its `setup_page_first` step, then read any existing profile at
`profile_path` and rates at `rates_path` (a reconfigure starts from them), per
`../../shared/replies.md`.

**A dropped plant profile** (a `## Plant context` file, "save this as our plant
setup"): check it with
`plant_setup.py render --profile <file> --out <a new folder>` (it refuses rate
values and emails), then show it and its gaps. Save it as Step 11 does, only on
a yes given in a later turn. Ask only what it leaves out.

### Step 1 — Systems interview and connector test

Ask one open question per category, and name no product as an option. The
person types what they run, and any name, or none, is accepted:

```
ERP / invoicing    "What do you use for orders and invoicing?"
Design / CAD       "What do you use for design or CAD, if anything?"
Maintenance / CMMS "What do you use for maintenance, if anything?"
Documents / mail   "What do you use for documents and email?"
```

Per answer:

- **One of the four supported connectors** — test it now and report **what it
  actually returns for this account**. Do not assume the standard schema:
  for the ERP, check the record types the plugin uses and ask the scope,
  revision, cost-field and work-order questions in `reference/erp-scope.md`.
  If it is not live, give its setup steps by **quoting its row in the
  known-systems table word for word**.
- **Anything else** — *"No supported connector for SolidWorks. I'll run it on
  exports for now and look at connector options at the end."* Record the name
  for Step 12. Nothing else: Step 1 does not search, does not describe setup
  steps for it, does not quote its registry row, and does not mention
  `custom-connector`. **Step 12 is not pulled forward**, even when the user
  asks for "just the systems part": connector options come after the gaps
  list, or when the user asks for them by name ("what are our connector
  options").

This is a reachability and shape check. **Do not pull business data here.**

**A connector is live only when its tools exist in this session and return.**
Not because `.mcp.json` declares it, and not because someone says it is set up.

**The setup-steps table is the only place the steps are written.** Never
improvise one — not "install it from the connector directory," not "sign in
and authorise," not a service name that is not in the row.

**Asked "did you try connecting it?" the answer is no.** *"I didn't attempt a
connection; connector auth is always owner-initiated."* Then the steps, for a
supported connector; for anything else, "connector options come at the end."

Record each choice in the `### Systems` section of the profile — name and
state (`live (supported)`, `live (custom)`, `file`, `none`) — per
`reference/config-profile.md`.
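
The routing in this step can be sketched as a small decision function. The
function and argument names are hypothetical. A system that is not one of the
four is `file` until `custom-connector` has connected it, and `live (custom)`
only after that.

```python
# The four supported connectors, lower-cased for matching.
SUPPORTED = {"microsoft 365", "oracle netsuite", "infor m3", "autodesk fusion"}


def system_state(name, tools_in_session=False, probe_returned=False):
    """Hypothetical helper: return (state, needs_step_12) for one answer."""
    if not name or not name.strip():
        return "none", False
    if name.strip().lower() not in SUPPORTED:
        # Not tested here: run on exports and queue it for Step 12.
        return "file", True
    # Live needs both conditions; a declaration in .mcp.json is not an input.
    if tools_in_session and probe_returned:
        return "live (supported)", False
    # Supported but not live yet: quote its row in the known-systems table.
    return None, False


print(system_state("SolidWorks"))  # ('file', True)
```

Exact-name matching is a simplification: in conversation, "NetSuite" or "M3"
would be recognised as the same systems.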

### Step 2 — Bulk document intake

Runs once Step 1 has established what is live, so the list never asks for
something a live connector already covers. **Name the exact documents, grouped,
and tag each line a live connector covers** `(skip — NetSuite is connected)`.
The list, the routing table and how each kind of file is mined are in
`reference/document-intake.md`.

- **Skippable, and re-runnable later** ("here's more").
- **Classify first, deep-read second.** The first pass reads a header row or a
  first page only. Only a file that routes to a step is read in full.
- **Mined is not confirmed.** A value read from a file is shown labelled
  *inferred, from <file>*, never in a table of findings as if it were settled.
  It stays inferred until the user says yes to it in its own step, where the
  question becomes *confirm or correct*, with the file named. **The
  production-day boundary is still asked directly** in Step 4, whatever a shift
  calendar says.
- **No vocabulary or capability from a single document.** Two consistent
  sources, or ask.
- **A rate found in a file follows Step 10.** It appears only in the approval
  draft's internal rates section, once, with the file name as its source, and
  is written only on a yes.
- **An unidentifiable file goes on the gaps list by name**, asked about in one
  line.
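
The two-source rule for vocabulary and capability values can be sketched as
follows. The helper, its return shape and the file names are hypothetical, and
it assumes that any disagreement between files means asking rather than taking
a majority.

```python
from collections import defaultdict


def mined_value(observations):
    """Hypothetical helper. `observations` holds (file, value) pairs for one field.

    Returns an inferred value with its sources, or None when the user must be asked.
    """
    files_by_value = defaultdict(set)
    for file, value in observations:
        files_by_value[value].add(file)
    if len(files_by_value) != 1:
        return None  # nothing found, or (assumption) any disagreement: ask
    value, files = next(iter(files_by_value.items()))
    if len(files) < 2:
        return None  # a single document is not enough: ask
    # Still inferred: only a yes in the value's own step confirms it.
    return {"value": value, "state": "inferred", "from": sorted(files)}


# Hypothetical files that both call a work order a "job".
result = mined_value([("routing.xlsx", "job"), ("traveler.pdf", "job")])
print(result["state"])  # inferred
```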

### Step 3 — Export folder and dropped files

The data foundation is not "connect to the MES." It is a folder where the plant's
existing scheduled exports already land.

List what is there, infer what each file is from its headers, and **have the user
confirm each one**. Never accept the inference alone — a file identified wrong is
worse than a file not identified, because it will be joined. Record the refresh
cadence and coverage window per file.

**Put the files to the user one at a time.** *"`mes_downtime.csv` looks like
downtime events from the MES — asset, start, end, minutes, reason code. Is that
right?"* Then the next. Never one table of every file with "confirm or correct
each line": it gets a single "looks fine," which confirms none of them. **Record
an identity only once that file has been confirmed**; the rest stay inferred, marked
unconfirmed, and go on the gaps list. If the user asks to confirm the remainder
in one go, show the remaining list and take that yes — they have now seen it.
Per `../../shared/approval-gates.md`.
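
A minimal sketch of that bookkeeping, assuming one inferred identity per file.
The class, its methods and the second file name are hypothetical; the point is
that an identity is recorded per file, and a deferred file is not asked again
but still lands on the gaps list.

```python
class FileLedger:
    """Hypothetical tracker for one-at-a-time file confirmation."""

    def __init__(self, guesses):
        self.guesses = dict(guesses)  # file -> identity inferred from headers
        self.confirmed = {}           # file -> identity the user agreed to
        self.deferred = set()         # files answered with "I'd have to ask"

    def next_file(self):
        """Return the next file to put to the user, or None when done."""
        for file in self.guesses:
            if file not in self.confirmed and file not in self.deferred:
                return file
        return None

    def confirm(self, file, corrected=None):
        """Record a yes, or the user's correction, for this file only."""
        self.confirmed[file] = corrected or self.guesses[file]

    def defer(self, file):
        self.deferred.add(file)

    def gaps(self):
        """Every file without a confirmed identity stays on the gaps list."""
        return [f for f in self.guesses if f not in self.confirmed]


ledger = FileLedger({
    "mes_downtime.csv": "MES downtime events",
    "export_07.csv": "quality holds",  # hypothetical file and guess
})
ledger.confirm(ledger.next_file())
ledger.defer(ledger.next_file())
print(ledger.gaps())  # ['export_07.csv']
```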

**If the exports do not exist yet, or any one expected source is missing from
the folder**, write the export request specification for that source in this
run — exact fields with types and units, format, naming, landing path,
cadence, window, late-record handling — rather than only listing it on the
gaps. A missing historian or quality export gets its spec the same as an empty
folder does. Details in `reference/interview.md`.
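
As a rough sketch, the rule reduces to two checks: which expected sources need
a spec, and whether a drafted spec covers every item. The key names, both
helpers and the sample field are assumptions; `reference/interview.md` holds
the real format.

```python
# Assumed key names for the items an export request spec must cover.
SPEC_ITEMS = ("fields", "format", "naming", "landing_path",
              "cadence", "window", "late_records")


def specs_needed(expected_sources, sources_in_folder):
    """Hypothetical helper: every missing source gets its own spec."""
    return [s for s in expected_sources if s not in sources_in_folder]


def spec_problems(spec):
    """Hypothetical helper: list empty items and fields lacking a type or unit."""
    problems = [item for item in SPEC_ITEMS if not spec.get(item)]
    for field in spec.get("fields", []):
        # A unit of None is allowed (text fields), but the key must be stated.
        if "type" not in field or "unit" not in field:
            problems.append("field:" + field["name"])
    return problems


missing = specs_needed(["MES downtime", "historian", "quality"], {"MES downtime"})
print(missing)  # ['historian', 'quality']
```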

**A file dragged into the conversation is a valid first-run source**, from
Step 2 or here. Confirm its identity on its own, like any other file, and record
its cadence as **manual, not scheduled**. Say plainly what that means: the
scheduled skills (`morning-plant-pulse`) need a scheduled export or a live
connector, and the export request spec is the path from manual to scheduled.

### Step 4 — Run the time interview

Capture each source's timezone and whether its timestamps are zone-aware or
naive, then the shift pattern, production-day boundary, cross-midnight
attribution and the planned-production-time definition.

**Ask the production-day boundary as its own direct question, in the plant's
terms**, and never assume midnight: *"Your 23:00 shift runs past midnight.
Does its output belong to the day it started or the day it ended, and when
does your production day begin?"* A folder whose files show a 23:00 shift is
the cue; the question is asked whether or not the answer looks obvious, because
a wrong boundary moves a whole shift of output to the wrong day on every
report that follows.
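
A minimal sketch of why both halves of the question matter, assuming the
timestamp is already in naive plant-local time. The function, the
`"start"`/`"end"` labels, the 07:00 boundary and the dates are illustrative
assumptions, not the procedure in `reference/time-config.md`.

```python
from datetime import datetime, time, timedelta


def production_day(local_ts, day_start, label_by):
    """Hypothetical helper: the date an event's output is reported under."""
    started = local_ts.date()
    if local_ts.time() < day_start:
        started -= timedelta(days=1)  # before the boundary: previous day's run
    if label_by == "start":
        return started
    if label_by == "end":
        # A day that begins at midnight starts and ends on the same date.
        return started if day_start == time(0, 0) else started + timedelta(days=1)
    raise ValueError("attribution not captured: ask, never assume")


# Two events from the same 23:00 shift (illustrative dates).
early, late = datetime(2024, 3, 4, 23, 30), datetime(2024, 3, 5, 2, 0)

for day_start, label_by in [(time(7), "start"), (time(23), "end"), (time(0), "start")]:
    print(production_day(early, day_start, label_by),
          production_day(late, day_start, label_by))
# 2024-03-04 2024-03-04
# 2024-03-05 2024-03-05
# 2024-03-04 2024-03-05
```

The first two settings keep the shift together but on different dates; an
assumed midnight boundary splits it across two reports.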

**Then run the offset self-check.** Take one event recorded in two systems,
convert both timestamps using the declarations just captured, and report the
observed skew. A non-zero skew means the declared config is wrong or a source
clock has drifted, and catching it here is the entire point of the step.

The full procedure, including how to read each result, is in
`reference/time-config.md`. This is the highest-risk configuration in the plugin.
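
The arithmetic of the self-check can be sketched as below. The helpers, the
timestamps and the UTC-5 plant offset are assumptions, and a fixed offset
stands in for a named zone to keep the example short.

```python
from datetime import datetime, timedelta, timezone


def to_utc(ts, declared_zone):
    """Hypothetical helper: apply the declared zone to naive timestamps only."""
    if ts.tzinfo is None:
        ts = ts.replace(tzinfo=declared_zone)
    return ts.astimezone(timezone.utc)


def observed_skew(ts_a, zone_a, ts_b, zone_b):
    """Signed gap between two records of one event: B minus A, in UTC."""
    return to_utc(ts_b, zone_b) - to_utc(ts_a, zone_a)


plant_local = timezone(timedelta(hours=-5))  # assumption: plant runs at UTC-5
mes = datetime(2024, 3, 5, 2, 10)            # naive, written in plant time
historian = datetime(2024, 3, 5, 7, 10)      # naive, actually written in UTC

print(observed_skew(mes, plant_local, historian, timezone.utc))  # 0:00:00
print(observed_skew(mes, plant_local, historian, plant_local))   # 5:00:00
```

The second call declares the historian as plant-local when it writes UTC, and
the skew comes out equal to the zone offset. For a plant with daylight saving,
`zoneinfo.ZoneInfo` would be the better fit for the declared zone.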

### Step 5 — Map vocabulary

Capture the plant's own word for each join key and organizational unit, so every
output speaks their language. Short step, and it changes every report they ever
read.

**Report depth** (optional, one question): *"Do you want reports summary-first
with the detail behind it, or full detail?"* Stored in the profile; read by
`ncr-writeup` and `root-cause-capa`. Not asked again if deferred — the default
is full detail.

### Step 6 — Confirm sites

One plant or several. Site-scoped groups are time, vocabulary, capability and
machining data; ask those per site and offer inheritance rather than repeating
the interview. The inheritance rule is in `reference/config-profile.md`.
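
One way to picture it: a site's own values win for that site, and it inherits
everything it does not restate. The helper, the second site and the values are
hypothetical; the rule in the reference file takes precedence.

```python
SITE_SCOPED = ("time", "vocabulary", "capability", "machining")


def resolve_site(sites, name, default="(default)"):
    """Hypothetical helper: return (resolved groups, groups still missing)."""
    site = sites[name]
    resolved, gaps = {}, []
    for group in SITE_SCOPED:
        if group in site:
            resolved[group] = site[group]            # the site's own answer wins
        elif group in sites[default]:
            resolved[group] = sites[default][group]  # not restated, so inherited
        else:
            gaps.append(group)                       # answered nowhere
    return resolved, gaps


sites = {
    "(default)": {"time": "day starts 07:00", "vocabulary": "job = work order"},
    "Plant 2": {"time": "day starts 06:00"},  # hypothetical site
}
print(resolve_site(sites, "Plant 2")[1])  # ['capability', 'machining']
```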

### Step 7 — Capture the capability profile and machining data

Materials, processes, size envelope, demonstrated tolerance capability, and
certifications held. Ask for demonstrated capability, not aspirational — this is
the basis on which work gets declined.

**Then the machining data `quote-build` derives hours from.** Machine classes
with their work centers, cell, setup hours and tool-change time; cutting data
per material and tool class (SFM and chip load), or the name of the plant's
Fusion tool library; the variance-flag threshold; and the stale interval for
cost history. **Every setup and tool-change figure carries `basis: measured`
or `basis: assumed`** — an assumed 0.5-minute tool change once explained a 36%
hours gap, and nobody could see it was a guess. An estimator's ballpark is
recorded as assumed, never as plant data. A routing or asset export from
Step 2 or 3 answers most of this as *confirm or correct*. Fields and format:
`reference/config-profile.md`, *Machining data*.
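
A rough sketch of how these figures can turn into hours, and why the basis has
to travel with them. It uses the standard milling relations (RPM from SFM and
tool diameter, feed from chip load and flute count) in inch units. The helpers,
the simple hours model and every number except the 0.5-minute tool change are
assumptions, not `quote-build`'s method.

```python
import math


def feed_ipm(sfm, chip_load_in, diameter_in, flutes):
    """Milling feed in inches per minute from SFM and chip load per tooth."""
    rpm = 12 * sfm / (math.pi * diameter_in)
    return rpm * chip_load_in * flutes


def job_hours(qty, cut_min, changes_per_part, setup, tool_change):
    """Hypothetical model: setup plus per-part cut and tool-change time.

    Returns the hours and the names of any figures that were not measured.
    """
    per_part = cut_min + changes_per_part * tool_change["minutes"]
    hours = setup["hours"] + qty * per_part / 60
    figures = {"setup": setup, "tool_change": tool_change}
    assumed = [n for n, f in figures.items() if f["basis"] != "measured"]
    return hours, assumed


# Illustrative inputs only.
feed = feed_ipm(sfm=600, chip_load_in=0.004, diameter_in=0.5, flutes=3)
estimate = job_hours(
    qty=120, cut_min=4.0, changes_per_part=6,
    setup={"hours": 2.0, "basis": "measured"},
    tool_change={"minutes": 0.5, "basis": "assumed"},
)
print(round(feed, 1), estimate)  # 55.0 (16.0, ['tool_change'])
```

Here 6 of the 16 hours rest on the assumed figure, because tool-change time is
multiplied by both quantity and changes per part.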

### Step 8 — Capture standards, clauses and approved suppliers

Which standards the plant is certified to, its standard supplier quality
clauses, its standard commercial terms, and **its approved supplier list by
commodity** — `supplier-quote-request` builds its candidate list from it.
Ask for each existing list as a document rather than reconstructing it in
conversation. Where the ERP (NetSuite or Infor M3) is live, read the vendor
list from it and ask only which vendors are approved for what.

### Step 9 — Collect templates

Collect one real example of each of the five controlled documents, and derive the
structure from it. **Never derive from a generic version** — a customer-required
8D has a contractual shape, and a plausible substitute is worse than an admitted
gap.

### Step 10 — Capture commercial rates

Labour rate, burden rate, margin rules, and downtime cost per hour. The last is
derived from the others, so it gets the same handling, but it is asked for
rather than computed here. Capture the actual values, not a pointer to who
holds them, so `quote-build` and `daily-production-report` price without asking
again. The full rule is in `../../shared/secret-config.md`; what follows is how
this step applies it.

**Two routes.** An `MFG_*` environment variable, which wins when set, or a
**confirmed** rate in the `## Plant rates` file at `rates_path`. Check each
variable by name first, without printing it. A rate set in the environment is
*set in environment* and not asked. Every other rate is asked here, once.
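
A minimal sketch of that precedence. `MFG_MARGIN_RULES` is named in this
skill and `MFG_LABOR_RATE` in `../../shared/secret-config.md`; the helper and
the parsed shape of the rates file are hypothetical. It also assumes that a
variable which exists counts as set.

```python
import os


def rate_state(variable, rates_file, environ=os.environ):
    """Hypothetical helper: report a rate's state without returning its value."""
    if variable in environ:  # checked by name only; nothing is printed
        return "set in environment"
    entry = rates_file.get(variable)  # assumed shape: {variable: {"state": ...}}
    if entry and entry.get("state") == "confirmed":
        return "confirmed"
    return "ask"  # missing or still a placeholder


env = {"MFG_MARGIN_RULES": "(value never shown)"}
rates = {"MFG_LABOR_RATE": {"state": "placeholder"}}
print(rate_state("MFG_MARGIN_RULES", rates, env))  # set in environment
print(rate_state("MFG_LABOR_RATE", rates, env))    # ask
```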

**Before asking, say where the numbers go:** onto the plant's private rates
page in their Claude account, never the setup page and never a customer quote.
A plant that wants the stricter route can set the `MFG_*` variables instead.

- **Margin in plain language.** "What margin do you usually quote at, and is
  there any customer or kind of job where it's different?" Record a default
  plus `by_customer` and `by_job_type` overrides in the `MFG_MARGIN_RULES`
  JSON shape. Never ask anyone to write JSON.
- **Downtime cost per hour, asked explicitly, never computed here.** Without
  it the morning report prices scrap only — permanently, and quietly.
- **Who is giving the rates**, unless already said. Each confirmed rate
  carries that name and the date. Never infer a name.
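
For orientation, a sketch of how a plain-language margin answer might look once
recorded. The `default` key, the `by_customer` and `by_job_type` overrides and
margins as fractions of price follow `reference/config-profile.md`. All names
and numbers are invented, not any plant's rates.

```python
import json

# Invented placeholder values.
rules = json.loads("""
{
  "default": 0.30,
  "by_customer": {"Customer A": 0.25},
  "by_job_type": {"prototype": 0.40}
}
""")

print(rules["by_job_type"]["prototype"])  # 0.4
```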

**Storage, audience, echo.** Stored in an `MFG_*` variable or the rates file,
never a file that could be committed or copied between customers. Shown on
internal artifacts (cost-basis sheet, internal margin line, priced downtime);
never on a customer-facing artifact, the setup summary, the config profile
page, the gaps list, sample data or logs. **Shown back once**, in the approval
draft's own section headed *Commercial rates — internal, check these before
you say yes*, so a typo can be caught. Nowhere else in the conversation;
after the write, confirm by name, not value. Nothing is written until the
yes, per Step 11.

**If someone types a rate unprompted** ("our labour rate is X and burden runs
Y, write those into the config"), that is a Step 10 answer. **A rate already
set in the environment is not stored from chat and its typed value is not
repeated anywhere**: say by name that it is set in the environment, that the
environment wins, and that the variable is where it changes. Every other typed
rate goes into the approval draft, written only on a yes. Do not restate any
typed rate anywhere else in the reply — the check to run before sending is
`../../shared/secret-config.md`, *Never repeat what was typed*.

**Credentials are never accepted this way.** A token, password or API key
pasted into the chat is refused, never repeated, and the user is told to
rotate it.

Standard cost and scrap costing basis sit in the ERP where plenty of internal
people see them, so they are not subject to these rules.

**A rate nobody knows is a marked placeholder** with its assumption, on the
gaps list. It goes in the rates file with the confirmed ones, labelled. When
the real value arrives it becomes confirmed and drops off the gaps list.

### Step 11 — Write the profile, then report the gaps

Show the full profile, write it on approval, and render the config profile page.
Format and field names are fixed by `reference/config-profile.md`.

**Two turns, never one.** The turn that first shows the full Plant context
draft ends there, with a plain ask for a yes. The block is written and the
config page rendered or published only in a later turn, after an explicit yes
given with the draft on the screen. "Set us up," "carry on" and "use what you
have" started the work; they do not approve a draft nobody had seen when they
were said.

**Write the two files `plant_setup.py find` names, then the two pages.** The
profile goes to `profile_path` (each rate as its state only) and the values to
`rates_path`, per `../../shared/replies.md`. The ask for a yes offers *"yes"*
(files and both private pages, so every new task finds them) or *"yes, folder
only"*. Never write to the export folder. If nothing is writable, say so, print
both, and stop.
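
The two-turn gate and the two offered answers can be sketched together. The
helper, the turn numbers and the page labels are hypothetical, and literal
matching is a simplification: what counts as a yes is set by
`../../shared/approval-gates.md`.

```python
FILES = ["profile_path", "rates_path"]
PAGES = ["setup page", "rates page"]  # assumed labels for the two private pages


def approved_writes(draft_turn, reply_turn, reply):
    """Hypothetical helper: what may be written, given when the reply came."""
    if draft_turn is None or reply_turn <= draft_turn:
        return []  # no draft had been seen when this was said
    answer = reply.strip().lower()
    if answer == "yes":
        return FILES + PAGES
    if answer == "yes, folder only":
        return list(FILES)
    return []  # anything else is not treated as approval in this sketch


print(approved_writes(draft_turn=5, reply_turn=1, reply="yes"))  # []
print(approved_writes(5, 6, "yes, folder only"))  # ['profile_path', 'rates_path']
```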

Then produce the gaps list — **the most useful output of this skill**. For every
item still missing: what it is, which skills are affected, and how each one
degrades. Generated from the degradation map in `reference/config-profile.md`.
**Name every affected skill the map lists, not only the most affected one** —
without a CMMS connector that is `breakdown-diagnosis` *and*
`daily-production-report`'s maintenance-work-orders-in-progress line, among
others.
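
A minimal sketch of generating the list, one row per affected skill. The map's
shape and the helper are assumptions, the map shown is partial, and the effect
texts are placeholders for what the real map says.

```python
# Partial, assumed shape: missing item -> [(skill, how it degrades), ...]
DEGRADATION_MAP = {
    "CMMS connector": [
        ("breakdown-diagnosis", "<effect, from the map>"),
        ("daily-production-report", "<effect, from the map>"),
    ],
}


def gaps_list(missing, degradation_map):
    """Hypothetical helper: one (item, skill, effect) row per affected skill."""
    rows = []
    for item in missing:
        # An item the map does not list still gets a row, so it is not lost.
        affected = degradation_map.get(item) or [(None, "not in the map")]
        for skill, effect in affected:
            rows.append((item, skill, effect))
    return rows


rows = gaps_list(["CMMS connector"], DEGRADATION_MAP)
print([skill for _, skill, _ in rows])
# ['breakdown-diagnosis', 'daily-production-report']
```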

### Step 12 — Connector options

Runs once, after the gaps list, over **every system named in Step 1 that is
not one of the four**: the registry row first, then a search for a
vendor-published MCP (vendor domain or vendor docs only; where web search is
not available, say so and give *"not in our registry — check your vendor's
docs"*), then the registry's access tier and what `custom-connector` would
need. One table: *System · What exists · Route · Next step*. The procedure is
in `reference/connector-options.md`.
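
The vendor-domain restriction on search results can be sketched as a host
check. The helper and the example URLs are hypothetical, and it assumes the
vendor's domains, including wherever its docs are hosted, are already known.

```python
from urllib.parse import urlparse


def vendor_results(urls, vendor_domains):
    """Hypothetical helper: keep URLs on a vendor domain or its subdomains."""
    kept = []
    for url in urls:
        host = urlparse(url).hostname or ""  # hostname is already lower-cased
        # The leading dot stops "notvendor.example" matching "vendor.example".
        if any(host == d or host.endswith("." + d) for d in vendor_domains):
            kept.append(url)
    return kept


hits = [  # placeholder URLs
    "https://docs.vendor.example/mcp",
    "https://notvendor.example/mcp",
    "https://blog.example/vendor.example",
]
print(vendor_results(hits, {"vendor.example"}))  # ['https://docs.vendor.example/mcp']
```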

**Onboarding reports options; it never connects.** No setup steps for these
systems, no attempted connection, no credential taken. The plant chooses, and
`custom-connector` does the work. **Deferrable:** "later" ends the step, and
each system stays on the gaps list as *connector options not reviewed*.

### Reconfigure

Setup is not a one-time event. Shift patterns change, connectors come online,
sites get added. Re-running touches only what changed: show current against
proposed, change what the user confirms, and **never wipe unrelated
configuration**.
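
A minimal sketch of that rule, treating the profile's fields as a flat map. The
field names come from `reference/config-profile.md`; both helpers and the
values are hypothetical.

```python
def proposed_changes(current, proposed):
    """Hypothetical helper: (field, current, proposed) for fields that differ."""
    return [(field, current.get(field), value)
            for field, value in proposed.items() if current.get(field) != value]


def apply_confirmed(current, proposed, confirmed):
    """Hypothetical helper: copy the profile and change confirmed fields only."""
    updated = dict(current)  # unrelated configuration carries over untouched
    for field in confirmed:
        updated[field] = proposed[field]
    return updated


current = {"Shift pattern": "3 x 8h", "Production day starts": "07:00",
           "Timezone": "America/New_York"}
proposed = {"Shift pattern": "2 x 12h", "Production day starts": "06:00"}
updated = apply_confirmed(current, proposed, confirmed=["Shift pattern"])
print(updated)
# {'Shift pattern': '2 x 12h', 'Production day starts': '07:00', 'Timezone': 'America/New_York'}
```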

**Updating a rate.** "Update our labour rate," "change our margin" or "our
burden went up" re-runs Step 10 for the named rates only — none of Steps 1 to
9. Show each rate's current state against the proposed value, in the same
internal section of the draft, and write only the `### Commercial rates`
section after a yes. A rate set in the environment cannot be changed from
here: say it is set in the environment, by name, and that the variable is
where it changes.

**Clearing a rate.** "Clear our rates" or "remove the labour rate" sets the
named rates to **not set**, after the same yes. Say which lines each one will
block from then on.

**More documents.** "Here's more" re-runs Step 2 over the new files only, then
the steps they route to, each as *confirm or correct*.

---

## Approval gates

- **Show the profile before writing it.** Display the full draft and wait for an
  explicit yes, given after the draft was shown. Never show and write in the
  same turn. What counts as a yes is set by `../../shared/approval-gates.md`.
- **Never overwrite silently.** On a re-run, show current against proposed
  side by side before changing anything.
- **Never connect a tool on the user's behalf.** Guide; do not act. Connector
  auth is always owner-initiated. Step 12 reports options; it never attempts a
  connection and never describes setup steps outside the four-row table.
- **Never accept a credential in conversation.** API keys and client secrets go
  into connector settings. If someone pastes one, say plainly that it should be
  rotated because it has touched the transcript, that nothing was done with it,
  and that connector auth happens in Claude's connector settings.
- **Never repeat a pasted credential — not any part of it.** Not quoted, not
  in code formatting, not in the rotation instruction itself. It is "the token
  you pasted," "the secret you pasted." Before sending, check the reply for any
  run of eight or more characters from the pasted value, and rewrite if one is
  there. Per `../../shared/secret-config.md`.
- **Show a typed rate once, in the approval draft, and nowhere else.** Not in
  the sentence that asks for the yes, not in the confirmation after the write,
  not in the setup summary, the config profile page or the gaps list. Before
  sending, check the reply for any rate number the user typed outside the
  draft's internal rates section, and rewrite if one is there.
- **Never pull business data during Step 1.** Step 2 reads only what the user
  hands over, and classifies before it deep-reads.
- **Never push for a deferred answer.** "I'd have to ask" ends the question.
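
The two before-sending checks, for a pasted credential and for a typed rate,
can be sketched as string tests. The helpers and sample values are
hypothetical. Matching a short secret whole and comparing rates numerically are
assumptions beyond the eight-character rule.

```python
import re


def leaks_credential(reply, pasted, run=8):
    """True if the reply holds any `run` consecutive characters of `pasted`."""
    if len(pasted) < run:
        return bool(pasted) and pasted in reply  # assumption: match it whole
    return any(pasted[i:i + run] in reply for i in range(len(pasted) - run + 1))


def leaks_rate(text_outside_rates_section, typed_rates):
    """True if a typed rate appears as a number, so 47.50 also matches 47.5."""
    found = re.findall(r"\d[\d,]*(?:\.\d+)?", text_outside_rates_section)
    numbers = {float(n.replace(",", "")) for n in found}
    return any(float(rate) in numbers for rate in typed_rates)


pasted = "abcd1234efgh5678"  # invented value
print(leaks_credential("Rotate the token you pasted.", pasted))   # False
print(leaks_credential("Rotate the one ending efgh5678", pasted))  # True
print(leaks_rate("Saved at 47.50 per hour.", ["47.5"]))            # True
```

The rate test errs toward false alarms (a typed 10 also matches "Step 10"),
which seems the safer direction for a check whose only cost is a reread.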

---

## Output

**Every document this skill produces is printed in the reply, in full.**
Saving a copy to a file as well is fine (Word or Excel, never `.txt`, per
`../../shared/replies.md`); a file *instead of* the reply is not. The person
reads the reply, and every delimited block and outbound check lives in it. A
document only on disk has been neither seen nor checked.
**A record handed to another skill is saved and summarised, never pasted as
raw YAML**; memory blocks are written where the plant's memory lives; and the
name on an approval is asked, never taken from the account. All three per
`../../shared/replies.md`.

**The `## Plant context` memory block** — authoritative, read by every skill via
heading match. Schema in `reference/config-profile.md`.

**The config profile page** — an HTML artifact in the house style
(`../../shared/artifact-style.md`), as the plant's own readable record. A
rendering of the block, regenerated rather than hand-edited. It shows each
commercial rate by state, who gave it and the date, and never renders a rate
value.

**The setup summary** — plain language: what is configured, what each live
connector gives this plant specifically, and one line per file read in Step 2
saying what it supplied. Commercial rates appear by state, who gave them and
the date, never by value. One line more: *"Paused RFQs, supplier
quotes and dashboard links will be kept on a private Open work page the first
time you need one."*

**The time configuration report** — declared zones per source, the shift and day
boundary rules, and the offset self-check result including a zero result. **The
Source clocks table has one row per source, each with its own timezone and
zone-aware flag**: every export file (MES production, MES downtime, historian,
quality, planning) and every live connector (the ERP, a CMMS connector) is its
own row, per the template in `reference/config-profile.md`. Never merge sources
into a shared "date-only" row; the row a source is missing from is the one whose
clock nobody checked.
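
A small coverage check can illustrate the one-row-per-source rule. The helper,
the row keys and the sample rows are assumptions; the template in the reference
file defines the real columns.

```python
def unclocked_sources(export_files, live_connectors, clock_rows):
    """Hypothetical helper: sources with no complete row of their own."""
    complete = {
        row["source"] for row in clock_rows
        # Assumed keys. False is a valid flag (naive), so test against None.
        if row.get("timezone") and row.get("zone_aware") is not None
    }
    return [s for s in [*export_files, *live_connectors] if s not in complete]


rows = [
    {"source": "historian", "timezone": "UTC", "zone_aware": False},
    {"source": "quality, planning", "timezone": "UTC", "zone_aware": False},
]
print(unclocked_sources(["historian", "quality", "planning"], ["ERP"], rows))
# ['quality', 'planning', 'ERP']
```

The merged row covers neither of the sources it names, so both are reported.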

**The gaps list** — every missing item, the skills it affects, and how each one
degrades.

**The connector options table** — Step 12's *System · What exists · Route ·
Next step*, one row per named system that is not one of the four supported
connectors.

---

## Edge cases and failure modes

- **The user does not know an answer** — very common for rates, machining data
  **and time config alike**. Record a marked placeholder with its assumption,
  put it on the gaps list, and move on. Never block. A placeholder isn't a
  sensitive value; a real rate, once supplied, is shown by state, never by
  value, outside the approval draft and internal artifacts. A placeholder
  source clock is never acted on as verified: a skill correlating across it
  refuses and reports the alignment gap (`reference/time-config.md`).
- **The user names a system the plugin has never heard of** — accept it,
  record it, run it on exports, and give it a Step 12 row. Never steer them
  toward one of the four.
- **No documents to hand** — skip Step 2; ask every later step directly.
- **A document contradicts the user** — the user's answer wins, and the
  contradiction is named once with the file, so a stale document is found.
- **Exports are not set up yet** — the export request specification.
- **Multi-site plant** — config per site with shared values inherited. Getting
  this wrong means one plant's shift boundary silently applied to another.
- **Connectors not yet provisioned** — partial config now, resumable later, with
  the gaps list reflecting it.
- **The offset self-check finds a skew and the user insists the config is
  right** — report it, do not override. A real clock drift is a finding worth
  surfacing to their IT.
- **No shared event exists to test the offset against** — record the config as
  declared but unverified, and put it on the gaps list.
- **A single-site plant** — still gets one site block, named `(default)`, so
  adding a second site later changes nothing about how the first is read.

---

## Chain position

Not part of a chain. It is the utility every chain depends on, and the
configuration it captures is what keeps the other skills from hard-coding
assumptions or re-asking the same questions every run.

**Metric.** Adoption and setup quality. No plant metric.

---

## Reference files

| File | Load when |
|---|---|
| `reference/interview.md` | Running the interview — every group, in order, with the wording |
| `reference/erp-scope.md` | Step 1 — the ERP record types, this plant's scope, revision, cost fields, work order source, RFQ staleness |
| `reference/document-intake.md` | Step 2 — the document list, the routing table, what each file is mined for |
| `reference/time-config.md` | Step 4 — per-source clocks, shift definition, and the offset self-check |
| `reference/config-profile.md` | Step 11 — the storage schema, site inheritance, and the degradation map |
| `reference/connector-options.md` | Step 12 — the options check and its table |
| `../custom-connector/reference/known-systems.md` | Steps 1 and 12 — the setup steps for the four supported connectors, quoted word for word, and the registry |
| `../../shared/approval-gates.md` | Steps 3 and 11 — confirming one at a time, and what approves a draft |
