# The config profile — storage format and contract

This file is the contract. Every other skill reads the profile by heading match,
so the headings and field names below are not editable per plant.

---

## Two artifacts, one source of truth

| Artifact | Form | Who reads it |
|---|---|---|
| `## Plant context` block | Markdown file at `profile_path` (`plant_setup.py find`), kept on the private `Plant setup: <company>` page | Every skill, at run time, by heading match |
| `## Plant rates` block | Markdown file at `rates_path`, kept on the private `Plant rates: <company>` page | Skills that price, per `../../../shared/secret-config.md` |

The files are authoritative; each page carries its file byte for byte plus a
readable view, rebuilt by `plant_setup.py render`, never edited by hand
(`../../../shared/replies.md`, *The plant setup and the rates*). **The setup
file never holds a rate value** and `render` refuses one: its
`### Commercial rates` lines carry each rate's state only. The rates page's
view shows each rate's state, never the number.

---

## The block

Write this under the heading `## Plant context`, in the file at
`profile_path`. **Never write it to the export folder, a shared or synced
folder, or a file a repository commits.** Say the path it was written to. An
older profile may live in `CLAUDE.local.md` or the project's memory; a
reconfigure reads it from there and writes the new files.

```markdown
## Plant context

- **Profile version:** 2
- **Configured:** 2026-09-08
- **Company:** Example Manufacturing
- **Sites:** Fairview (default) - Brantford
- **Connectors live:** Microsoft 365, Oracle NetSuite
- **Connectors not live:** Autodesk Fusion
- **Export folder:** Shared Documents/Plant Exports
- **Export refresh:** nightly, lands by 02:00 local
- **Standards certified to:** ISO 9001:2015, AS9100D
- **Templates on file:** NCR form, 8D format
- **Templates missing:** quote layout, supplier RFQ package, trade study memo
- **Report depth:** full
- **Rates:** see Commercial rates - state per rate, values shown only on internal artifacts
- **Gaps open:** 4
```
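
A minimal sketch of what "read by heading match" can look like, to show why the
headings and field names cannot vary per plant. `read_fields` is a hypothetical
helper, not part of `plant_setup.py`, and it assumes a block's fields end at
the next heading of any level.

```python
import re

# A field line looks like: - **Name:** value
FIELD = re.compile(r"^- \*\*(.+?):\*\* (.*)$")


def read_fields(text: str, heading: str) -> dict[str, str]:
    """Hypothetical helper: the field lines directly under an exact heading."""
    fields: dict[str, str] = {}
    inside = False
    for line in text.splitlines():
        if line.startswith("#"):
            if inside:
                break  # assumption: any later heading ends the block
            inside = line.strip() == heading
            continue
        match = FIELD.match(line)
        if inside and match:
            fields[match.group(1)] = match.group(2).strip()
    return fields


PROFILE = """## Plant context

- **Profile version:** 2
- **Company:** Example Manufacturing

### Systems

- **ERP:** Oracle NetSuite - live (supported)
"""

print(read_fields(PROFILE, "## Plant context")["Company"])  # Example Manufacturing
```

Under an exact match like this one, a renamed heading returns no fields at all.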

### Systems

One line per category, from Step 1. The name is whatever the plant uses; the
state is one of `live (supported)`, `live (custom)`, `file` or `none`. Only
Microsoft 365, Oracle NetSuite, Infor M3 and Autodesk Fusion can be `live (supported)`;
anything else is `live (custom)` once `custom-connector` has connected it, and
`file` until then.

```markdown
### Systems

- **ERP:** Oracle NetSuite - live (supported)
- **CAD:** SolidWorks - file
- **CMMS:** Limble CMMS - file - connector options reviewed 2026-09-08
- **Documents:** Microsoft 365 - live (supported)
```

A skill reads the **state**, not the vendor name: "CMMS connector live" means the
CMMS line says `live (custom)`, whichever CMMS it is. "ERP live" means the ERP
line says `live (supported)`, whether it names Oracle NetSuite or Infor M3. The
line for a system whose Step 12 options were deferred says
`connector options not reviewed`.
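
One way to read the state and ignore the vendor, as a sketch. The function
names are hypothetical, and it assumes the parts of a line are separated by
` - ` as in the example block.

```python
STATES = ("live (supported)", "live (custom)", "file", "none")


def system_state(value: str) -> str:
    """Hypothetical helper: the state part of a Systems line's value."""
    # Assumption: parts are separated by " - ", and one of them is the state.
    for part in value.split(" - "):
        if part.strip() in STATES:
            return part.strip()
    raise ValueError(f"no recognized state in: {value!r}")


def erp_live(value: str) -> bool:
    # The vendor name is never compared, only the state.
    return system_state(value) == "live (supported)"


def cmms_live(value: str) -> bool:
    return system_state(value) == "live (custom)"


print(erp_live("Infor M3 - live (supported)"))  # True
print(cmms_live("Limble CMMS - file - connector options reviewed 2026-09-08"))  # False
```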

### ERP scope

From Step 1, per `erp-scope.md`: the record types checked, this plant's
subsidiary, locations and parts, where the part revision lives, which cost
field means what, where production work orders come from, which source wins
when a connector and an export overlap, and how long an RFQ may wait. Below it
sits `### Approved normalizations`, which `data-consolidate` appends to on each
yes. The format is in `erp-scope.md`, *The section*. A line not yet answered
says **not set** and is on the gaps list.

### Documents read at setup

One row per file from Step 2, so a later run can tell where a value came from.

```markdown
### Documents read at setup

| File | Identified as | Fed | Status |
|---|---|---|---|
| Fairview shifts 2026.pdf | Shift calendar | Step 4 | confirmed |
| QM-001 Quality Manual RevF.pdf | Quality manual | Steps 7, 8 | confirmed |
| scan_0412.pdf | Unidentified | - | on gaps list |
```

### Export file inventory

One row per file, identified in Step 3 and **confirmed by the user**, never
accepted from inference alone. A file dragged into the conversation rather
than landing in the folder is recorded with cadence **manual**: it works for
a run the user starts, and no scheduled skill can rely on it.

```markdown
### Export files

| File pattern | What it is | System | Cadence | Covers |
|---|---|---|---|---|
| prod-output-*.csv | Actual production output, good and scrap | MES | daily | prior day |
| downtime-*.csv | Downtime events with reason codes | MES | daily | prior day |
| inspection-*.xlsx | Inspection results against spec | QMS | weekly | prior week |
| schedule-*.xlsx | Planned quantity by part and date | Planning | daily | next 14 days |
| cmms_maintenance.csv | Maintenance work orders | CMMS (file) | manual | last 90 days |
```
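
A sketch of how a run might use this inventory, showing the `manual` rule. The
helper names and sample filenames are hypothetical, and it assumes the patterns
are case-sensitive shell-style globs and that a file matching zero or several
rows is unidentified.

```python
from fnmatch import fnmatchcase
from typing import NamedTuple, Optional


class ExportRow(NamedTuple):
    pattern: str
    system: str
    cadence: str


INVENTORY = [
    ExportRow("prod-output-*.csv", "MES", "daily"),
    ExportRow("downtime-*.csv", "MES", "daily"),
    ExportRow("cmms_maintenance.csv", "CMMS (file)", "manual"),
]


def identify(filename: str) -> Optional[ExportRow]:
    """Hypothetical helper: the single confirmed row a filename matches."""
    matches = [row for row in INVENTORY if fnmatchcase(filename, row.pattern)]
    # Assumption: zero or several matches go back to the user, not to a guess.
    return matches[0] if len(matches) == 1 else None


def usable(filename: str, scheduled: bool) -> bool:
    row = identify(filename)
    if row is None:
        return False
    # A manual file works only for a run the user starts.
    return not (scheduled and row.cadence == "manual")


print(usable("cmms_maintenance.csv", scheduled=True))   # False
print(usable("cmms_maintenance.csv", scheduled=False))  # True
```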

### Machining data

Read by `quote-build`'s hours ladder and `rfq-to-quote`'s design step when a
part has no current routing. Site-scoped. **Every setup and tool-change figure
carries its basis**, `measured` or `assumed`, and an assumed figure is named
whenever it accounts for a variance — that is what makes a 36% gap traceable
to a guessed tool-change time rather than a mystery.

```markdown
### Machining data

| Machine class | Work centers | Cell | Setup hours | Tool change min | Basis |
|---|---|---|---|---|---|
| SAW | SAW-01 | CELL-A | 0.25 | - | measured |
| VMC-3AX | HAAS-VF4-02, HAAS-UMC-01 | CELL-B | 1.25 | 0.5 | assumed |
| LATHE-2AX | DOOSAN-PUMA-07, DOOSAN-PUMA-03 | CELL-C | 1.00 | 0.2 | measured |
| DEBURR | BENCH-02 | CELL-D | 0.10 | - | measured |
| OUTSIDE-FINISH | (black oxide, outside) | - | 5 working days per lot | - | measured |

| Material | Tool class | SFM | Chip load ipt | Basis |
|---|---|---|---|---|
| 4140 | carbide end mill, roughing | 400 | 0.002 | assumed |
| 4140 | face mill | 600 | 0.004 | assumed |

- **Fusion tool library:** not used
- **Variance flag threshold:** 15% - default, not plant-set
- **Stale interval:** 365 days
```

- **Cutting data** is either the table or a named Fusion tool library. Record
  `Fusion tool library: <name>` instead of the table when that is where the
  plant keeps it. With neither on file, hours derived in Fusion run on library
  defaults, which `quote-build` treats as first-principles and labels so.
- **An estimator's ballpark is `assumed`.** It is never recorded as `measured`
  just because it was typed with confidence.
- **A deferred variance flag threshold** is recorded as *15% - default, not
  plant-set*, and every flag raised on it says so.
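
The basis and threshold rules can be sketched together. Variance is
(other − basis) ÷ basis, as `quote-build`'s hours ladder computes it, and the
sketch takes it that the caller already knows which figures drive the gap. The
function name, message wording and hours are illustrative.

```python
from typing import Optional

DEFAULT_THRESHOLD = 0.15


def variance_flag(
    estimate: float,
    reference: float,
    drivers: dict[str, str],
    threshold: Optional[float] = None,
) -> Optional[str]:
    """Hypothetical helper. `drivers` maps each figure behind the gap to its basis."""
    if threshold is None:
        threshold, label = DEFAULT_THRESHOLD, "15% - default, not plant-set"
    else:
        label = f"{threshold:.0%}"
    # Variance = (other - basis) / basis, with `reference` as the basis.
    gap = (estimate - reference) / reference
    if abs(gap) <= threshold:
        return None
    message = f"{gap:.0%} variance (threshold {label})"
    assumed = [name for name, basis in drivers.items() if basis == "assumed"]
    if assumed:
        message += "; assumed: " + ", ".join(assumed)
    return message


# Illustrative hours, not plant data.
print(variance_flag(6.8, 5.0, {"VMC-3AX tool change": "assumed", "SAW setup": "measured"}))
# 36% variance (threshold 15% - default, not plant-set); assumed: VMC-3AX tool change
```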

### Approved suppliers

From Step 8. Read by `supplier-quote-request` for its candidate list.

```markdown
### Approved suppliers

| Commodity | Approved | Notes |
|---|---|---|
| 4140 bar | VEND-3310, VEND-3402 | |
| Black oxide | VEND-5120 | single source |
```

A commodity with one approved supplier is marked single source, so the
supplier skills can flag it rather than discover it.
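
A small sketch of applying that mark when the row is written, so it follows
from the supplier count and is not typed by hand. `supplier_row` is a
hypothetical helper and assumes `single source` is the only note.

```python
def supplier_row(commodity: str, approved: list[str]) -> str:
    """Hypothetical helper: one row of the Approved suppliers table."""
    # Assumption: the Notes column carries only the single-source mark.
    note = "single source " if len(approved) == 1 else ""
    vendors = ", ".join(approved)
    return f"| {commodity} | {vendors} | {note}|"


print(supplier_row("Black oxide", ["VEND-5120"]))
# | Black oxide | VEND-5120 | single source |
```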

### Source clocks

**The highest-risk configuration in the plugin.** One row per data source, per
`time-config.md`.

```markdown
### Source clocks

| Source | Timezone | Zone-aware | Observed skew | Checked |
|---|---|---|---|---|
| NetSuite | America/New_York | yes | none | 2026-09-08 |
| CMMS (Limble, live custom) | America/New_York | yes | none | 2026-09-08 |
| MES production export | America/New_York | no, naive | +1h vs NetSuite | 2026-09-08 |
| MES downtime export | America/New_York | yes, -04:00 | none | 2026-09-08 |
| Historian export | UTC | yes, +00:00 | none | 2026-09-08 |
| Quality export | America/New_York | no, naive | not checked | — |
| Planning export | America/New_York | no, naive | not checked | — |
```

**One row per source, always.** A source not yet asked about gets its own row
with "not checked," never a shared row with other sources: two exports can
carry `-04:00` and `+00:00` in the same folder, and a merged row hides
exactly that.

A non-zero skew stays in the table. It is a finding, not something to correct
away.
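
A sketch of both points: identical wall-clock times under the two offsets are
four hours apart, and a skew is reported without shifting any timestamp.
`alignment` is a hypothetical helper, and treating a "not checked" or unlisted
source as an alignment gap is an assumption.

```python
from datetime import datetime

# The same wall-clock reading under the two offsets found in one folder.
mes_downtime = datetime.fromisoformat("2026-09-08T07:00:00-04:00")
historian = datetime.fromisoformat("2026-09-08T07:00:00+00:00")
print(mes_downtime - historian)  # 4:00:00

OBSERVED_SKEW = {
    "NetSuite": "none",
    "MES production export": "+1h vs NetSuite",
    "Quality export": "not checked",
}


def alignment(sources: list[str]) -> tuple[list[str], list[str]]:
    """Hypothetical helper: (alignment gaps, skew findings) for one run."""
    gaps: list[str] = []
    findings: list[str] = []
    for source in sources:
        # Assumption: a source with no row counts as not checked.
        skew = OBSERVED_SKEW.get(source, "not checked")
        if skew == "not checked":
            gaps.append(source)
        elif skew != "none":
            findings.append(f"{source}: {skew}")  # reported, never corrected
    return gaps, findings


print(alignment(["NetSuite", "MES production export", "Quality export"]))
```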

---

## Sites and inheritance

**One plant is still a site.** A single-site plant gets one site block named
`(default)`. This keeps the read path identical for every skill and means adding
a second site later changes nothing about how the first one is read.

Values in the top-level block are **shared**. Values in a site block are
**overrides** and win for that site only.

```markdown
### Site: Fairview (default)

- **Timezone:** America/New_York
- **Shift pattern:** three 8s - 07:00, 15:00, 23:00
- **Production day starts:** 07:00
- **Cross-midnight shift belongs to:** the day the shift started
- **Planned production time:** scheduled shift hours minus planned PM windows
- **Vocabulary:** job = production work order - cell = work center - area = department
- **Capability:** aluminium and 300-series stainless - 3-axis and 4-axis milling, turning - max envelope 600 x 400 x 300 mm - demonstrated true position 0.002 in

### Site: Brantford

- **Timezone:** America/Toronto
- **Shift pattern:** two 12s - 06:00, 18:00
- **Production day starts:** 06:00
```

Brantford inherits everything not restated. It has its own timezone, shift
pattern and day boundary, and takes Fairview's vocabulary and capability.
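
A minimal sketch of why the day boundary is site-scoped: the same local time
falls on different production days at the two sites. `production_day` is a
hypothetical helper; it assumes the timestamp is already in the site's local
time and that a shift starts at the day boundary, as in both blocks.

```python
from datetime import date, datetime, time, timedelta

DAY_STARTS = {"Fairview": time(7, 0), "Brantford": time(6, 0)}


def production_day(local: datetime, site: str) -> date:
    """Hypothetical helper. Assumes `local` is the site's wall-clock time."""
    # Before the boundary, the event is on a shift that started the day before.
    if local.time() < DAY_STARTS[site]:
        return local.date() - timedelta(days=1)
    return local.date()


event = datetime(2026, 9, 9, 6, 30)
print(production_day(event, "Fairview"))   # 2026-09-08
print(production_day(event, "Brantford"))  # 2026-09-09
```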

**Two optional lines and one optional section for the morning report's floor
view.** `- **OEE thresholds:** good at or above 75%, poor below 60% - confirmed
by <name or role>, <date>` (shared, or a site override) sets the floor view's
colours; absent, the report uses those defaults and says they are not
confirmed. `### Floor layout - <site>` is written only by
`daily-production-report`'s setup turn, after the person confirms each
machine, in the shape of `../../../shared/contracts/floor-layout.md`.
Onboarding keeps both lines as they are when it rewrites the profile.
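
The threshold rule, sketched with its boundaries made explicit. `oee_band` is
hypothetical; the band between the two thresholds is `watch`.

```python
from typing import Optional

DEFAULT_GOOD, DEFAULT_POOR = 75.0, 60.0


def oee_band(
    oee_pct: float, confirmed: Optional[tuple[float, float]] = None
) -> tuple[str, str]:
    """Hypothetical helper: (band, whether the thresholds are confirmed)."""
    good, poor = confirmed if confirmed else (DEFAULT_GOOD, DEFAULT_POOR)
    note = "confirmed" if confirmed else "not confirmed"
    if oee_pct >= good:  # good is at or above the threshold
        return "good", note
    if oee_pct < poor:  # poor is strictly below the threshold
        return "poor", note
    return "watch", note  # from the poor line up to the good line


print(oee_band(75.0))  # ('good', 'not confirmed')
print(oee_band(60.0))  # ('watch', 'not confirmed')
```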

**The failure this structure exists to prevent:** one plant's shift boundary
silently applied to another. A skill reading a site-scoped value must resolve it
through the site block first and only then fall back to shared. **When a run
spans more than one site, ask which site rather than resolving to the default.**
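
A sketch of that lookup order. The names are hypothetical.

```python
from typing import Optional

SHARED = {"Report depth": "full"}
SITES = {
    "Fairview": {"Production day starts": "07:00"},
    "Brantford": {"Production day starts": "06:00"},
}


class AskWhichSite(Exception):
    """Hypothetical signal that the user has to pick the site."""


def resolve(field: str, run_sites: list[str]) -> tuple[Optional[str], str]:
    """Hypothetical helper: (value, the scope it came from)."""
    if len(run_sites) > 1:
        raise AskWhichSite(", ".join(run_sites))
    site = run_sites[0]
    # Site block first, then shared.
    scopes = (
        (site, SITES[site]),
        ("shared", SHARED),
    )
    for scope, block in scopes:
        if field in block:
            return block[field], scope
    return None, "not set"


print(resolve("Production day starts", ["Brantford"]))  # ('06:00', 'Brantford')
```

Returning the scope with the value lets a skill say when a value was inherited,
so inheritance is never silent.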

---

## Sensitive values — stored, not just pointed to

Labor rate, burden rate, margin rules and the downtime cost per hour derived
from them are commercially sensitive, but they **are** stored. They are not
handled like a credential: a credential is used opaquely and never displayed,
but a burden rate has to be multiplied by hours and shown. `quote-build`'s
cost-basis sheet and `daily-production-report`'s priced downtime both depend
on reading the actual value, not on asking a person for it every run.

There are two routes, and the full rule is in
`../../../shared/secret-config.md`: an `MFG_*` environment variable, which
wins when set, or a **confirmed** rate in the `## Plant rates` file, written by
step 10 after the plant has seen it and said yes. Cowork users have only the
second route.

Three rules govern them, wherever they're read:

- **Storage** — an `MFG_*` variable, or the `## Plant rates` file and its
  private page. Never a file in a repo, never a file copied between customers,
  never the setup file a teammate may be shown. Step 10 says where they go
  before asking.
- **Audience** — usable and displayable in internal artifacts (cost-basis
  sheets, internal margin lines, priced downtime). Never in a
  customer-facing artifact, the readable setup summary, the config profile
  page, the gaps list, sample data, or logs.
- **Echo** — shown back once, in the step 10 approval draft, so the plant can
  catch a typo. After that, used and shown where the audience rule allows,
  and confirmed by name, not value.

Every rate carries exactly one of four states. **The rates file** holds the
values, under its own heading with the company and the date:

```markdown
## Plant rates

- **Company:** Example Manufacturing
- **Configured:** 2026-10-02

### Commercial rates

- **Labor rate:** confirmed 71.00/hr - given by Pat Doyle, 2026-10-02
- **Burden rate:** set in environment (MFG_BURDEN_RATE)
- **Margin rules:** confirmed `{"default":0.32,"by_customer":{"EXAMPLE-AEROSPACE":0.28},"by_job_type":{"prototype":0.45}}` - given by Pat Doyle, 2026-10-02
- **Downtime cost per hour:** not set - see gaps
- **Scrap costing basis:** standard cost from NetSuite (not sensitive - stored in the clear)
```

**The setup file** holds the same lines with each value removed, so a teammate
shown the setup page sees the state and nothing more:

```markdown
### Commercial rates

- **Labor rate:** confirmed - on the rates page - given by Pat Doyle, 2026-10-02
- **Burden rate:** set in environment (MFG_BURDEN_RATE)
- **Margin rules:** confirmed - on the rates page - given by Pat Doyle, 2026-10-02
- **Downtime cost per hour:** not set - see gaps
- **Scrap costing basis:** standard cost from NetSuite
```

| State | What the rates file's line holds |
|---|---|
| **Set in environment** | The variable name only. The value lives in the environment and is read at run time |
| **Confirmed** | The value, who gave it and the date. Written only after an explicit yes on the approval draft |
| **Placeholder** | The value and its assumption, marked "not confirmed" |
| **Not set** | Nothing to price on. The gaps list names it |
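
A sketch of deriving a setup-file line from a rates-file line, keeping the
state and dropping the value. `to_setup_line` is a hypothetical helper, not
what `plant_setup.py` does.

```python
import re

LINE = re.compile(r"^(- \*\*.+?:\*\*) (.*)$")


def to_setup_line(line: str) -> str:
    """Hypothetical helper: a Commercial rates line with its value removed."""
    match = LINE.match(line)
    if not match:
        return line
    label, body = match.groups()
    if body.startswith("confirmed"):
        _, sep, given_by = body.rpartition(" - given by ")
        if not sep:
            # The error names the rate only, so the value cannot reach a log.
            raise ValueError(f"{label} is confirmed but names no one")
        return f"{label} confirmed - on the rates page - given by {given_by}"
    if body.startswith("placeholder"):
        # The state only: the setup file never holds a rate value.
        return f"{label} placeholder"
    return line  # other lines hold no rate value and pass through unchanged


print(to_setup_line("- **Labor rate:** confirmed 71.00/hr - given by Pat Doyle, 2026-10-02"))
# - **Labor rate:** confirmed - on the rates page - given by Pat Doyle, 2026-10-02
```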

Margin rules use the JSON shape of `MFG_MARGIN_RULES`: a `default`, plus
`by_customer` and `by_job_type` overrides, each a fraction of price. A rule
the plant states that does not fit that shape is recorded as said and put on
the gaps list, never forced into it.
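
Because each margin is a fraction of price, not a markup on cost,
`price = cost / (1 - margin)`. A minimal sketch using the example rules; the
function names and cost are hypothetical, and since this file does not rank a
customer override against a job-type override, the sketch stops when they
disagree.

```python
import json
from decimal import Decimal

RULES = json.loads(
    '{"default":0.32,"by_customer":{"EXAMPLE-AEROSPACE":0.28},'
    '"by_job_type":{"prototype":0.45}}',
    parse_float=Decimal,  # keep the fractions exact
)


def margin_for(rules: dict, customer: str, job_type: str) -> Decimal:
    """Hypothetical helper: the override that applies, else the default."""
    overrides = {
        rules.get("by_customer", {}).get(customer),
        rules.get("by_job_type", {}).get(job_type),
    } - {None}
    if len(overrides) > 1:
        # Assumption: no precedence is defined here, so do not pick one.
        raise ValueError("customer and job-type overrides disagree")
    return overrides.pop() if overrides else rules["default"]


def price_at(cost: Decimal, margin: Decimal) -> Decimal:
    # margin = (price - cost) / price, solved for price.
    return (cost / (1 - margin)).quantize(Decimal("0.01"))


print(price_at(Decimal("68"), margin_for(RULES, "OTHER", "production")))  # 100.00
```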

A placeholder goes in the rates file with its assumption, like a confirmed
rate:

```markdown
- **Labor rate:** placeholder 62.00/hr - assumed from the FY25 budget, not confirmed
- **Burden rate:** placeholder 140% - assumed, not confirmed
```

`quote-build` prices on a placeholder and labels every line it touches
"placeholder rate — not confirmed". The gaps list names the placeholder, never
its value.
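
The four states give a resolution order: environment, then confirmed, then
placeholder, then not set. A sketch of it, with `secret-config.md` as the
authority. `resolve_rate` and its `(state, value)` file entry are hypothetical.

```python
import os
from collections.abc import Mapping
from typing import NamedTuple, Optional

PLACEHOLDER_LABEL = "placeholder rate \u2014 not confirmed"


class Rate(NamedTuple):
    state: str
    value: Optional[str]
    line_label: Optional[str]


def resolve_rate(
    env_name: str,
    file_entry: Optional[tuple[str, str]],
    env: Mapping[str, str] = os.environ,
) -> Rate:
    """Hypothetical helper. `file_entry` is (state, value) from the rates file."""
    if env_name in env:  # checked by name, without printing it
        return Rate("set in environment", env[env_name], None)
    if file_entry and file_entry[0] == "confirmed":
        return Rate("confirmed", file_entry[1], None)
    if file_entry and file_entry[0] == "placeholder":
        return Rate("placeholder", file_entry[1], PLACEHOLDER_LABEL)
    return Rate("not set", None, None)


burden = resolve_rate("MFG_BURDEN_RATE", ("placeholder", "140%"), env={})
print(burden.state)  # placeholder
```

Only the state is printed, which is what a log or the gaps list may carry.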

A rate the person answering didn't know is a **placeholder**, not a sensitive
value, because it isn't the plant's real number. Its value sits in the rates
file with its assumption; the gaps list and the setup summary name it as a
placeholder. When the real value is supplied, the rate becomes **confirmed**
and the placeholder marker is removed.

**How the setup summary and the config profile page show this section.** By
state, never by value: *"Labor rate: confirmed, given by Pat Doyle on
2026-10-02"*, *"Burden rate: set in environment"*, *"Downtime cost per hour:
not set"*. A placeholder may show its value, because it is not the plant's
number.

**Never accept a credential, API key or client secret in conversation.** Those go
into connector settings on the plugin side. If someone pastes one, say plainly
that it should be rotated — **without repeating any part of it**. It is "the
token you pasted," never the string, not even inside the rotation instruction.

Commercial rates are not credentials: they are asked about directly, per
`interview.md` group 10, and stored as above. A rate typed at step 10 is shown
once in the approval draft and nowhere else in the conversation; a rate typed
to any other skill is not used for that run and not repeated, and the step 10
update is offered instead. Both rules are in
`../../../shared/secret-config.md`, *Never repeat what was typed*.

---

## Degradation map

Step 11's gaps list is generated from this table. Each row is a config item, who
reads it, and **what the consuming skill does when it is missing** — which is
always "state the limit," never "guess."

| Config item | Consumed by | Missing behavior |
|---|---|---|
| Connectors live | Every skill | Skill runs its file-only path and names which sources were file-sourced |
| CMMS connector live (custom); Limble is the worked example | `breakdown-diagnosis`, `breakdown-to-next-report`, `daily-production-report`, `morning-plant-pulse`, `data-consolidate`, `root-cause-capa` | `breakdown-diagnosis` loses live asset records, open tickets and the current PM plan, and reads history from the export. `daily-production-report` loses its **maintenance work orders in progress** line: it is replaced from the maintenance export where one exists; otherwise it is omitted and the report says so. The others read maintenance from the export and name it export-sourced in the freshness banner |
| Fusion live, or a CAD connector live (custom) | `design-space-explore`, `rfq-to-quote` | `design-space-explore` cannot generate variants without one; it names exactly what is needed, quoting `../../custom-connector/reference/known-systems.md`. `rfq-to-quote`'s design step is skipped and hours fall back down the ladder, labelled as such. `trade-study-report` is unaffected |
| Machining data | `quote-build`, `rfq-to-quote` | Hours derived from a drawing run on library defaults and rank as first-principles, labelled "library defaults, not plant data". An assumed setup or tool-change figure is used and named in every variance it drives |
| ERP scope: plant parts and locations | `data-consolidate`, every ERP reader | Says *scope not set* as a gap and pulls nothing it would have to guess the scope of; offers the item prefix it saw as a question |
| ERP scope: part revision | `supplier-quote-request`, `quote-build` | The revision check says where it looked and that the ERP's revision location is not set; the hard stop holds |
| ERP scope: cost fields | `quote-build`, `supplier-quote-request`, `daily-production-report` | Reads standard, then average, then last purchase price, naming the field each figure came from; never treats a field equal to the sell price as a cost |
| ERP scope: work order source | `data-consolidate` | Treats the ERP as the work order source; where it returns none, says so once rather than reporting every MES row unmatched |
| Approved normalizations | `data-consolidate`, `morning-plant-pulse`, `daily-production-report` | Every fix is proposed again and every affected figure is provisional |
| RFQ stale after | `customer-inquiry-intake`, `rfq-to-quote` | 5 business days, labelled *default, not plant-set* |
| Approved suppliers | `supplier-quote-request` | Candidate list from ERP vendors only, every one flagged as not confirmed approved |
| Connector options | Systems named in Step 1 | Stay on exports; listed on the gaps list as "connector options not reviewed" |
| Report depth | `ncr-writeup`, `root-cause-capa` | Full detail |
| Export folder path | `data-consolidate`, `daily-production-report` | Ask once per run; produce an export request specification if none exists |
| Export file inventory | `data-consolidate`, `daily-production-report` | Identify by header signature and ask the user to confirm each file |
| Source clocks | `root-cause-capa`, `daily-production-report` | Refuse to correlate across sources; report the alignment gap |
| Shift pattern and day boundary | `root-cause-capa`, `daily-production-report` | `root-cause-capa`: the shift-clustering check cannot run — report it among the checks that could not run, and treat cross-midnight attribution as unresolved rather than guessing which day an event belongs to. `daily-production-report`: cannot compute availability; report output only and say why |
| Vocabulary | `data-consolidate`, `breakdown-diagnosis`, every report | Use canonical names and say they are canonical, not the plant's |
| Capability profile | `customer-inquiry-intake` | Bid/no-bid degrades to a constraint-free recommendation and must say so |
| Commercial rates | `quote-build`, `daily-production-report`, `breakdown-diagnosis` | Resolved per `../../../shared/secret-config.md`: `MFG_*` variable, then a confirmed rate in the `## Plant rates` file, then a placeholder. Without a rate on file by either route, the gaps list names it (never its value) and the consuming skill states the limit: `quote-build` blocks the line the rate feeds, `daily-production-report` prices scrap only and states downtime is unpriced, `breakdown-diagnosis` reports downtime in hours only |
| Templates | `ncr-writeup`, `root-cause-capa`, `quote-build`, `supplier-quote-request`, `trade-study-report` | Use a neutral structure and flag that it is not the plant's controlled format |
| Standards and clauses | `supplier-quote-request` | List clauses found on the part record and flag the set as unverified |
| Sites | Everything | Treat as single-site; ask before applying any site-scoped value |

All twelve skills are built. This table is the contract they're built
against — the profile captures every value listed here regardless of which
skill happens to read it in a given run.
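
The *ERP scope: cost fields* row, sketched as one instance of stating the limit
without guessing. `cost_basis`, the dictionary keys and the figures are
hypothetical; real ERP field names differ by system.

```python
from decimal import Decimal
from typing import Optional

# Hypothetical keys for the fallback order in the table, not ERP field names.
COST_ORDER = ("standard", "average", "last purchase price")


def cost_basis(
    item: dict[str, Decimal], sell_price: Decimal
) -> tuple[Optional[Decimal], str]:
    """Hypothetical helper: (cost, the field it came from)."""
    for field in COST_ORDER:
        value = item.get(field)
        # Skip an empty field, and never treat the sell price as a cost.
        if value is None or value == sell_price:
            continue
        return value, field
    return None, "no usable cost field"


# Illustrative figures: standard equals the sell price, so average is used.
part = {"standard": Decimal("40.00"), "average": Decimal("27.50")}
print(cost_basis(part, sell_price=Decimal("40.00"))[1])  # average
```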

---

## Versioning and reconfigure

**`Profile version` increments when the schema changes**, not when a value
changes. A skill reading an older version fills only the fields it needs and
leaves the rest alone.

**Reconfigure never wipes unrelated configuration.** A shift pattern change
touches one site block. A newly connected system touches the connector lines,
its `### Systems` line and the source clock table. More documents ("here's
more") add rows to `### Documents read at setup` and touch only what they were
confirmed to change. Show the current value and the proposed value side by
side, change only what the user confirms, and update `Configured`.
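
A sketch of that flow over a flat set of fields. The helper names and proposed
values are hypothetical.

```python
def side_by_side(
    current: dict[str, str], proposed: dict[str, str]
) -> list[tuple[str, str, str]]:
    """Hypothetical helper: (field, current, proposed) for each difference."""
    return [
        (field, current.get(field, "not set"), value)
        for field, value in proposed.items()
        if current.get(field) != value
    ]


def reconfigure(
    current: dict[str, str], proposed: dict[str, str], confirmed: set[str], today: str
) -> dict[str, str]:
    """Hypothetical helper: apply confirmed changes and keep everything else."""
    changes = {f: new for f, _, new in side_by_side(current, proposed) if f in confirmed}
    # Profile version is carried over from `current`; a value change leaves it.
    return {**current, **changes, "Configured": today}


current = {
    "Profile version": "2",
    "Configured": "2026-09-08",
    "Export folder": "Shared Documents/Plant Exports",
}
proposed = {"Export folder": "Shared Documents/Exports", "Export refresh": "hourly"}  # illustrative values
updated = reconfigure(current, proposed, {"Export refresh"}, "2026-10-02")
print(updated["Export folder"], updated["Configured"])  # Shared Documents/Plant Exports 2026-10-02
```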
