# Step 12 — Connector options

Runs once per onboarding, after the gaps list, over every system the plant
named in Step 1 that is **not** one of the four supported connectors (Microsoft
365, Oracle NetSuite, Infor M3, Autodesk Fusion). Its job is to report what
exists so the plant can choose. It never connects anything.
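
A minimal sketch of that scope, assuming the Step 1 systems arrive as a list of
names. The function name is hypothetical, and so is matching on the full product
name: a plant that says just "NetSuite" would need an alias this sketch lacks.

```python
# The four supported connectors, case-folded for comparison.
SUPPORTED = {"microsoft 365", "oracle netsuite", "infor m3", "autodesk fusion"}


def systems_to_review(named: list[str]) -> list[str]:
    """Hypothetical helper: the named systems this step covers, in order."""
    seen: set[str] = set()
    result: list[str] = []
    for name in named:
        # Assumption: names match in full once case and spacing are normalized.
        key = " ".join(name.split()).casefold()
        if key in SUPPORTED or key in seen:
            continue  # supported, or already listed once
        seen.add(key)
        result.append(name)
    return result
```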

---

## The order, per system

Work down the three rungs in order and stop at the first one that answers.

1. **The registry.** Look up the system's row in
   `../../custom-connector/reference/known-systems.md`. If the row is under
   *Vendor-published MCP — add via custom-connector*, say a vendor-published
   MCP exists, give its address as the row states it, and name
   `custom-connector` as the route. Quote the row's notes; add nothing.
2. **No row — search for a vendor-published MCP server.** Accept a result only
   if it is on the vendor's own domain or linked from the vendor's own
   documentation. Report:
   - vendor, URL, and the documentation page it came from
   - any beta, preview or labs label, exactly as the vendor states it
   - any third-party or community server, named and marked **unofficial, not
     recommended**, so nobody installs it thinking it was checked

   **Where web search is not available in this session** — common in Cowork and
   in scheduled runs — say so, and give *"not in our registry — check your
   vendor's docs for an MCP server"*. Never answer from memory: a URL recalled
   rather than found is an invented one.
3. **No MCP.** Give the registry's access tier for that kind of system (REST
   API, OData, SQL, export) and what `custom-connector` would need from the
   plant to build on it: an API user, a read-only database view, or an export
   path.
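
The three rungs can be sketched as one function. Every name in it (`Row`, `Hit`,
`on_domain`, `review`, the returned keys) is hypothetical. It also makes two
assumptions: a registry row that is not a vendor-published MCP skips the search,
since rung 2 starts from "no row", and the vendor's documentation lives on the
vendor's own domain.

```python
from dataclasses import dataclass
from typing import Callable, Optional
from urllib.parse import urlsplit


@dataclass
class Row:
    """Hypothetical shape of a registry row."""
    vendor_mcp: bool  # True if listed under the vendor-published MCP heading
    address: str = ""
    notes: str = ""


@dataclass
class Hit:
    """Hypothetical shape of one search result."""
    url: str
    found_on: str = ""  # the page that links to it
    label: str = ""     # beta, preview or labs, as the vendor states it


def on_domain(url: str, domain: str) -> bool:
    """True if the URL's host is the domain itself or a subdomain of it."""
    host = (urlsplit(url).hostname or "").rstrip(".")
    domain = domain.lower()
    return host == domain or host.endswith("." + domain)


def review(row: Optional[Row], vendor_domain: str, tier: str,
           search: Optional[Callable[[], list[Hit]]]) -> dict:
    """Walk the rungs; search is None when web search is unavailable."""
    # Rung 1: repeat the row's address and notes unchanged.
    if row is not None and row.vendor_mcp:
        return {"rung": 1, "address": row.address, "notes": row.notes,
                "route": "custom-connector"}

    unofficial: list[str] = []
    # Assumption: a row that is not a vendor MCP goes straight to rung 3.
    if row is None:
        if search is None:
            # No URL is returned, so nothing can be filled in from memory.
            return {"rung": 2, "search": "unavailable"}
        official: list[Hit] = []
        for hit in search():
            # Assumption: the vendor's docs are on the vendor's own domain.
            if (on_domain(hit.url, vendor_domain)
                    or on_domain(hit.found_on, vendor_domain)):
                official.append(hit)
            else:
                unofficial.append(hit.url)  # named, never recommended
        if official:
            return {"rung": 2, "official": official, "unofficial": unofficial}

    # Rung 3: no vendor MCP, so report the registry's access tier.
    return {"rung": 3, "tier": tier, "unofficial": unofficial}
```

The host is compared on a dot boundary because a substring test would accept
`example.com.evil.test` or `notexample.com` as `example.com`. The check is still
coarser than the rule: a forum post on the vendor's domain passes it without
being documentation, so the linking page needs reading.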

---

## Output

One table, one row per named system:

| System | What exists | Route | Next step |
|---|---|---|---|
| Limble CMMS | Vendor-published MCP (registry) | `custom-connector` | Say "connect Limble" when a Limble Super User is available |
| SolidWorks | No vendor MCP found | Export (already running) | Nothing needed; revisit if a vendor MCP appears |
| Epicor Kinetic | REST API (registry, tier 3) | `custom-connector` | Plant provides an Epicor API user with read access to jobs and parts |
| Homegrown MES | Nothing published | Export (already running) | The plant's own developer is the source of truth |

**Routes are one of three:** `custom-connector`, export (already running), or
planned (the plant has said it is moving systems).
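
One way to hold the table to that rule is to make the route a closed set, so a
fourth value fails instead of printing. A sketch; `Route`, `render_table` and
the exact cell text "Planned" are assumptions.

```python
from enum import Enum


class Route(Enum):
    """Hypothetical closed set of the three allowed routes."""
    CUSTOM_CONNECTOR = "`custom-connector`"
    EXPORT = "Export (already running)"
    PLANNED = "Planned"  # assumed cell text


def render_table(rows: list[tuple[str, str, str, str]]) -> str:
    """Hypothetical renderer; each row is (system, exists, route, next step)."""
    lines = ["| System | What exists | Route | Next step |", "|---|---|---|---|"]
    for system, exists, route, next_step in rows:
        Route(route)  # raises ValueError for anything outside the three routes
        # Escape pipes so quoted notes cannot split a cell.
        cells = [c.replace("|", "\\|") for c in (system, exists, route, next_step)]
        lines.append("| " + " | ".join(cells) + " |")
    return "\n".join(lines)
```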

**What this step never does:**

- describe setup steps for any system outside the four-row setup table; that
  is `custom-connector`'s job, once the plant chooses
- attempt a connection, or take a credential
- recommend a third-party server
- report a system as connectable because a search result looked plausible

**Deferrable.** If the plant says "later", the step ends. Each system stays on
the gaps list as *connector options not reviewed*, and asking "what are our
connector options" reruns this step alone.
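
A minimal sketch of the deferral, modelling the gaps list as a map from each system to its
open items. The function name is hypothetical.

```python
NOT_REVIEWED = "connector options not reviewed"


def defer(gaps: dict[str, list[str]], systems: list[str]) -> None:
    """Hypothetical handler for "later": mark each system at most once."""
    for system in systems:
        items = gaps.setdefault(system, [])
        if NOT_REVIEWED not in items:
            items.append(NOT_REVIEWED)
```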
