# Step 2 — Bulk document intake

The plant almost always has the answers to half the interview already, in
documents nobody thought to hand over. This step asks for them up front, reads
them, and turns the interview that follows into *confirm or correct*.

It runs **after** Step 1 on purpose: once the live connectors are known, the
list never asks for a document a connector already covers. Nobody uploads a part
master when the ERP (NetSuite or Infor M3) is connected.

---

## The prompt

Name the exact documents, grouped. Tag every line a live connector covers with
`(skip — <system> is connected)`. Generate the tags line by line from Step 1's
results, never from a fixed list.

> "Drop in whatever you have from this list — any count, any format. I'll read
> through them and only ask what they don't answer.
>
> **Production and maintenance data**
> - MES or production export (jobs, work orders, cycle times, downtime)
> - Maintenance history / work-order dump from your CMMS
> - Asset or equipment register (machines, work centers, cells)
> - Historian or sensor export, if you have one
>
> **Quality**
> - A recent NCR
> - A recent 8D or corrective action report
> - Inspection records or FAI reports
> - Quality manual, or your ISO / AS9100 / IATF certificate
>
> **Quoting and commercial**
> - A recent quote you sent a customer
> - Your supplier RFQ package, if you have a standard one
> - Standard supplier quality clauses and commercial terms
> - A trade study or design memo, if you've done one
>
> **Plant setup**
> - Shift calendar or shift pattern
> - Part master / routing export *(skip — NetSuite is connected)*
> - Machine classes, setup times or cutting data, if you keep them
> - Approved supplier list
>
> Anything else you think is relevant is fine too."

Which lines get the skip tag:

| Line | Skipped when |
|---|---|
| Part master / routing export | NetSuite is live. With Infor M3 live, only the part master is skipped: M3 gives this plugin no routings, so the routing export is still asked for |
| Approved supplier list | Never skipped: the ERP holds vendors, but not which vendor is approved for what |
| Maintenance history | A CMMS connector is live (`live (custom)`) |
| Anything in Microsoft 365 | Never skipped: the connector reads documents but does not know which one is the template |
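
The skip rules can be sketched as a lookup from each requested item to the
systems that cover it. This is a minimal sketch, assuming Step 1 hands over its
live connectors as a set of names. `COVERED_BY`, `skip_tag`, `render` and the
`"CMMS"` label are hypothetical. The part master and the routing export are
split into two items here so the Infor M3 case needs no special branch.

```python
from typing import Optional, Set

# Assumption: item keys and system labels are illustrative, not a real schema.
COVERED_BY = {
    "Part master": ["NetSuite", "Infor M3"],
    "Routing export": ["NetSuite"],  # M3 supplies no routings
    "Maintenance history": ["CMMS"],
    # The approved supplier list and Microsoft 365 documents have no entry,
    # so they are never skipped.
}


def skip_tag(item: str, live: Set[str]) -> Optional[str]:
    """Return the skip tag for the first live system covering the item."""
    for system in COVERED_BY.get(item, []):
        if system in live:
            return f"(skip \u2014 {system} is connected)"
    return None


def render(item: str, live: Set[str]) -> str:
    """Build one bullet of the prompt, tagged only when it is covered."""
    tag = skip_tag(item, live)
    return f"- {item} *{tag}*" if tag else f"- {item}"


# Example: only Infor M3 is live, so only the part master is tagged.
live = {"Infor M3"}
items = ["Part master", "Routing export", "Approved supplier list"]
prompt_lines = [render(item, live) for item in items]
```

An item missing from the lookup is asked for, so a forgotten entry costs one
extra upload rather than a missing document.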

**Skippable and re-runnable.** "I don't have any of that" ends the step, and
every later question is then asked directly. A later "Here's more" re-runs this
step over the new files only.
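
One way to decide what counts as "new" is to remember a content hash for every
file already processed. A minimal sketch, assuming uploads arrive as a mapping
of file name to bytes. The SHA-256 approach, `new_files` and the sample file
names are assumptions for illustration.

```python
import hashlib
from typing import Dict, List, Set


def new_files(batch: Dict[str, bytes], seen: Set[str]) -> List[str]:
    """Return names whose content has not been seen; record it in `seen`."""
    fresh = []
    for name, data in batch.items():
        # Assumption: identity is the content hash, not the file name.
        digest = hashlib.sha256(data).hexdigest()
        if digest not in seen:
            seen.add(digest)
            fresh.append(name)
    return fresh


# Hypothetical uploads: the second batch repeats one file and adds one.
seen: Set[str] = set()
first = new_files({"shifts.txt": b"07:00 15:00 23:00"}, seen)
second = new_files(
    {"shifts.txt": b"07:00 15:00 23:00", "ncr.txt": b"nonconformance report"},
    seen,
)
```

Hashing the content means a renamed copy is not read twice, while a corrected
file uploaded under the same name is read again.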

---

## Classify first, deep-read second

**The first pass reads only a header row or a first page.** It decides what
each file is and where it routes. Only a file that routes to a step is read in
full, and only for what that step needs. A quality manual is not read cover to
cover to find a certificate date.

| File looks like | Routes to | What is mined |
|---|---|---|
| Tabular export | Step 3 | Source identity, cadence, timezone hints, shift times |
| Asset / equipment register | Step 3 and Step 7 | Assets, work centers, cells → vocabulary and machine classes |
| Routing or cycle-time export | Step 7 | Setup hours and cycle times by work center, as candidate machining data |
| Quote / estimate | Step 9 and Step 10 | Quote layout; labor, burden and margin if stated |
| NCR, 8D, trade memo, RFQ package | Step 9 | Template structure |
| Quality manual / certificate | Step 8 and Step 7 | Standards and revisions, certificate expiry, processes |
| Clause list / T&Cs | Step 8 | Supplier clauses, commercial terms |
| Approved supplier list | Step 8 | Approved suppliers by commodity |
| Shift calendar / HR doc | Step 4 | Shift pattern; day-boundary hint only |
| Unidentifiable | Gaps list | Named; asked about in one line |
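
The first pass can be sketched for CSV files alone: read the header row, pick a
kind, and look up its steps. The step numbers come from the table. The header
keywords, the fallback to "tabular export", the function names and the sample
files are assumptions, and document types (quotes, manuals, certificates) would
need a first-page read that this sketch leaves out.

```python
import csv
import io
from typing import Dict, List, Optional, TextIO, Tuple

# Steps per kind, taken from the routing table (tabular kinds only).
ROUTES = {
    "tabular export": [3],
    "asset register": [3, 7],
    "routing export": [7],
    "approved supplier list": [8],
}

# Assumption: these column names are illustrative guesses.
HEADER_HINTS = [
    ("asset register", {"asset", "work center"}),
    ("routing export", {"setup hours", "cycle time"}),
    ("approved supplier list", {"supplier", "commodity"}),
]


def classify_csv(stream: TextIO) -> Optional[str]:
    """Classify from the header row only; None means unidentifiable."""
    row = next(csv.reader(stream), [])
    header = {cell.strip().lower() for cell in row if cell.strip()}
    if not header:
        return None
    for kind, needed in HEADER_HINTS:
        if needed <= header:
            return kind
    # Assumption: any other CSV with a header is a generic export.
    return "tabular export"


def triage(files: Dict[str, TextIO]) -> Tuple[Dict[str, List[int]], List[str]]:
    """Split files into those to deep-read (with their steps) and gaps."""
    to_read, gaps = {}, []
    for name, stream in files.items():
        kind = classify_csv(stream)
        if kind is None:
            gaps.append(name)
        else:
            to_read[name] = ROUTES[kind]
    return to_read, gaps


# Hypothetical uploads.
to_read, gaps = triage({
    "assets.csv": io.StringIO("Asset,Work Center,Cell\nA1,WC1,C1\n"),
    "jobs.csv": io.StringIO("Job,Start,End\nJ1,07:00,09:00\n"),
    "blank.csv": io.StringIO(""),
})
```

Only the names in `to_read` go on to a full read; the names in `gaps` go to the
gaps list.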

---

## Guardrails

1. **Mined is not confirmed.** Every value read from a file is inferred until
   the user says yes to it in the step it routes to, and is **shown labelled
   that way**: *"three shifts, 07:00 / 15:00 / 23:00 (inferred, from
   Fairview-shift-calendar-2026.txt)"*. Any table of what each file supplied
   carries an *inferred* column or label, because a bare value reads as
   settled. The question becomes *confirm or correct*, with the source file
   named: *"Your shift calendar shows three shifts starting 07:00, 15:00 and
   23:00. Is that still right?"* **The production-day boundary is asked
   directly in Step 4 regardless**: a calendar shows when shifts start, not
   which day the 23:00 shift's output belongs to.
2. **A file-sourced rate follows Step 10.** It is shown once, in the approval
   draft's internal rates section, with the file name as its source:
   *"labor rate 71.00/hr, from Q-2026-0412 quote.xlsx"*. It is written as
   confirmed only on a yes, with the name of the person who said yes. It is
   never restated anywhere else, including the setup summary's line for that
   file.
3. **No vocabulary or capability from a single document.** One quote that says
   "tolerance ±0.0005" is not a demonstrated capability. Require two consistent
   sources, or ask the user.
4. **A file that contradicts the user loses, and is named.** The user's answer
   is recorded; the contradiction is stated once with the file, so a stale
   document gets found.
5. **Nothing from a file is acted on before Step 11's yes.** Mining is
   reading; the profile is written once, after approval, like everything else.
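
Guardrails 1, 3, 4 and 5 can be sketched as a small value record plus three
checks. This is a minimal sketch: the `Mined` fields, the function names, the
wording of the contradiction note and the profile shape are all assumptions,
and so is reading "consistent" as exact string equality.

```python
from dataclasses import dataclass
from typing import Dict, List, Optional, Tuple


@dataclass(frozen=True)
class Mined:
    """Hypothetical record for one value and where it came from."""
    field: str
    value: str
    source: str
    confirmed_by: Optional[str] = None  # None means still inferred

    def label(self) -> str:
        """Guardrail 1: an unconfirmed value is never shown bare."""
        if self.confirmed_by is None:
            return f"{self.value} (inferred, from {self.source})"
        return f"{self.value} (confirmed)"


def corroborated(claims: List[Mined]) -> bool:
    """Guardrail 3: at least two distinct files, all with the same value."""
    # Assumption: "consistent" means identical strings.
    sources = {claim.source for claim in claims}
    values = {claim.value for claim in claims}
    return len(sources) >= 2 and len(values) == 1


def resolve(mined: Mined, answer: str, user: str) -> Tuple[Mined, Optional[str]]:
    """Guardrail 4: the user's answer wins; a contradicting file is named."""
    if answer == mined.value:
        return Mined(mined.field, answer, mined.source, user), None
    note = f"{mined.source} says {mined.value}; your answer was recorded."
    return Mined(mined.field, answer, "user", user), note


def build_profile(values: List[Mined], approved: bool) -> Dict[str, str]:
    """Guardrail 5: refuse to produce a profile before approval."""
    if not approved:
        raise PermissionError("profile is written only after Step 11's yes")
    # Assumption: each value is stored with its label.
    return {v.field: v.label() for v in values}


shifts = Mined(
    "shifts",
    "three shifts, 07:00 / 15:00 / 23:00",
    "Fairview-shift-calendar-2026.txt",
)
# Hypothetical correction from a hypothetical user.
corrected, note = resolve(shifts, "two shifts, 07:00 / 19:00", "plant manager")
```

The record is frozen, so confirming or correcting a value produces a new record
and the mined original stays available for the contradiction note.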

---

## What the setup summary says about files

One line per file: what it was identified as, which step it fed, and what it
supplied — *"`Fairview shifts 2026.pdf` — shift calendar; supplied the three
shift start times (confirmed)."* A file that supplied a rate says *"supplied
commercial rates (see the approval draft)"*, never the value. An unidentified
file is listed as unidentified.
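
A minimal sketch of that line, covering identity, step and contribution. The
name `summary_line`, its parameters and the exact punctuation are assumptions;
the rate wording comes from the rule itself.

```python
from typing import Optional, Sequence


def summary_line(
    name: str,
    kind: Optional[str],
    steps: Sequence[int] = (),
    supplied: Sequence[str] = (),
    supplied_rates: bool = False,
) -> str:
    """Hypothetical formatter for one file's line in the setup summary."""
    if kind is None:
        return f"`{name}`: unidentified."
    items = list(supplied)
    if supplied_rates:
        # Only a flag is passed in, so there is no rate value to print.
        items.append("commercial rates (see the approval draft)")
    fed = " and ".join(f"Step {step}" for step in steps)
    gave = ", ".join(items) if items else "nothing"
    # Assumption: colon and semicolons as separators.
    return f"`{name}`: {kind}; fed {fed}; supplied {gave}."


calendar = summary_line(
    "Fairview shifts 2026.pdf",
    "shift calendar",
    steps=[4],
    supplied=["the three shift start times (confirmed)"],
)
quote = summary_line(
    "Q-2026-0412 quote.xlsx", "quote", steps=[9, 10], supplied_rates=True
)
```

Taking a boolean instead of the rate keeps the number out of the formatter, as
long as callers never place a rate in `supplied`.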
