# ERP scope: what the plant's ERP holds, and which part of it is this plant

Load in Step 1, once the ERP is live or its exports are in hand. Every answer
goes in the `### ERP scope` section of the `## Plant context` block
(`config-profile.md`). Each one replaces a guess a skill would otherwise make
on every run.

An ERP account is rarely one plant's. It is shared with other businesses, or
customised field by field, or both. One NetSuite account we have seen held 515
items, 10 of them the plant's parts; the rest were coffee and retail items.

---

## 1. Check only the record types the plugin uses

Do not pull the full metadata catalogue. On a real account it runs past 100k
characters and lists hundreds of custom record types. Check only these; for
each, say **present or absent** and list its custom fields:

| Record type | Used by |
|---|---|
| `item`, `assemblyitem` | every skill: the part master, standard and average cost |
| `salesorder`, `itemfulfillment` | demand, late orders, shipments for containment |
| `purchaseorder`, `itemreceipt`, `vendor` | supplier history, heat and lot receipts |
| `inventorynumber` | lots on receipts and fulfilments |
| `workorder` | production work orders and closed-job actuals |
| `location` | where stock sits, and which locations are this plant |

When a query fails with a SuiteScript error, report the error and the query
that caused it, and mark the record type **not checked**, never absent.
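
A minimal sketch of the three outcomes, so a failed query cannot turn into
*absent*. `probe` and `QueryError` are hypothetical stand-ins for whatever the
connector exposes; they are not a NetSuite API.

```python
from typing import Callable, Optional

# Only the record types the plugin uses; nothing else is checked.
RECORD_TYPES = [
    "item", "assemblyitem", "salesorder", "itemfulfillment", "purchaseorder",
    "itemreceipt", "vendor", "inventorynumber", "workorder", "location",
]


class QueryError(Exception):
    """Hypothetical: a connector error that carries the query behind it."""

    def __init__(self, message: str, query: str):
        super().__init__(message)
        self.query = query


def check_record_types(probe: Callable[[str], Optional[list]]) -> dict:
    """Classify each record type.

    Assumption: `probe` returns the type's custom fields, returns None when
    the type is absent, and raises QueryError when the query fails.
    """
    results = {}
    for record_type in RECORD_TYPES:
        try:
            custom_fields = probe(record_type)
        except QueryError as err:
            # A failure says nothing about presence: keep the error and query.
            results[record_type] = {
                "status": "not checked",
                "error": str(err),
                "query": err.query,
            }
            continue
        if custom_fields is None:
            results[record_type] = {"status": "absent"}
        else:
            results[record_type] = {
                "status": "present",
                "custom_fields": custom_fields,
            }
    return results
```

A type with no custom fields returns an empty list and is still *present*.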

## 2. This plant's scope

Three answers, each confirmed by the user, never taken from a pattern alone:

- **Subsidiary**, where the account has more than one
- **Locations** that are this plant (by name or ID)
- **Which items are its parts**: an item class, a prefix (`PN-`), or a list

Propose from what Step 1 saw (*"10 items start `PN-`; are those your parts?"*)
and record the answer. `data-consolidate` scopes every pull by it. Without it,
the skill reports *scope not set* as a gap and never guesses a scope.
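
A minimal sketch of a scoped pull, assuming parts are identified by prefix.
`Scope` and the row keys are hypothetical. When the scope is missing, no filter
is picked: the skill reports the gap and asks which items are the plant's parts.

```python
from dataclasses import dataclass
from typing import Optional


@dataclass(frozen=True)
class Scope:
    """Hypothetical shape for the three confirmed answers."""

    locations: frozenset
    part_prefix: str
    subsidiary: Optional[str] = None  # None when the account has only one


def apply_scope(rows: list, scope: Optional[Scope]) -> tuple:
    """Return (rows in scope, gaps). Row keys are assumed names."""
    if scope is None:
        # No confirmed scope: pick no filter, report the gap, and ask
        # "Which of these items are your plant's parts?"
        return None, ["scope not set"]
    kept = [
        row for row in rows
        if row["item"].startswith(scope.part_prefix)
        and row["location"] in scope.locations
        and (scope.subsidiary is None or row["subsidiary"] == scope.subsidiary)
    ]
    return kept, []
```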

## 3. Where the part revision lives

One of:

- **a field**, named (`custitem_revision`)
- **the item-ID suffix**, with its pattern (`PN-10047-A`: the letter after the
  last hyphen)
- **not in the ERP**: it lives on the drawing only

`supplier-quote-request`'s revision hard stop and `quote-build` read this. A
skill never infers the suffix pattern on its own.
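
A minimal sketch of reading the revision from the recorded answer. The `source`
dict, its keys, the `item_id` key and the regular expression are hypothetical;
the pattern comes from the profile, never from the data.

```python
import re
from typing import Optional


def read_revision(item: dict, source: dict) -> Optional[str]:
    """Return the revision, or None when the ERP does not supply one."""
    if source["kind"] == "field":
        return item.get(source["field"]) or None
    if source["kind"] == "suffix":
        # Use only the recorded pattern; no fallback guess if it misses.
        match = re.search(source["pattern"], item["item_id"])
        return match.group(1) if match else None
    return None  # not in the ERP: it lives on the drawing only


# Hypothetical encoding of "the letter after the last hyphen".
SUFFIX_SOURCE = {"kind": "suffix", "pattern": r"-([A-Z])$"}

print(read_revision({"item_id": "PN-10047-A"}, SUFFIX_SOURCE))  # A
print(read_revision({"item_id": "PN-10047"}, SUFFIX_SOURCE))    # None
```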

## 4. Which cost field means what

NetSuite is customised, so the same kind of cost can live in different fields.
Record which field holds each, and the order skills read them in:

| Meaning | Usual NetSuite field | Read order |
|---|---|---|
| Standard cost | `standardcost` (only with Standard Costing on) | 1 |
| Average cost | `averagecost` | 2 |
| Last purchase price | `lastpurchaseprice` | 3 |
| Purchase price | `cost` | 4 |

**Check that a cost is a cost.** If a cost field equals the latest sales order
price on every item, say so and do not record it as a cost basis: it is a
price, and quoting from it gives zero margin. Where a field is empty on every
item, record it as empty, not missing.
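
A minimal sketch of both checks and the read order, assuming the usual field
names in the table. The `latest_sales_price` key and both helpers are
hypothetical, and an empty field is assumed to arrive as `None`.

```python
from decimal import Decimal
from typing import Optional

READ_ORDER = ["standardcost", "averagecost", "lastpurchaseprice", "cost"]


def classify_cost_field(items: list, field: str) -> str:
    """Return "empty", "price" or "cost" for one field across all parts."""
    if all(item.get(field) is None for item in items):
        return "empty"
    # Equal to the sales price on every item: a price, not a cost basis.
    if all(
        item.get(field) is not None
        and item.get(field) == item.get("latest_sales_price")  # assumed key
        for item in items
    ):
        return "price"
    return "cost"


def read_cost(item: dict, kinds: dict) -> Optional[tuple]:
    """Return (field, value) for the first usable cost in read order."""
    for field in READ_ORDER:
        if kinds[field] == "cost" and item.get(field) is not None:
            return field, item[field]
    return None


# Illustrative values only.
parts = [
    {"averagecost": Decimal("7.10"), "cost": Decimal("12.00"),
     "latest_sales_price": Decimal("12.00")},
    {"lastpurchaseprice": Decimal("3.25"), "cost": Decimal("5.00"),
     "latest_sales_price": Decimal("5.00")},
]
kinds = {field: classify_cost_field(parts, field) for field in READ_ORDER}
```

Here `standardcost` is empty and `cost` is a price, so neither is ever read.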

## 5. Where production work orders come from

**ERP** when `workorder` is present and returns this plant's work orders.
**MES only** when the ERP holds none, as at plants that run production in the
MES. In that case `data-consolidate` takes work order identity from the MES
export and reports *"work orders: MES only, per the plant profile"* once,
instead of flagging hundreds of mismatches against the ERP.
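
A minimal sketch of the decision. The function and its arguments are
hypothetical, and leaving the answer *not set* after a failed check is an
assumption: an error does not show that the ERP holds no work orders.

```python
def work_order_source(workorder_status: str, plant_work_orders: int) -> str:
    """Pick the source from the `workorder` check and the in-scope count."""
    if workorder_status == "not checked":
        return "not set"  # assumption: a failed query settles nothing
    if workorder_status == "present" and plant_work_orders > 0:
        return "ERP"
    # Absent, or present with none for this plant.
    return "MES only"
```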

## 6. When a connector and an export cover the same thing

If both the live ERP and an ERP export are in hand, `data-consolidate` checks
key overlap before joining them. Where the overlap is zero or low, it asks
which one is authoritative. Record the answer here, per entity, so the
question is asked only once.
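
A minimal sketch of the check. This file sets no measure or threshold for
"low" overlap, so the sketch takes that finding as an input. The function name
is hypothetical.

```python
def next_step(entity: str, overlap_zero_or_low: bool,
              source_of_truth: dict) -> str:
    """Join, use the recorded source, or ask the user."""
    if not overlap_zero_or_low:
        return "join"
    if entity in source_of_truth:
        # Already answered for this entity: do not ask again.
        return f"use {source_of_truth[entity]}"
    return "ask"
```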

## 7. Approved normalizations

Not asked at onboarding: written by `data-consolidate` each time the user says
yes to a fix, one row per rule. Every later run, attended or overnight, applies
the rules on this list and only these.
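
A minimal sketch of "the rules on this list and only these", where each row
maps one exact source spelling to its match. `normalize` and the row keys are
hypothetical.

```python
# Rows as the user approved them (keys are hypothetical names).
APPROVED = [
    {"rule": "format drift", "source": "4471B", "matches": "PN-4471-B"},
    {"rule": "leading zeros", "source": "451", "matches": "00451"},
]


def normalize(key: str, approved: list) -> str:
    """Return the match only when an approved row names the key's exact spelling."""
    for row in approved:
        if row["source"] == key:
            return row["matches"]
    return key  # no approved rule: leave it as it came


print(normalize("4471B", APPROVED))  # PN-4471-B
print(normalize("4472B", APPROVED))  # 4472B
```

A look-alike such as `4472B` stays unmatched until the user approves it.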

## 8. RFQ staleness

How many business days an inquiry may wait on the customer before it is
stale. **Default 5 business days**, labelled *default, not plant-set*, until
the plant gives a number. `MFG_RFQ_STALE_DAYS` overrides it, like the rate
variables.
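
A minimal sketch of the precedence and the day count. It assumes a
Monday-to-Friday week with no holiday calendar, and that an inquiry is stale
once the wait exceeds the number. The helper names are hypothetical.

```python
import os
from datetime import date, timedelta
from typing import Mapping, Optional


def stale_threshold(plant_days: Optional[int] = None,
                    env: Mapping = os.environ) -> tuple:
    """Return (days, label): override first, then plant value, then default."""
    override = env.get("MFG_RFQ_STALE_DAYS")
    if override:
        return int(override), "MFG_RFQ_STALE_DAYS"
    if plant_days is not None:
        return plant_days, "plant-set"
    return 5, "default, not plant-set"


def business_days_waiting(since: date, today: date) -> int:
    """Count weekdays after `since`, up to and including `today`."""
    days = 0
    current = since
    while current < today:
        current += timedelta(days=1)
        if current.weekday() < 5:  # assumption: Mon-Fri, no holidays
            days += 1
    return days


def is_stale(since: date, today: date, threshold: int) -> bool:
    # Assumption: waiting exactly `threshold` days is still allowed.
    return business_days_waiting(since, today) > threshold
```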

## 9. When the ERP is Infor M3

The same questions, asked in M3's terms. What M3 returns and what it does not
is listed in `../../../shared/erp-connectors.md`.

- **1, the record types:** check each call in that file's table once, with a
  narrow filter, and say **answers, empty or fails** per call. "Record does
  not exist" is *empty*. A call that fails is reported with its error and
  marked **not checked**.
- **2, the scope:** company and division come from
  `MNS150MI_GetUserData_CurrentUser`. Ask which **facilities** and
  **warehouses** are this plant (propose the user's defaults, never assume
  them), and which items are its parts.
- **3, the revision:** never a field; M3's item record holds none. It is either
  the item-ID suffix or on the drawing.
- **4, the cost fields:** standard cost is **not available** from M3 to this
  plugin. Record the read order as last purchase price from purchase order
  lines, then a supplied cost, and put standard cost on the gaps list.
- **5, the work orders:** **ERP** when `PMS100MI_SearchMO` returns this
  facility's manufacturing orders; otherwise MES only, as above.
- **The time unit for operation times.** Ask what unit the plant's work
  centers report setup and run time in. Record it. Until then, operation times
  are not costed.
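
A minimal sketch of two of these rules: classifying a call, and refusing to
cost operation times without a unit. `run` and `CallError` are hypothetical
stand-ins, not an M3 API; that "Record does not exist" arrives as an error
message, and the two units listed, are assumptions.

```python
from typing import Callable, Optional


class CallError(Exception):
    """Hypothetical: raised by the connector when a call errors."""


def classify_call(run: Callable[[], list]) -> dict:
    """Run one narrowly filtered call; say answers, empty or fails."""
    try:
        rows = run()
    except CallError as err:
        if "record does not exist" in str(err).lower():
            return {"result": "empty"}
        return {"result": "fails", "status": "not checked", "error": str(err)}
    return {"result": "answers" if rows else "empty"}


UNITS_PER_HOUR = {"minutes": 60, "hours": 1}  # assumed units


def operation_hours(time: float, unit: Optional[str]) -> Optional[float]:
    """Convert to hours, or None while the plant's unit is not recorded."""
    if unit not in UNITS_PER_HOUR:
        return None  # not costed
    return time / UNITS_PER_HOUR[unit]
```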

---

## The section

```markdown
### ERP scope

- **Record types:** item, assemblyitem, salesorder, purchaseorder, itemreceipt,
  inventorynumber, vendor, location - present. itemfulfillment - present, none
  for this plant. workorder - absent
- **Subsidiary:** Example Manufacturing (ID 3)
- **Locations:** Fairview Plant (ID 12), Fairview FG (ID 14)
- **Parts:** item ID prefix `PN-` - confirmed 2026-10-14
- **Part revision:** item-ID suffix, letter after the last hyphen
- **Cost fields:** standard cost - not used (Standard Costing off) - average
  cost `averagecost` - last purchase `lastpurchaseprice` - purchase price
  `cost` (equals sell price on all 10 parts: not a cost basis)
- **Production work orders:** MES only
- **Source of truth:** items, sales orders - NetSuite connector; work orders -
  MES export
- **RFQ stale after:** 5 business days (default, not plant-set)

### Approved normalizations

| Rule | Source spelling | Matches | Approved by | Date |
|---|---|---|---|---|
| format drift | `4471B` | `PN-4471-B` | J. Okafor | 2026-10-13 |
| leading zeros | `451` | `00451` | J. Okafor | 2026-10-13 |
```

With Infor M3 the lines that differ read:

```markdown
- **Calls:** MMS200MI, MMS060MI, PMS100MI, OIS100MI head, MWS411MI, PPS200MI,
  CRS620MI - answer. MMS200MI_GetItmPrice, OIS100MI_SearchQuotation - not used
- **Company / division:** 400 / AAA (from the signed-in user)
- **Facilities:** A01 - **Warehouses:** 001
- **Cost fields:** standard cost - not available from M3 (on the gaps list) -
  last purchase price from purchase order lines
- **Operation time unit:** minutes - confirmed 2026-11-06
- **Source of truth:** items, sales orders, work orders - Infor M3 connector
```

A line not yet answered says **not set** and goes on the gaps list. Never omit
it: an omitted line reads as "nothing to configure."
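
A minimal sketch of writing the section so no line can drop out. The labels
are the NetSuite ones from the example; `render_scope` is hypothetical.

```python
LABELS = [
    "Record types", "Subsidiary", "Locations", "Parts", "Part revision",
    "Cost fields", "Production work orders", "Source of truth",
    "RFQ stale after",
]

# RFQ staleness has a default until the plant gives a number.
DEFAULTS = {"RFQ stale after": "5 business days (default, not plant-set)"}


def render_scope(answers: dict) -> tuple:
    """Return (markdown section, gaps). Every label gets a line."""
    lines = ["### ERP scope", ""]
    gaps = []
    for label in LABELS:
        value = answers.get(label) or DEFAULTS.get(label)
        if not value:
            # Unanswered: write it as not set and list it as a gap.
            value = "**not set**"
            gaps.append(label)
        lines.append(f"- **{label}:** {value}")
    return "\n".join(lines), gaps
```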
