# The interview — every config group, in order

**Who is answering.** A quality manager, a supervisor, an estimator or a plant
manager. Not an IT admin. Ask in their language, one question at a time, and
accept "I'd have to ask" as a complete answer.

**The whole interview is answerable in one sitting**, and every group can be
deferred. A deferred group goes on the gaps list with the affected skills named.
Nothing here blocks setup.

Group numbers match the step numbers in `../SKILL.md`. Time configuration is
group 4 and has its own file, `time-config.md`; the document drop is group 2
and has its own file, `document-intake.md`; connector options are Step 12 and
have their own file, `connector-options.md`.

---

## Order, and why

Run in this order. It front-loads what can be read rather than asked, so the
user answers fewer questions.

| # | Group | Mostly read, or mostly asked |
|---|---|---|
| 1 | Systems | Asked by category, then the four supported connectors tested |
| 2 | Documents | Collected in bulk, classified, mined |
| 3 | Export folder and dropped files | Read, then confirmed one at a time |
| 4 | Time configuration | Asked, then tested |
| 5 | Vocabulary and report depth | Asked, short — or confirm-or-correct from documents |
| 6 | Sites | Asked, short |
| 7 | Capability profile and machining data | Asked, medium — mostly confirm-or-correct where a routing or asset register came in |
| 8 | Standards, clauses and approved suppliers | Collected as documents |
| 9 | Templates | Collected as files |
| 10 | Commercial rates | Asked, shown once for a yes, saved as confirmed in the plant profile unless set in the environment |

**Any question a Step 2 document already answered is asked as *confirm or
correct*, naming the file.** *"Your quality manual says AS9100 Rev D, certificate
expiring March 2027 — still right?"* Never ask the user to retype what they
just handed over.
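
The rule reduces to one branch per question. A minimal sketch, assuming each
mined value is stored with the file it came from; `Mined`, `phrase_question`
and the file name are hypothetical, not part of the plugin.

```python
from typing import NamedTuple, Optional


class Mined(NamedTuple):
    """Hypothetical: a value read from a Step 2 document."""
    value: str
    source_file: str


def phrase_question(open_question: str, mined: Optional[Mined]) -> str:
    """Hypothetical helper: ask openly only when no document has answered."""
    if mined is None:
        return open_question
    # Name the file and repeat its value, so the user never retypes it.
    return f"{mined.source_file} says {mined.value}. Still right?"


# "quality-manual.pdf" is an invented file name.
standard = Mined("AS9100 Rev D", "quality-manual.pdf")
print(phrase_question("Which standards are you certified to?", standard))
```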

Sites is group 6 rather than last because groups 4, 5 and 7 are site-scoped. Ask
whether there is more than one plant before capturing anything that varies by
plant.

---

## 1 — Systems

One open question per category. **Name no product as an option**: a list of
examples reads as the plugin's preference, while an open question gets the name
of what the person actually runs. Any name, or none, is accepted.

> *"First, what you run. What do you use for orders and invoicing?"*
>
> *"What do you use for design or CAD, if anything?"*
>
> *"What do you use for maintenance, if anything?"*
>
> *"And for documents and email?"*

**One of the four supported connectors** (Microsoft 365, Oracle NetSuite,
Infor M3, Autodesk Fusion) — test it now.

- **What is live, what is not.**
- **What it actually returns for this account.** Do not assume the standard
  schema. NetSuite in particular is heavily customised per customer, so read
  back the record types and a sample of fields that actually came through.
  For Infor M3, the test is `MNS150MI_GetUserData_CurrentUser`; read back the
  company, division, facility and warehouse it returns, and which of the calls
  in `../../../shared/erp-connectors.md` answer. Name the M3 data the plugin
  cannot get (standard cost, quote history) here, once.
- **Infor M3 is not Infor CloudSuite Industrial or Infor LN.** If the answer is
  just "Infor", ask which one. Only M3 is supported; the others are accepted by
  name, like any other unsupported system.
- **Not live** — quote its row in the setup-steps table word for word.
- **Do not pull business data during this step.** This is a reachability and
  shape check, not a data pull.

**Anything else** — accept the name as given and say what happens next, nothing
more:

> *"No supported connector for Limble. I'll run your maintenance data on exports
> for now and look at connector options at the end of setup."*

No search, no setup steps, no mention of `custom-connector` here. Step 12 does
that once, for every system at the same time.

Record each answer in the profile's `### Systems` section: the name, and one of
`live (supported)`, `live (custom)`, `file`, `none`.
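
One way to map an answer to a status, as a sketch. A system outside the four
supported connectors runs on exports (`file`) until `custom-connector` has
connected it, and only then is it `live (custom)`. The sketch expects the name
to have already been normalized to the full product name. `system_status` is a
hypothetical name.

```python
SUPPORTED = {"microsoft 365", "oracle netsuite", "infor m3", "autodesk fusion"}


def system_status(name: str, tested_live: bool = False) -> str:
    """Hypothetical helper: the status to record under `### Systems`."""
    key = name.strip().lower()
    if key in ("", "none"):
        return "none"
    if key == "infor":
        # "Infor" alone is ambiguous, so no status is recorded yet.
        raise ValueError("Ask which Infor product: only M3 is supported")
    if key in SUPPORTED:
        if not tested_live:
            raise ValueError("Not live: quote its row in the setup-steps table")
        return "live (supported)"
    # Anything else runs on exports for now, and becomes "live (custom)"
    # once `custom-connector` has connected it, not here.
    return "file"


print(system_status("Limble"))
print(system_status("Infor M3", tested_live=True))
```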

**Never connect anything on the user's behalf, and never take a credential in
conversation.** Credentials go into connector settings. Where a connector needs
an admin action the plant person cannot perform, say exactly what to ask for and
who to ask.

---

## 2 — Documents

See `document-intake.md` for the exact list, the skip tags for what a live
connector covers, classification before deep reading, and the guardrails on
what a mined value may and may not do.

---

## 3 — Export folder and dropped files

The plugin's data foundation is not "connect to the MES." It is a folder where
the plant's existing scheduled exports land, on a predictable path and cadence.

1. **Ask where the exports land.** "Your MES and inspection reports get dropped
   somewhere on SharePoint or OneDrive on a schedule. Where do they land?"
2. **List what is actually there.**
3. **Infer what each file is from its headers, then have the user confirm each
   one.** Never accept the inference alone. A misidentified file is worse than
   an unidentified one, because it will be joined to other data.
4. **Record the refresh cadence and coverage window per file.**
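
Steps 3 and 4 can be sketched by keeping the inference and the confirmation in
separate fields, so only a confirmed file reaches a join. The column names come
from the CMMS export spec in this group; which columns count as a signature,
and the names `ExportFile`, `infer_kinds` and `joinable`, are assumptions.

```python
import csv
import io
from dataclasses import dataclass
from typing import List, Optional

# Assumption: these column subsets are enough to suggest a file's kind.
SIGNATURES = {
    "cmms_maintenance": {"work_order_id", "asset_id", "opened_at"},
    "cmms_assets": {"asset_id", "make", "model", "install_date"},
}


@dataclass
class ExportFile:
    """Hypothetical record for one file in the export folder."""
    name: str
    inferred: List[str]
    confirmed_kind: Optional[str] = None  # set only from the user's answer
    cadence: str = ""
    window: str = ""


def infer_kinds(csv_text: str) -> List[str]:
    """Return every kind whose signature columns all appear in the header."""
    header = next(csv.reader(io.StringIO(csv_text)), [])
    columns = {column.strip().lower() for column in header}
    return sorted(k for k, needed in SIGNATURES.items() if needed <= columns)


def joinable(files: List[ExportFile]) -> List[str]:
    """Only confirmed files are joined, whatever the inference says."""
    return [f.name for f in files if f.confirmed_kind is not None]


text = "work_order_id,asset_id,status,opened_at\n"
dropped = ExportFile("export.csv", infer_kinds(text), cadence="manual")
print(dropped.inferred, joinable([dropped]))
```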

**A file dragged into the conversation is a valid first-run source.** Confirm it
the same way, one at a time, and record its cadence as **manual, not
scheduled**. Then say what that means in one line: *"That works today. The
morning pulse runs on its own overnight, so it needs this file landing on a
schedule or a live connector — here's the export spec for IT."*

### When the exports do not exist yet

Common, and not a dead end. Produce an export request specification the plant's
IT can implement without a follow-up call: exact fields with types and units,
file format and encoding, naming convention, landing path, cadence, the window
each file covers, and what to do about late or corrected records.

IT is far more willing to schedule a report than to issue credentials, so this is
frequently the fastest path to data in the whole build. It is also the path from
a manual, dragged-in file to a scheduled one.

### The maintenance export, specified

Where the plant's CMMS has no live connector, this is the spec to hand IT. It is
what `breakdown-diagnosis`, `daily-production-report` and `data-consolidate`
read in place of a CMMS connector.

| Field | Type | Unit / format | Required | Notes |
|---|---|---|---|---|
| `work_order_id` | text | — | yes | The CMMS's own ID, unchanged |
| `asset_id` | text | — | yes | The same asset ID the MES downtime export uses; if the two systems use different IDs, include a column for each |
| `asset_name` | text | — | yes | Plant's name for the machine |
| `type` | text | `corrective` / `preventive` / `inspection` | yes | Map the CMMS's own types; never leave blank |
| `status` | text | `open` / `in_progress` / `closed` | yes | |
| `opened_at` | timestamp | ISO 8601 **with offset** (`2026-09-08T06:12:00-04:00`) | yes | Naive timestamps break cross-system correlation |
| `closed_at` | timestamp | ISO 8601 with offset | when closed | Blank, never zero, while open |
| `failure_mode` | text | — | no | The CMMS's failure code or category |
| `close_out_note` | text | — | no | Free text, verbatim; `breakdown-diagnosis` mines it |
| `parts_used` | text | `part_no:qty;…` | no | |
| `labor_hours` | number | hours, decimal | no | |
| `pm_plan_id` | text | — | no | Which PM plan, for preventive work |
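
The table's rules can be checked row by row when the first file lands. A minimal
sketch, assuming `in_progress` counts as open for the `closed_at` rule;
`check_row`, its messages and the sample row are illustrative only.

```python
from datetime import datetime
from typing import Dict, List

REQUIRED = ("work_order_id", "asset_id", "asset_name", "type", "status", "opened_at")
TYPES = {"corrective", "preventive", "inspection"}
STATUSES = {"open", "in_progress", "closed"}


def has_offset(value: str) -> bool:
    """True only for a parseable timestamp that carries a UTC offset."""
    try:
        return datetime.fromisoformat(value).utcoffset() is not None
    except ValueError:
        return False


def check_row(row: Dict[str, str]) -> List[str]:
    """Hypothetical helper: list the ways one row departs from the spec."""
    problems = [f"{name}: required" for name in REQUIRED if not row.get(name)]
    if row.get("type") and row["type"] not in TYPES:
        problems.append("type: unmapped value")
    if row.get("status") and row["status"] not in STATUSES:
        problems.append("status: unmapped value")
    if row.get("opened_at") and not has_offset(row["opened_at"]):
        problems.append("opened_at: needs an offset")
    closed_at = row.get("closed_at") or ""
    if row.get("status") == "closed":
        if not has_offset(closed_at):
            problems.append("closed_at: needs a timestamp with an offset")
    elif closed_at:
        # Assumption: in_progress is treated as open. This also catches "0".
        problems.append("closed_at: must be blank while open")
    return problems


# Invented sample row.
sample = {
    "work_order_id": "WO-1", "asset_id": "A-1", "asset_name": "Mill 1",
    "type": "corrective", "status": "open",
    "opened_at": "2026-09-08T06:12:00-04:00", "closed_at": "",
}
print(check_row(sample))
```

Before Python 3.11, `datetime.fromisoformat` rejects a trailing `Z`, so a
numeric offset like the one in the table is the safer thing to ask IT for.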

- **Format:** CSV, UTF-8, header row, comma-delimited, quoted text fields.
- **Naming:** `cmms_maintenance_<YYYY-MM-DD>.csv`, dated the day of export.
- **Landing path:** the plant's export folder, beside the MES files.
- **Cadence:** nightly, landing by 02:00 local, or whatever the MES files use.
- **Window:** a rolling 90 days of `opened_at`, so a work order opened inside
  that window and then reopened or closed late is picked up on the next export.
- **Late or corrected records:** re-exported in full inside the window; the
  newest file wins on `work_order_id`.
- **Asset register:** a second file, `cmms_assets_<YYYY-MM-DD>.csv` — `asset_id`,
  `asset_name`, `work_center`, `cell`, `make`, `model`, `install_date` — weekly
  is enough.
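
The naming rule and the "newest file wins" rule work together: `YYYY-MM-DD`
names sort in date order, so later rows can simply overwrite earlier ones. A
sketch under that assumption; `merge_exports` is a hypothetical name and the
rows are invented and trimmed to two columns.

```python
import csv
import io
import re
from typing import Dict

NAME = re.compile(r"cmms_maintenance_\d{4}-\d{2}-\d{2}\.csv")


def merge_exports(files: Dict[str, str]) -> Dict[str, Dict[str, str]]:
    """Hypothetical helper: keep the newest row for each work_order_id."""
    latest: Dict[str, Dict[str, str]] = {}
    # Text order equals date order for these names, oldest first.
    for name in sorted(n for n in files if NAME.fullmatch(n)):
        for row in csv.DictReader(io.StringIO(files[name])):
            latest[row["work_order_id"]] = row
    return latest


# Invented file contents.
exports = {
    "cmms_maintenance_2026-09-09.csv": "work_order_id,status\nWO-1,closed\n",
    "cmms_maintenance_2026-09-08.csv": "work_order_id,status\nWO-1,open\nWO-2,open\n",
}
merged = merge_exports(exports)
print(merged["WO-1"]["status"])
```

A work order that has aged out of the 90-day window keeps its last exported
row, so a change made after that point is not seen.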

---

## 4 — Time configuration

See `time-config.md`. It covers per-source zones, shift pattern, production-day
boundary, cross-midnight attribution and the planned-production-time definition,
then the offset self-check.

---

## 5 — Vocabulary and report depth

Short, and it changes every output the plant ever reads.

> *"A couple of quick ones so my reports sound like your plant. Do you call it a
> job, a work order, or a traveler? And is it a cell, a line, or a work center?"*

Capture the plant's word for each of the six join keys and for its
organizational units. Canonical names are in
`../../data-consolidate/reference/join-keys.md`; the plant's words are the ones
displayed.

Where the plant's word collides with a build term, record both. **"Work order" is
the one that always collides**, because maintenance systems call repair tickets
work orders too.
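
Recording both terms lets a report stay unambiguous. The display rule, as a
sketch: show the plant's word alone, except that "work order" is never shown
bare; `join-keys.md` requires **production work order** or **maintenance work
order**. The keys below are hypothetical stand-ins, not the canonical names in
`join-keys.md`.

```python
from typing import Dict

WORK_ORDER_LABELS = {
    "production_job": "production work order",
    "maintenance_ticket": "maintenance work order",
}


def display_labels(vocab: Dict[str, str]) -> Dict[str, str]:
    """Hypothetical helper: map each key to the label a report would show."""
    return {
        # Never a bare "work order" or "WO".
        key: WORK_ORDER_LABELS[key] if word.lower() in ("work order", "wo") else word
        for key, word in vocab.items()
    }


# Hypothetical keys, mapped to the plant's own words.
labels = display_labels({
    "production_job": "work order",
    "maintenance_ticket": "work order",
    "org_unit": "cell",
})
print(labels)
```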

**Report depth**, one optional question:

> *"When I write up an NCR or an 8D, do you want the summary first with the
> detail behind it, or the full detail straight away?"*

Recorded as `summary-first` or `full`. Deferred means `full`.

---

## 6 — Sites

> *"Is this one plant, or several?"*

If several: get the names, and ask which is the default for a run that does not
name a site. Then ask groups 4, 5 and 7 per site, offering inheritance rather
than repeating the whole interview.

> *"Brantford — same vocabulary and capability as Fairview, or different? I only
> need the differences."*
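
Inheritance means storing only the differences and filling in the rest on read.
A minimal sketch, assuming flat settings and no inheritance cycles; the
`inherits` key, the setting names and their values are hypothetical.

```python
from typing import Dict


def resolve_site(sites: Dict[str, Dict[str, str]], name: str) -> Dict[str, str]:
    """Hypothetical helper: a site's own answers laid over its parent's."""
    site = sites[name]
    parent = site.get("inherits")
    base = resolve_site(sites, parent) if parent else {}
    own = {key: value for key, value in site.items() if key != "inherits"}
    return {**base, **own}  # the site's own value wins


# Hypothetical keys and values. Brantford records only what differs.
sites = {
    "Fairview": {"job_word": "traveler", "unit_word": "cell"},
    "Brantford": {"inherits": "Fairview", "unit_word": "line"},
}
print(resolve_site(sites, "Brantford"))
```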

---

## 7 — Capability profile and machining data

Feeds `customer-inquiry-intake`'s manufacturability check and bid/no-bid
recommendation. Ask in terms of what the plant can and cannot build, not as a
spec sheet.

- **Materials** routinely run, and any explicitly not run
- **Processes** available in-house, and what goes outside
- **Size envelope** — the largest thing that fits the machines
- **Tolerance capability** — the tightest tolerance demonstrated, by process. Ask
  for demonstrated, not aspirational; this number is the basis for declining work
- **Certifications held**, with expiry dates where relevant

Missing this group means bid/no-bid degrades to a constraint-free recommendation
and must say so. That is a real loss, so it is worth the five minutes.
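
To show why the demonstrated figure matters, here is a sketch of a tolerance
screen that says so when it has no profile to check against. It is not
`customer-inquiry-intake`'s actual logic; the function, its messages, the inch
unit and the numbers are assumptions.

```python
from typing import Dict, Optional


def screen_tolerance(process: str, required_in: float,
                     demonstrated: Optional[Dict[str, float]]) -> str:
    """Hypothetical helper. Tolerances are in inches; smaller is tighter."""
    if not demonstrated:
        return "constraint-free: no capability profile"
    if process not in demonstrated:
        return "unknown: nothing demonstrated for this process"
    if required_in < demonstrated[process]:
        return "tighter than demonstrated"
    return "within demonstrated capability"


profile = {"milling": 0.001}  # invented figure
print(screen_tolerance("milling", 0.0005, profile))
print(screen_tolerance("milling", 0.0005, None))
```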

### Machining data

Feeds `quote-build`'s hours ladder when a part has no current routing. Where a
routing export or asset register came in at Step 2 or 3, most of this is
*confirm or correct*.

> *"For quoting from drawings, I need a few shop-floor numbers. What kinds of
> machines do you have — saws, 3-axis mills, lathes — and which work centers
> and cells are they? Roughly how long is a typical setup on each, and how long
> does a tool change take?"*

- **Machine classes** — each class, its work centers and cell, setup hours and
  tool-change minutes. **Ask whether each figure was measured or is a best
  guess, and record `measured` or `assumed`.** An assumed figure is still
  used; it is named whenever it drives a variance.
- **Cutting data** — per material and tool class, surface speed (SFM) and chip
  load (inches per tooth), or the name of the plant's Fusion tool library if
  that is where they keep it. *"If you don't keep cutting data, that's fine —
  hours from a drawing will be labelled as library defaults until you do."*
  An estimator's ballpark is recorded as `assumed`, never as plant data.
- **Variance-flag threshold** — *"How far apart can two estimates of the same
  operation be before you want it flagged?"* Deferred means the 15% default,
  labelled as not plant-set.
- **Stale interval** — *"How old can a cost or an actual be before you'd stop
  trusting it?"* In days.
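
Surface speed and chip load are asked for because, with a tool's diameter and
tooth count, they give spindle speed and feed rate through the standard milling
formulas. A sketch of that arithmetic, which `quote-build`'s feature path also
uses (writing 12 ÷ π as 3.82); the function name and the sample figures are
invented.

```python
import math
from typing import Tuple


def speed_and_feed(sfm: float, chip_load_in: float,
                   diameter_in: float, teeth: int) -> Tuple[float, float]:
    """Hypothetical helper: return (rev/min, inches/min) for a milling tool."""
    # SFM is feet per minute; 12 converts to inches, pi * D is one revolution.
    rpm = sfm * 12 / (math.pi * diameter_in)
    feed = rpm * teeth * chip_load_in
    return rpm, feed


# Invented figures, which would be recorded as `assumed`.
rpm, feed = speed_and_feed(sfm=600, chip_load_in=0.004, diameter_in=0.5, teeth=3)
print(round(rpm), round(feed, 1))
```

Feed scales linearly with both inputs, so a ballpark that is 20% high on either
one makes the feed 20% high. That is why its `assumed` label has to travel with
it.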

Fields and format: `config-profile.md`, *Machining data*.
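
The variance threshold and the stale interval each drive one comparison. A
sketch: the gap is measured against the basis estimate, as (other − basis) ÷
basis, and is flagged when it is above the threshold; the function names are
hypothetical.

```python
from datetime import date
from typing import Optional, Tuple

DEFAULT_THRESHOLD = 0.15  # applies when the question is deferred


def variance_flag(basis: float, other: float,
                  threshold: Optional[float] = None) -> Tuple[bool, str]:
    """Hypothetical helper: (flagged, where the threshold came from)."""
    if threshold is None:
        limit, label = DEFAULT_THRESHOLD, "default threshold, not plant-set"
    else:
        limit, label = threshold, "plant-set"
    # The gap is relative to the basis estimate.
    gap = (other - basis) / basis
    return abs(gap) > limit, label


def is_stale(recorded: date, today: date, stale_days: int) -> bool:
    """Hypothetical helper: True once the value is older than the interval."""
    return (today - recorded).days > stale_days


# Invented figures.
print(variance_flag(2.0, 2.5))
print(is_stale(date(2026, 1, 1), date(2026, 9, 8), stale_days=180))
```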

---

## 8 — Standards, clauses and approved suppliers

- **Which standards the plant is certified to** — ISO 9001, AS9100, IATF 16949,
  with revision
- **Standard quality clauses** imposed on suppliers — material certs, first
  article inspection, PPAP submission level, right-of-access for audits
- **Standard commercial terms** — payment, freight, packaging, liability, tooling
  ownership
- **Approved suppliers, by commodity** — bar stock, castings, black oxide,
  heat treat. Where the ERP (NetSuite or Infor M3) is live, read the vendor
  list and ask only which are approved for what; the ERP holds vendors, not
  approvals.

Ask for the plant's existing standard clause list and approved supplier list as
documents rather than reconstructing them in conversation. They exist; somebody
in purchasing has them.
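
With both lists in hand, a vendor the ERP holds and the approved supplier list
does not mention is *not confirmed approved*. A sketch, assuming the
names match exactly across the two lists; the function and vendor names are
hypothetical.

```python
from typing import Dict, List, Set


def vendors_not_confirmed(erp_vendors: List[str],
                          approvals: Dict[str, Set[str]]) -> List[str]:
    """Hypothetical helper: ERP vendors not confirmed approved for any commodity."""
    approved = {name for names in approvals.values() for name in names}
    # Being in the ERP never implies approval.
    return sorted(set(erp_vendors) - approved)


# Invented vendor names.
approvals = {"bar stock": {"Vendor A"}, "heat treat": {"Vendor B"}}
print(vendors_not_confirmed(["Vendor A", "Vendor B", "Vendor C"], approvals))
```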

---

## 9 — Templates

> *"Send me one real example of each and I'll work out the shape from it — no need
> to describe them."*

Five documents, each plant-specific and often customer-program-specific:

| Template | Consumed by |
|---|---|
| NCR form | `ncr-writeup` |
| 8D format | `root-cause-capa` |
| Quote layout | `quote-build` |
| Supplier RFQ package | `supplier-quote-request` |
| Trade study memo | `trade-study-report` |

**Derive the structure from a real example, never from a generic version.** A
customer-required 8D has a contractual shape, and a plausible-looking substitute
is worse than an admitted gap.

Collect the templates whenever they are to hand, and let the user defer any of
them freely: a plant that hasn't run a trade study yet has no reason to produce
a trade study memo template on day one. Say that honestly rather than
implying urgency.

---

## 10 — Commercial rates

Labor rate, burden rate and margin rules are commercially sensitive; downtime
cost per hour is derived from them and inherits the same handling. Capture
the actual values — this group is asked for real, not as a pointer to who
holds them. The storage rule is `../../../shared/secret-config.md`.

Check the four `MFG_*` variables by name first, without printing them. Any
that is set is recorded as *set in environment* and not asked. Ask for the
rest:

> *"Last one, and this one's sensitive. Do you have your labor rate and
> burden rate to hand? I'll save them in the plant profile, so quotes and the
> morning report can use them without asking again. Anyone at the plant who
> can see this plugin's memory can read that profile, and the numbers never
> go on a customer quote. If you'd rather keep them out of the profile
> entirely, your IT team can set them as environment variables instead."*
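
The environment check that precedes this question reports a status per name and
never a value. A minimal sketch, using the four variable names.

```python
import os
from typing import Dict, Iterable, Mapping


def env_status(names: Iterable[str],
               env: Mapping[str, str] = os.environ) -> Dict[str, str]:
    """Hypothetical helper: a status for each name, with no values returned."""
    return {
        name: "set in environment" if name in env else "ask"
        for name in names
    }


print(env_status([
    "MFG_LABOR_RATE",
    "MFG_BURDEN_RATE",
    "MFG_MARGIN_RULES",
    "MFG_DOWNTIME_COST_PER_HOUR",
]))
```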

Then margin, in plain words — never ask anyone to write JSON:

> *"What margin do you usually quote at? And is there any customer, or any
> kind of job — prototypes, rush work — where it's different?"*

Record the answer as a `default` plus `by_customer` and `by_job_type`
overrides, in the shape of `MFG_MARGIN_RULES`. A rule that does not fit that
shape ("depends on the job") is recorded as said and goes on the gaps list.
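
A sketch of that shape. The three key names are the ones above, each margin is
a fraction of price, and every number and name is invented.

```python
# Invented values, written as fractions of price.
rules = {
    "default": 0.30,
    "by_customer": {"Example Customer": 0.25},
    "by_job_type": {"prototype": 0.40},
}
print(rules)
```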

Then downtime:

> *"And a figure for what an hour of downtime costs you — that's the one that
> makes the morning report price a stoppage in dollars rather than minutes."*

Four values, not three. **Downtime cost per hour is asked, never derived.**
Deriving it from labor and burden understates it — it omits lost contribution
and the cost of the missed commitment — and the plant's own figure is the one
they will defend in a production meeting. If they don't have one, that is a
placeholder and a gaps-list row like any other.
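
As a sketch of what the figure is used for: the function below takes the
plant's own cost per hour and has no labor or burden input, so it cannot derive
one. When no figure is set, it reports minutes and hours and names the rate and
both ways to set it; the wording and the sample number are invented.

```python
from typing import Optional


def stoppage_line(minutes: int, cost_per_hour: Optional[float]) -> str:
    """Hypothetical helper: one line for an internal report."""
    if cost_per_hour is None:
        # Report minutes and hours rather than derive a cost.
        return (
            f"{minutes} min ({minutes / 60:.2f} h); downtime cost per hour not set - "
            "set MFG_DOWNTIME_COST_PER_HOUR or confirm it in the plant profile"
        )
    return f"{minutes} min, ${minutes / 60 * cost_per_hour:,.0f}"


print(stoppage_line(45, 1200.0))  # invented cost per hour
print(stoppage_line(45, None))
```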

**Ask who is giving the rates** if they haven't said: *"And who should I put
down as the source for these?"* Every confirmed rate carries that name and
the date. Never infer the name.

**Show the values once, for a check.** The approval draft carries a section
headed *Commercial rates — internal, check these before you say yes*, with
each rate's value. That section is the only place in the conversation the
values are restated; the question asking for the yes, the confirmation after
the write and everything else name the rates without their values. The rates
are written only on an explicit yes, as **confirmed**, with the name and the
date.

Sensitivity here is about **storage and audience, not secrecy from every
consumer.** These values are usable and displayable in internal artifacts
(`quote-build`'s cost-basis sheet, priced downtime in the morning report),
but never in a customer-facing artifact, the readable setup summary, the config
profile page, the gaps list, sample data, or logs. After the write, confirm by
name ("labor rate is confirmed in the plant profile"), not by value.
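
The audience rule fits an allowlist: a value is shown only where it is
explicitly permitted, and any other destination gets the name alone. A sketch;
the destination identifiers, `render_rate` and the sample value are
hypothetical.

```python
# Hypothetical identifiers for the places a value may appear.
VALUE_ALLOWED = {"approval_draft_rates", "cost_basis_sheet", "morning_report"}


def render_rate(name: str, value: float, destination: str) -> str:
    """Hypothetical helper: include the value only for an allowed destination."""
    if destination in VALUE_ALLOWED:
        return f"{name}: {value:.2f}"
    # Unlisted destinations (customer quote, gaps list, logs) get the name only.
    return name


print(render_rate("labor rate", 50.0, "gaps_list"))  # invented value
```

An allowlist fails safe: a new kind of output shows no value until someone adds
it to the list on purpose.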

**Credentials are never taken this way.** If someone pastes a token,
password or API key in the middle of this group, it is refused and never
repeated, per `../../../shared/secret-config.md`.

**Scrap costing basis is not one of the four rates, and it is asked only when
NetSuite cannot supply it.** It's internal-only but not confidential in the
same way, because it already sits in the ERP. If the NetSuite connector is
live, read the basis directly from it at this point in the interview, not
during Step 1's reachability check, which never pulls business data. "Standard
cost from NetSuite" is a method, not a rate, and the connector is the source of
truth for which method the plant actually uses. Infor M3 does not give
standard cost to this plugin (`../../../shared/erp-connectors.md`), so with M3
the basis is asked, as with any unconnected ERP. Wherever NetSuite isn't
connected, ask for it here as a plain (non-sensitive) config value, and record
which source supplied it.

Expect "I'd have to ask" throughout this group. That is a complete answer:
record a marked placeholder with its assumption and put it on the gaps
list, naming the rate, never its value. When the real value arrives later
("update our labor rate"), it becomes confirmed and drops off the gaps list.
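
The path from placeholder to confirmed can be sketched as a small record with
two guards: an explicit yes and a named source. The `Rate` fields, the function
names and the sample values are assumptions, not the profile's actual format.

```python
from dataclasses import dataclass, field, replace
from datetime import date
from typing import List, Optional


@dataclass(frozen=True)
class Rate:
    """Hypothetical record for one commercial rate."""
    name: str
    value: float = field(repr=False)  # kept out of repr(), and so out of logs of it
    state: str = "placeholder"
    assumption: str = ""
    source_name: str = ""
    confirmed_on: Optional[date] = None


def confirm(rate: Rate, value: float, source_name: str,
            on: date, explicit_yes: bool) -> Rate:
    """Return a confirmed copy, or refuse if either guard fails."""
    if not explicit_yes:
        raise ValueError(f"{rate.name}: needs an explicit yes")
    if not source_name.strip():
        raise ValueError(f"{rate.name}: ask who is giving the rate")
    return replace(rate, value=value, state="confirmed", assumption="",
                   source_name=source_name, confirmed_on=on)


def gaps(rates: List[Rate]) -> List[str]:
    """Names only: the gaps list never carries a value."""
    return [rate.name for rate in rates if rate.state != "confirmed"]


# Invented values and source name.
labor = Rate("labor rate", 50.0, assumption="ballpark from the estimator")
updated = confirm(labor, 52.0, "Example Person", date(2026, 9, 8), True)
print(gaps([labor]), gaps([updated]))
```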
