# The time interview and the offset self-check

**Cross-system timestamp alignment and shift-boundary definition are the
highest-risk correctness issues in this build.** This is the only place they get
established, which is why they have a file of their own rather than three
paragraphs in the skill body.

Everything here lands in the `## Plant context` source clock table and the site
blocks, per `config-profile.md`.

---

## Why it is the highest risk

A misaligned timestamp is a hole that looks like a value. Nothing errors. The
data is present, well-formed and wrong by an hour, and every downstream
correlation inherits the error while looking perfectly reasonable.
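
A minimal sketch of how quiet the failure is, assuming a hypothetical plant at a
fixed UTC+1 whose historian writes bare UTC and whose maintenance record writes
bare local time. The events and times are invented for illustration.

```python
from datetime import datetime, timedelta, timezone

# Assumption: hypothetical plant at a fixed UTC+1 (no DST, to keep it simple).
PLANT_ZONE = timezone(timedelta(hours=1))

# Hypothetical events. Both exports omit the zone.
spike = datetime(2024, 1, 15, 9, 40)  # historian reading, really UTC
fault = datetime(2024, 1, 15, 10, 0)  # maintenance record, really plant local

# Subtracting the bare values raises no error and looks plausible.
naive_gap = fault - spike

# Attaching each source's real zone first gives the true ordering.
true_gap = fault.replace(tzinfo=PLANT_ZONE) - spike.replace(tzinfo=timezone.utc)

print(naive_gap.total_seconds() / 60)  # 20.0: spike appears to precede the fault
print(true_gap.total_seconds() / 60)   # -40.0: spike actually follows the fault
```

One hour of misalignment is enough to reverse the order of the two events, so a
symptom reads as a cause.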

Two concrete consequences already written into the plugin:

- **`root-cause-capa`** aligns sensor, inspection, production and maintenance
  data onto one timeline around an event. If the clocks are off, it produces a
  spurious correlation, presents it confidently, and closes an investigation on
  the wrong cause.
- **`daily-production-report`** computes availability against planned production
  time. If the shift boundary is wrong, every overall equipment effectiveness
  (OEE) figure is wrong. OEE is the number everyone in operations knows by heart,
  so a wrong one destroys trust in the whole report.

---

## Part 1 — Per-source clocks

Ask this **per data source**, not once for the plant. Different systems record
time differently and a plant person will not have thought about it, so ask
concretely rather than abstractly.

For each source in the export folder and each live connector:

1. **What timezone are this system's timestamps in?** Offer the plant's local
   zone as the likely answer, but do not assume it. Historians and cloud systems
   are frequently UTC.
2. **Does the timestamp carry its zone, or is it bare?** A bare local time is
   "naive" and cannot be safely compared to anything until the zone is declared.
   The practical test: open one file and look at whether the timestamp has an
   offset or a zone suffix on it.

Record both answers per source. A naive source with a declared zone is workable;
a naive source with an undeclared zone is a gap that blocks downstream skills
(see "What blocks and what defers").
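
The two answers combine into one status per source. A minimal sketch, assuming
the export uses ISO 8601 timestamps; the function name and status labels are
hypothetical, and other timestamp formats would need their own parser.

```python
from datetime import datetime
from typing import Optional


def clock_status(sample: str, declared_zone: Optional[str]) -> str:
    """Hypothetical helper: classify a source from one sample timestamp."""
    # Assumption: ISO 8601 input. Python before 3.11 rejects a trailing "Z",
    # so rewrite it as an explicit offset.
    if sample.endswith("Z"):
        sample = sample[:-1] + "+00:00"
    if datetime.fromisoformat(sample).tzinfo is not None:
        return "aware"  # the timestamp carries its own offset
    # Bare timestamp: usable only if someone declared the zone.
    return "naive-declared" if declared_zone else "naive-undeclared"


print(clock_status("2024-03-04T06:00:00Z", None))              # aware
print(clock_status("2024-03-04 06:00:00", "America/Chicago"))  # naive-declared
print(clock_status("2024-03-04 06:00:00", None))               # naive-undeclared
```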

**Do not infer a zone from a system's default setting.** The default is the zone
the account was created in, not necessarily the zone the data was recorded in.

---

## Part 2 — Shift and day definition

Four questions, per site. These are the ones a supervisor answers instantly and
an engineer guesses wrong.

1. **What is the shift pattern?** Two or three 8-hour shifts, two 12-hour shifts,
   4-on-4-off, or something else. Get the actual clock start times, not just the
   count.
2. **When does the production day start?** Often the start of first shift, not
   midnight. This is the single most consequential answer here, because it
   decides which day every number belongs to.
3. **A shift that crosses midnight — which day does it belong to?** The day it
   started, or the day it ended. There is no universal convention and both are in
   use. Getting it wrong moves a whole shift of output to the wrong day, which
   makes the day look bad and the next day look good.
4. **What counts as planned production time?** Scheduled shift hours, minus what
   — planned maintenance windows, breaks, scheduled changeovers? This is the
   denominator of OEE availability, so its definition decides whether 62% is a
   maintenance problem or a definitional artifact.
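
Questions 2 and 3 can be sketched as two small date rules. This assumes the
timestamps are already in the site's local time and that a production day is
named after the calendar date it starts on; the function names, the 06:00 start
and the 22:00 to 06:00 night shift are hypothetical.

```python
from datetime import date, datetime, time, timedelta


def production_day(event: datetime, day_start: time) -> date:
    """Hypothetical helper for question 2. Assumes site-local time."""
    # Anything before the day start still belongs to the previous day.
    if event.time() < day_start:
        return event.date() - timedelta(days=1)
    return event.date()


def shift_day(start: datetime, end: datetime, convention: str) -> date:
    """Hypothetical helper for question 3."""
    if convention == "started":
        return start.date()
    if convention == "ended":
        # Use the last instant worked, so a shift ending exactly at midnight
        # is not pushed onto the next day.
        return (end - timedelta(microseconds=1)).date()
    raise ValueError("convention must be declared; there is no safe default")


event = datetime(2024, 3, 5, 2, 30)
print(production_day(event, time(6, 0)))  # 2024-03-04
print(production_day(event, time(0, 0)))  # 2024-03-05

night = (datetime(2024, 3, 4, 22, 0), datetime(2024, 3, 5, 6, 0))
print(shift_day(*night, "started"))  # 2024-03-04
print(shift_day(*night, "ended"))    # 2024-03-05
```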

Where the plant runs more than one site, ask per site. Do not carry one site's
answers to another silently; `config-profile.md` explains the inheritance rule.
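
Question 4 shows why the answers cannot be carried across sites. A minimal
sketch, assuming availability is run time divided by planned production time;
the minutes and the two site definitions are invented for illustration.

```python
def availability(run_min: float, scheduled_min: float, excluded_min: float) -> float:
    """Hypothetical helper: run time over planned production time."""
    planned_min = scheduled_min - excluded_min
    if planned_min <= 0:
        raise ValueError("planned production time must be positive")
    return run_min / planned_min


# Assumption: one 8-hour shift in which the line ran for 300 minutes.
RUN, SCHEDULED = 300, 480

# Hypothetical site A excludes nothing from the scheduled hours.
site_a = availability(RUN, SCHEDULED, excluded_min=0)

# Hypothetical site B excludes breaks (30), changeovers (45), maintenance (45).
site_b = availability(RUN, SCHEDULED, excluded_min=30 + 45 + 45)

print(f"{site_a:.1%}")  # 62.5%
print(f"{site_b:.1%}")  # 83.3%
```

The line behaved identically in both cases. Only the denominator changed.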

---

## Part 3 — The offset self-check

**This is the point of the whole interview.** A declared configuration is a
claim. This step tests it against the data.

The procedure:

1. **Find one event recorded in two systems.** For example: a production work
   order with a completion timestamp in both the ERP and the MES export, a
   downtime event in both the maintenance record and the historian window, or a
   shipment in both the ERP and the planning export.
2. **Convert both timestamps into a single zone** using the declarations from
   Part 1.
3. **Compare them.** They should agree to within the systems' own recording
   granularity.
4. **Report the observed skew**, whether or not it is zero. A zero result is a
   confirmed configuration, which is worth saying out loud.
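
Steps 2 to 4 can be sketched as a conversion to UTC followed by a subtraction.
This assumes Python 3.9 or later with time zone data available, and declarations
recorded as IANA zone names; the helper names, zones and timestamps are
hypothetical.

```python
from datetime import datetime, timedelta, timezone
from zoneinfo import ZoneInfo


def to_utc(stamp: datetime, declared_zone: str) -> datetime:
    """Hypothetical helper for step 2. Assumes an IANA zone name."""
    if stamp.tzinfo is None:
        # Naive source: attach the zone declared in Part 1.
        stamp = stamp.replace(tzinfo=ZoneInfo(declared_zone))
    return stamp.astimezone(timezone.utc)


def observed_skew(a: datetime, zone_a: str, b: datetime, zone_b: str) -> timedelta:
    """Step 3. A positive result means source a reads ahead of source b."""
    return to_utc(a, zone_a) - to_utc(b, zone_b)


# Hypothetical work order completion recorded in two systems.
mes = datetime(2024, 7, 10, 15, 0)                       # naive, declared local
erp = datetime(2024, 7, 10, 19, 0, tzinfo=timezone.utc)  # carries its zone

skew = observed_skew(mes, "America/Chicago", erp, "UTC")
print(skew)  # 1:00:00
```

Avoid test events that fall in the hour repeated when clocks go back. A bare
local time in that hour maps to two different instants, so the skew it produces
is itself ambiguous.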

### Reading the result

| Observed | What it means | What to do |
|---|---|---|
| Zero, or within recording granularity | The declared config is consistent with the data | Record it as checked, with the date |
| A whole-hour offset | A timezone declaration is wrong, or a naive source was assigned the wrong zone | Re-ask Part 1 for the source in question |
| A whole-hour offset that matches a DST transition | A source is recording standard time year-round, or converting inconsistently | Record the skew and flag it; this one recurs twice a year |
| Minutes, not hours | Genuine clock drift on a machine or server | Report it to the plant's IT. This is a real finding |
| Cannot be tested — no shared event | The config is declared but unverified | Record as unverified and put it on the gaps list |
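
One way to apply the table mechanically, as a sketch. A single event cannot
separate a wrong zone from a DST problem, so this version takes an optional
second skew measured on the other side of a transition. The function name and
labels are hypothetical, and it assumes whole-hour zone offsets and a one-hour
DST shift.

```python
from datetime import timedelta
from typing import Optional

HOUR = timedelta(hours=1)  # assumption: whole-hour zones, one-hour DST shift


def read_skew(
    skew: Optional[timedelta],
    granularity: timedelta,
    skew_across_dst: Optional[timedelta] = None,
) -> str:
    """Hypothetical helper: map an observed skew to a row of the table."""
    if skew is None:
        return "unverified"  # no shared event to test
    if skew_across_dst is not None:
        change = abs(skew - skew_across_dst)
        # Two measurements, so allow twice the recording granularity.
        if abs(change - HOUR) <= 2 * granularity:
            return "dst"
    if abs(skew) <= granularity:
        return "consistent"
    remainder = abs(skew) % HOUR
    if min(remainder, HOUR - remainder) <= granularity:
        return "wrong-zone"  # close to a whole number of hours
    return "drift"


minute = timedelta(minutes=1)
print(read_skew(timedelta(seconds=20), minute))  # consistent
print(read_skew(HOUR, minute))                   # wrong-zone
print(read_skew(-HOUR, minute, timedelta(0)))    # dst
print(read_skew(7 * minute, minute))             # drift
print(read_skew(None, minute))                   # unverified
```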

### When the user insists the config is right

**Report the skew; do not override it.** The observed data is evidence and the
declaration is a claim. A real clock drift is worth surfacing to their IT, and
overriding the measurement to match the assertion throws away the only signal
there is.

Say it plainly and without argument:

> *"Your MES export reads one hour ahead of NetSuite on the same work order
> completion. I've recorded both declarations as you gave them and flagged the
> skew, so anything that correlates these two sources will say the alignment is
> unverified. Worth having IT check the MES server clock."*

---

## What blocks and what defers

Consistent with the skill's rule that setup never blocks:

- **Deferrable:** an untested offset, a missing planned-production-time
  definition, a second site's shift pattern. All go on the gaps list with the
  affected skills named.
- **Effectively blocking downstream, not here:** a naive source with no declared
  zone. Setup completes, but per `../../../shared/absent-is-not-zero.md` any skill
  asked to correlate that source refuses and reports the alignment gap instead of
  producing a correlation nobody can trust.

The distinction matters. Onboarding does not stop. The skill that would produce a
wrong answer does.
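
A minimal sketch of that split: the same check produces a list during onboarding
and a refusal downstream. The record shape, source names, function names and
exception are hypothetical, not the plugin's actual interface.

```python
from typing import Dict, Iterable, List


class AlignmentGap(Exception):
    """Hypothetical: raised instead of returning an untrustworthy correlation."""


def undeclared(sources: Dict[str, dict], names: Iterable[str]) -> List[str]:
    # Assumption: each record holds "naive" (bool) and "zone" (str or None).
    return [n for n in names if sources[n]["naive"] and not sources[n]["zone"]]


def onboarding_gaps(sources: Dict[str, dict]) -> List[str]:
    """Onboarding records the gap and carries on."""
    return undeclared(sources, sources.keys())


def require_alignment(sources: Dict[str, dict], names: Iterable[str]) -> None:
    """A correlating skill stops if any source it needs has no declared zone."""
    missing = undeclared(sources, names)
    if missing:
        raise AlignmentGap(f"no declared zone for: {', '.join(missing)}")


sources = {
    "erp": {"naive": False, "zone": None},
    "historian": {"naive": True, "zone": "UTC"},
    "mes": {"naive": True, "zone": None},
}

print(onboarding_gaps(sources))  # ['mes']
require_alignment(sources, ["erp", "historian"])  # passes silently
try:
    require_alignment(sources, ["erp", "mes"])
except AlignmentGap as gap:
    print(gap)  # no declared zone for: mes
```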
