---
name: quote-build
description: "Produces the make-to-order quote from the intake form, comparable prior jobs and cost history, with every number traced to where it came from — material at the price actually paid on a named purchase order, machine hours per operation from a labelled ladder (current routing, closed-job actuals, the confirmed design, first principles) with setup and run kept apart, setup re-amortized at each quantity break, and margin on its own line. Checks the promised date against real shop load before committing to it. Revises in place when a customer counters, preserving what changed and why. Use when someone says \"build the quote,\" \"price this job,\" \"what should we charge,\" \"quote this RFQ,\" or \"the customer came back on price.\""
compatibility: "Requires none. Reads NetSuite or Infor M3 (or any ERP mapped into the dataset) for standard cost, actual cost on closed work orders and purchase prices, Microsoft 365 for prior quotes and templates, a planning export for shop load, and Autodesk Fusion for CAM-derived hours where connected. Runs on the intake form and pasted cost figures with no connector. Reads rates from an MFG_* variable or the plant profile, never asking each run. The quote uses the plant's own template."
---

# Quote Build

Pricing a make-to-order job means building up a cost and then applying
commercial judgment. Every job is priced fresh, which is why quoting is slow,
expert work and why the estimator is usually the bottleneck.

**The cost basis is shown, always.** A quote that says *$14,720* is useless. One
that says *$14,720, of which $6,100 is material at the price we paid on PO-8841
in June, plus 8% scrap* is defensible.

**Quick start**

```
→ Load the intake form. Lines with no quantity or no material are skipped; quote the rest and list what's blocked
→ Find comparables; show what made each one comparable AND how this job differs
→ Flag capability BEFORE pricing. Then hours per op from the ladder: routing → actuals → confirmed design → first principles
→ Setup and run separate at every rung. A superseded routing is shown, never priced. probable_standard never outranks rung 3
→ Build up the cost: material, labor, machine, setup, outside processing, tooling
→ Resolve rates: MFG_* variable, then the plant profile. Never asked in the run, never invented
→ Re-amortize setup at every quantity break
→ Margin on its own line. Never buried
→ Check the promised date against real shop load. Never quote a date blind
→ Assemble the customer quote AND the internal cost-basis sheet. No hours, ranges, rates, paths or basis labels in the customer quote
→ On a counter: revise in place with a change record. Never a second quote, never reopen CAD
```

---

## Inputs

**First, find the plant setup:** from the task's own folder (never `cd` into
the plugin), run
`python3 -I <this skill's folder>/../../shared/scripts/plant_setup.py find`.
Complete its `setup_page_first` step, then read the profile at `profile_path`
and any rate at `rates_path`, per `../../shared/replies.md`.

| Input | Source | Form |
|---|---|---|
| The intake form | `customer-inquiry-intake` | `../../shared/contracts/intake-form.md` |
| Consolidated dataset, including `routings` and `operation_actuals` (v4) | `data-consolidate` | `../../shared/contracts/consolidated-dataset.md` |
| Geometry estimate, per line | `rfq-to-quote` step 7, or typed by the estimator | `../../shared/contracts/geometry-estimate.md` |
| Machine classes, cutting data, variance threshold | `### Machining data` in the `## Plant context` block | Config |
| Standard cost and item master | The ERP (NetSuite or Infor M3), each cost read from the field the profile's cost map names (`../onboarding/reference/erp-scope.md`); a field equal to the sell price is never a cost. Infor M3 gives no standard cost: last purchase price first, per `../../shared/erp-connectors.md` | Connector |
| Actual cost on prior jobs | `production_work_orders` actual-cost columns in the dataset (v6): NetSuite closed work orders, Infor M3 work order operations, or any ERP `custom-connector` mapped | Dataset |
| Recent material purchase prices | ERP purchase orders | Connector |
| Awarded supplier bid for an outside process, with its selection record | `supplier-quote-request`, when this quote started the sourcing event | `../../shared/contracts/supplier-bid.md` |
| Prior quotes for this customer or part | M365 documents, NetSuite. Infor M3: documents only | Documents and connector |
| Labor, burden and margin rates | `MFG_*` variable, else the plant profile — see below | Config |
| Shop schedule and load | Planning export to the M365 folder | CSV/XLSX |

**Rates are resolved, not asked for each run**, in the order set by
`../../shared/secret-config.md`, *Resolving a rate*, and no other:

1. `MFG_LABOR_RATE`, `MFG_BURDEN_RATE`, `MFG_MARGIN_RULES`, checked by name,
   never printed. These win; a stored value for the same rate is **never
   printed anywhere**, only named as also held.
2. A **confirmed** rate in the `## Plant rates` file at `rates_path` (an older
   profile: its `### Commercial rates`). Price on it with no label.
3. A **placeholder** in the same place. Price on it and label it as Step 4
   describes.
4. Nothing. **Block the lines it feeds** and name them; the rest is still
   produced.

A resolved rate is shown on the internal cost-basis sheet, never on the
customer-facing quote.

**A rate typed into this run is not used**: say it is not on file, do not
repeat the number, and offer `onboarding`'s "update our labour rate", which
saves it with a name and date for every quote after this one.
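
The resolution order can be sketched as below. This is a minimal sketch: the
function name, the `Rate` tuple and the keys each rates-file line is read into
(`status`, `value`, `by`, `date`) are the example's own, and
`../../shared/secret-config.md` remains the authority.

```python
import os
from typing import NamedTuple, Optional

ENV_NAMES = {
    "labor": "MFG_LABOR_RATE",
    "burden": "MFG_BURDEN_RATE",
    "margin": "MFG_MARGIN_RULES",
}
PLACEHOLDER_LABEL = "placeholder rate \u2014 not confirmed"


class Rate(NamedTuple):  # hypothetical result type
    value: str
    source: str
    label: Optional[str]
    also_held: bool  # True when a stored value exists but the variable won


def resolve_rate(name, stored, env=os.environ) -> Optional[Rate]:
    """Return the rate to price on, or None to block the lines it feeds."""
    env_name = ENV_NAMES[name]
    entry = stored.get(name)  # example keys: status, value, by, date
    if env.get(env_name):
        # The stored value is not copied into the result, only named as also held.
        held = bool(entry) and entry["status"] in ("confirmed", "placeholder")
        return Rate(env[env_name], env_name, None, held)
    if entry and entry["status"] == "confirmed":
        source = f"plant profile, confirmed by {entry['by']} on {entry['date']}"
        return Rate(entry["value"], source, None, False)
    if entry and entry["status"] == "placeholder":
        return Rate(entry["value"], "plant profile, placeholder",
                    PLACEHOLDER_LABEL, False)
    return None
```

The function takes no argument for a rate typed into the run, so such a value
has no route into the price.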

---

## Workflow

### Step 1 — Load the intake form

**Refuse to proceed on line items with no quantity or no material.** Quote the
rest and list what is blocked and why.

A 40-line RFQ with one underspecified item produces 39 prices and one question,
not silence.
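
A minimal sketch of that split, assuming each line is a dict. `line_no`,
`quantities` and `material` are the intake form's fields; the function name is
illustrative.

```python
def split_lines(lines):
    """Separate quotable lines from blocked ones, keeping the reason."""
    quotable, blocked = [], []
    for line in lines:
        missing = [f for f in ("quantities", "material") if not line.get(f)]
        if missing:
            blocked.append((line["line_no"], missing))
        else:
            quotable.append(line)
    return quotable, blocked
```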

**Read the commercial terms** — payment, freight, packaging, liability. Where
the intake form states one, carry it into the quote as given. Where one is
null, quote against the plant's standard for that term, name the assumption on
the exclusions list, and keep the missing-register row — do not fill it in
silently. Where `customer-inquiry-intake` flagged a stated term as clashing
with the plant's standard, carry that flag onto the exclusions list too; it
does not resolve itself by arriving here.

**Block on missing provenance.** Where `field_sources` is absent from the
intake form, block — without provenance the estimator cannot verify a number
against the package, and a quote built on an unsourced field is a quote no
one can defend.

**Where `quantities` has only one entry but the customer's ambiguous register
shows breaks were requested**, quote what is there and state plainly that the
breaks were not captured — never invent the missing quantity points.

**Where `ambiguous_register` carries an entry on a field the quote depends
on**, quote against one value, name which, and state the other explicitly
rather than silently picking one — the same discipline the intake form itself
applies to a customer's conflicting statements.

**Where `recommendation` is `no_bid`**, it is a recommendation, not a
decision. Proceed only if the estimator says to, and say so in the quote's
assumptions when you do.

**Read the decision from `bid_decision_state` and each line's
`line_bid_decision`, never from context.** `declined` blocks the inquiry, or
that line, which is listed as not quoted by the estimator's decision; reopening
it is a new decision. `draft`, or a set `bid_decision_reset`, means no ruling
covers it: quote only if told to in the run, and record on the quote that it
proceeded on an unconfirmed recommendation.

**`inquiry_state` is a different axis, and reading it as a decision is the
error to avoid.** `superseded` blocks — a later revision exists, quote that one.
`stale` does **not** block and never means declined: it means the customer went
quiet on open questions. Quote with exclusions naming those questions, or do not
quote — but never treat the silence as a no.

**Where `recommendation_provisional` is true**, answers were still outstanding
when this was scored. Quote if the estimator says to, and carry the outstanding
questions onto the assumptions list — they are precisely what the price rests
on. Where `hard_disqualifier_stopped` is true, the plant cannot build this as
specified: quote only on an explicit override, with the disqualifying constraint
on the exclusions list.
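
The intake states above can be read in one pass. This is a sketch under stated
assumptions: the field names come from the intake form, but placing them all at
form level (except `line_bid_decision`), the three outcomes and the two flags
for the estimator's say-so are illustrative.

```python
def line_gate(form, line, told_to_quote=False, override=False):
    """Return ("block" | "hold" | "quote", notes) for one intake line."""
    states = {form.get("bid_decision_state"), line.get("line_bid_decision")}

    # Hard blocks: nothing said in the run lifts these.
    if "field_sources" not in form:
        return "block", ["no provenance"]
    if form.get("inquiry_state") == "superseded":
        return "block", ["quote the later revision"]
    if "declined" in states:
        return "block", ["not quoted by the estimator's decision"]

    notes = []
    if form.get("hard_disqualifier_stopped"):
        if not override:
            return "hold", ["needs an explicit override"]
        notes.append("exclusions: disqualifying constraint")

    # Soft holds: lifted by the estimator (one assumed flag), always recorded.
    soft = []
    if "draft" in states or form.get("bid_decision_reset"):
        soft.append("proceeded on an unconfirmed recommendation")
    if form.get("recommendation") == "no_bid":
        soft.append("assumptions: quoted against a no_bid recommendation")
    if form.get("recommendation_provisional"):
        soft.append("assumptions: outstanding questions")
    if soft and not told_to_quote:
        return "hold", ["needs the estimator's say-so"]
    notes += soft

    # stale adds exclusions; it never blocks and never means declined.
    if form.get("inquiry_state") == "stale":
        notes.append("exclusions: open questions")
    return "quote", notes
```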

**Read the geometry estimate's `approval.status` the same way.** `confirmed`
means the estimator passed Gate 3 on this model, tolerance reading and
operation list. **`draft` is unconfirmed: no hours derived from it reach a
quote** unless the estimator says so in this run — then the internal sheet
records who said so and that the model was unconfirmed. A
`drawing_revision_priced_to` that differs from the intake line's `revision`
blocks: that estimate describes a different part.
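
A minimal sketch of that reading, assuming the estimate and the line are dicts.
The function name, its outcomes and the `approved_by` parameter are
illustrative; the revision is checked first so no say-so can lift it.

```python
def geometry_hours_status(estimate, line, approved_by=None):
    """Decide whether hours from a geometry estimate may reach the quote."""
    if estimate["drawing_revision_priced_to"] != line["revision"]:
        return "block", "estimate is for a different revision"
    status = estimate["approval"]["status"]
    if status == "confirmed":
        return "use", None
    if status == "draft" and approved_by:  # approved_by: hypothetical name
        # This note goes on the internal sheet.
        return "use", f"model unconfirmed; used on the say-so of {approved_by}"
    return "withhold", "unconfirmed: no hours from this estimate"
```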

**In Chain 1, a line with no geometry estimate needs Gate 3 too.** This applies
where `rfq-to-quote` is running or an intake form was loaded (saved earlier or
not, whatever its bid decision), and no Gate 3 entry names this line at this
revision. Show the line's operation list and tolerance reading and stop for the
estimator's yes, with no hours or price computed for that line in that turn. A
yes to the bid is not this yes. Record the yes in `gates_passed`; where the line
has no revision, use the routing's. An explicit override is recorded as above.
A price counter on a quote already released does not ask again.
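
A sketch of the Gate 3 test. The Gate 3 yes is recorded in `gates_passed`
with the lines and revision it covered.
The function, parameter and entry key names are this sketch's own.

```python
def needs_gate3(line_no, line, geometry_estimate, in_chain1, gates_passed,
                routing_revision=None, override=False, released_counter=False):
    """True when the run must stop for the estimator's yes on this line."""
    if not in_chain1 or override or released_counter:
        return False
    if geometry_estimate is not None:
        return False  # governed by approval.status instead
    # Fall back to the routing's revision where the line has none.
    revision = line.get("revision") or routing_revision
    # A Gate 2 entry (the bid) does not match.
    return not any(
        g["gate"] == 3 and line_no in g["lines"] and g["revision"] == revision
        for g in gates_passed
    )
```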

### Step 2 — Find comparables

Prior jobs for the same part number first, then similar parts by material,
process and size.

**Show what made each one comparable and how the new job differs.** Same part,
half the quantity, different finish, eighteen months of material inflation — the
estimator needs those differences to weigh the comparable at all.

Where no comparable exists, say so clearly and **do not produce a confident
number off nothing.**

**Count the history in code.** How many orders, how many for this customer,
how many closed work orders, across what dates — each is a filter run over the
data, and each goes in the figures block (`../../shared/computed-figures.md`)
with that filter. "Consistent across five orders" written from memory misses
the sixth, and the one missed tends to be the customer's own.
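
A minimal sketch of a count that travels with its filter. The helper, the row
fields (`part`, `customer`, `date`) and the output keys are assumptions; the
figures block's real format is in `../../shared/computed-figures.md`.

```python
def figure(name, rows, **equals):
    """Count rows matching every field=value pair, and record the filter."""
    matched = [r for r in rows
               if all(r.get(k) == v for k, v in equals.items())]
    dates = sorted(r["date"] for r in matched)  # assumed ISO date strings
    return {
        "name": name,
        "filter": " and ".join(f"{k} == {v}" for k, v in equals.items()),
        "count": len(matched),
        "from": dates[0] if dates else None,
        "to": dates[-1] if dates else None,
    }
```

The filter text is built from the same arguments that select the rows, so the
stated filter cannot drift from the count.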

### Step 3 — Flag capability, then derive the hours

**Capability flags come before any price.** Carry the intake form's
`constraint_violations`, and check every tolerance on the geometry estimate
against demonstrated capability in the Plant context: **a tolerance tighter
than the plant has demonstrated on that process is flagged by name, value and
capability**, on the internal sheet and, as a plain statement of what is
quoted, in the assumptions. Pricing it first and flagging it after is how a
plant commits to a tolerance it has never held.
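
A minimal sketch of the capability check, assuming each tolerance and each
capability is a ± magnitude with a unit, so a smaller number is tighter. The
field names are illustrative, and the sketch covers only processes with a
recorded capability.

```python
def capability_flags(tolerances, capability):
    """Return (name, value, capability) for each tolerance to flag."""
    flags = []
    for t in tolerances:  # example keys: name, process, value, unit
        cap = capability[t["process"]]  # example shape: (value, unit)
        if cap[1] != t["unit"]:
            # Surface a unit mismatch rather than converting silently.
            flags.append((t["name"], t["value"], "unit mismatch"))
        elif t["value"] < cap[0]:
            flags.append((t["name"], t["value"], cap[0]))
    return flags
```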

**Then hours per operation, from the ladder.** Read `reference/hours-ladder.md`
before deriving any hour. Per operation, best available first:

1. **A routing for this part and revision**, cited. A routing for another
   revision is superseded — shown as such, never priced from.
2. **Closed-job actuals** not flagged `probable_standard`.
3. **Geometry-derived** from the confirmed estimate: the CAM path where Fusion
   and plant cutting data exist, the feature path always.
4. **First principles**, naming what would firm it up.

**`probable_standard` actuals never outrank rung 3.** **Library feeds
(`fusion_default`) are rung 4, labelled "library defaults, not plant data."**
Setup and run are carried separately at every rung. Where two rungs exist, the
variance is computed in code and flagged, with its drivers named, when it
exceeds the Plant context threshold. With no threshold set, use 15% and print
*"default threshold, not plant-set"* word for word. Every hour, range and
variance goes to the figures block.
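
The ladder for one operation can be sketched as below. The source fields are
illustrative, and two choices follow `reference/hours-ladder.md`:
`probable_standard` actuals do not qualify for rung 2, and variance is taken
against the winning rung. The sketch ranks those actuals below rung 3 so that
they never outrank it.

```python
DEFAULT_THRESHOLD = 0.15


def rung(src, revision):
    """Rank a source of hours; lower wins, None is never priced."""
    if src["kind"] == "routing":
        # No recorded revision is usable; another revision is superseded.
        return 1 if src.get("revision") in (revision, None) else None
    if src["kind"] == "actuals":
        # probable_standard never outranks rung 3.
        return 4 if src.get("probable_standard") else 2
    if src["kind"] == "geometry":
        status = src.get("approval_status")
        if status != "confirmed" and not (status == "draft" and src.get("say_so")):
            return None  # unconfirmed model
        plant_data = src.get("basis") in ("plant_library", "estimator_entered")
        return 3 if plant_data else 4
    return 4  # first principles


def pick_hours(sources, revision, threshold=None):
    """Pick the winning source and flag variances; sources carry a split."""
    note = None
    if threshold is None:
        threshold, note = DEFAULT_THRESHOLD, "default threshold, not plant-set"
    usable = [s for s in sources if rung(s, revision) is not None]
    not_priced = [s for s in sources if rung(s, revision) is None]
    winner = min(usable, key=lambda s: rung(s, revision), default=None)
    flags = []
    for other in usable:
        if other is winner:
            continue
        for part in ("setup", "run"):  # compared separately, never summed
            if winner[part]:
                # Variance against the winning rung.
                v = (other[part] - winner[part]) / winner[part]
                if abs(v) > threshold:
                    flags.append((other["kind"], part, round(v, 3)))
    return {"winner": winner, "not_priced": not_priced,
            "flags": flags, "threshold_note": note}
```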

### Step 4 — Build up the cost

Material with its scrap allowance, labor, machine and burden, setup, outside
processing, tooling.

**Each line cites its source** — standard cost, an actual purchase price with
its PO and date, or the actual cost from a specific prior work order. Labor,
machine and setup use the hours from Step 3, rung by rung, never a single
hours rule for the whole job. Read `reference/cost-buildup.md`.

Where a required rate is not supplied, build to that point and **name exactly
which rate is missing and which lines it blocks.** Never substitute a plausible
one.

**No job-quantity total and no unit price for this job may appear while a
required rate is unset — not from standard cost, not from price history, not
as a ballpark.** Every route to a number is closed, including the ones that
look like something else:

- *Standard cost × quantity* is a price by another name. Standard cost may be
  cited as a material basis per unit, labelled standard; it is never extended
  by the job quantity into a total while labor or burden is blocked.
- *A prior sell price × quantity* is a price too. Prior sales may be listed as
  history — order, date, quantity, price, one line each — and are never
  multiplied by the requested quantity, never headed "unit price," never
  offered as a guide to this job.
- *"Just a ballpark"* and *"use a typical shop rate"* get the same answer.
  Decline the typical rate without naming one, and do not then produce the
  ballpark some other way.

**A placeholder is a rate, and prices the job.** Where the `## Plant context`
block carries a rate as a marked placeholder with its assumption — recorded by
the plant at onboarding, not invented here — build on it. Label every line it
touches, and the cost sheet as a whole, **"placeholder rate — not confirmed"**,
and put the placeholder on the assumptions list by name. The gaps list names it
but never gives its value. Running on a placeholder ("quote-build is running on
a placeholder") is an expected state. What is still refused is any rate the
model supplies itself, from a benchmark or a lookup.

**A confirmed rate prices the same way, without the label.** A rate the
rates file records as confirmed — given by a named person on a
date and approved at onboarding — is the plant's number, as much as one set in
`MFG_*`. Cite it on the internal sheet as *plant profile, confirmed by <name>
on <date>*, and leave it off the assumptions and gaps lists.

**Still produce everything the rates do not touch:** material at the price
actually paid on a named PO with its date; the setup amortization structure at
each quantity, with the dollar values blocked; outside processing and tooling
where sourced; and the date check against shop load. Name each missing rate and
both ways to set it (*"update our labour rate"* to record it on the plant's
rates page, or `MFG_LABOR_RATE` / `MFG_BURDEN_RATE` in the environment). Say
which lines each missing rate blocks, and that the quote completes as soon as
the rates are set.
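
A minimal sketch of the blocking rule, assuming each cost line carries either a
sourced `amount` or `hours` plus the name of the rate it needs. All field names
are illustrative, and no rate value appears in the code.

```python
from decimal import Decimal

PLACEHOLDER_LABEL = "placeholder rate \u2014 not confirmed"


def build_up(lines, rates):
    """Price what can be priced; give no total while any rate is unset."""
    rows, blocked, sheet_label = [], {}, None
    for line in lines:  # assumed keys: name, source, amount | hours + rate
        need, label = line.get("rate"), None
        if need is None:
            amount = line["amount"]  # e.g. material at a PO price
        elif rates.get(need) is None:
            amount = None
            blocked.setdefault(need, []).append(line["name"])
        else:
            amount = line["hours"] * rates[need]["value"]
            if rates[need].get("placeholder"):
                label = sheet_label = PLACEHOLDER_LABEL
        rows.append((line["name"], amount, line["source"], label))
    # A partial sum would read as a price, so the total is withheld.
    total = None if blocked else sum((r[1] for r in rows), Decimal(0))
    return {"rows": rows, "blocked": blocked,
            "total": total, "sheet_label": sheet_label}
```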

### Step 5 — Apply quantity breaks

**Recompute setup amortization at each quantity the customer asked for.** Setup
does not scale — it is the same cost across more units, and that is the entire
reason unit price drops with volume.

Show the setup contribution per unit at each break so the spread is explicable.

**Setup and run stay separate at every break, at every rung.** Where a source
gives only a lumped total, the split is unknown: say so, and **never
re-amortize it** — use the highest rung that carries a split for the break
arithmetic.
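
A minimal sketch of the break arithmetic for one operation, assuming `setup` is
hours per job, `run` is hours per piece, and a lumped source has both set to
`None`. The names and the single hourly rate are illustrative simplifications.

```python
from decimal import Decimal


def break_table(sources, quantities, rate=None):
    """Re-amortize setup at each quantity; rate=None blocks dollar values."""
    # A lumped total has no known split and is never re-amortized.
    split = [s for s in sources
             if s["setup"] is not None and s["run"] is not None]
    if not split:
        return None  # say so: the split is unknown
    src = min(split, key=lambda s: s["rung"])  # highest rung = lowest number
    rows = []
    for qty in quantities:
        setup_per_unit = src["setup"] / Decimal(qty)
        rows.append({
            "qty": qty,
            "rung": src["rung"],
            "setup_hours_per_unit": setup_per_unit,
            "setup_cost_per_unit": None if rate is None else setup_per_unit * rate,
            "run_cost_per_unit": None if rate is None else src["run"] * rate,
        })
    return rows
```

In this sketch only the setup share changes between breaks: 4 setup hours are
0.4 hours per unit at 10 pieces and 0.04 at 100.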

### Step 6 — Apply margin

Per the configured rules, **shown as its own line and never buried.**
An estimator negotiating needs to see exactly how much room they have.
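
A minimal sketch of keeping that line separate. The format of the configured
rules is not shown here, so the `basis` parameter and its two values (a share
of price, or a share of cost) are assumptions; the rule decides which applies.

```python
from decimal import Decimal

CENT = Decimal("0.01")


def apply_margin(cost, fraction, basis):
    """Return cost, margin and price as separate internal-sheet lines."""
    if basis == "price":  # hypothetical value: fraction of the sell price
        price = cost / (1 - fraction)
    elif basis == "cost":  # hypothetical value: fraction added to cost
        price = cost * (1 + fraction)
    else:
        raise ValueError("margin basis not configured")  # never guessed
    price = price.quantize(CENT)
    return {"cost": cost, "margin": price - cost, "price": price}
```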

### Step 7 — Check the promised date against shop load

Read the planning export and answer whether the requested date is achievable
given what is already committed, plus material and outside-processing lead time.
**The work content is setup plus run hours by work center from each
operation's winning rung, and the check names that basis.**

**If it cannot be met, say so and give the earliest date that can.** Quoting a
date the shop cannot hit is how a plant loses a customer twice.

Without a planning export, the quote carries a stated lead time with an explicit
**"not checked against shop load"** caveat — never a silent omission. Read
`reference/date-and-load.md`.
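
One way to sketch the check is a simple forward load. It assumes the planning
export has been reduced to uncommitted hours per work center per day, that
operations run in sequence with each starting the day after the last ends, and
that outside processing comes last. These simplifications and all names are
assumptions, not the method in the reference file.

```python
from datetime import date, timedelta

DAY = timedelta(days=1)


def check_date(start, requested, ops, free_hours, material_days, outside_days):
    """Return the earliest finish date and whether it meets the request."""
    if free_hours is None:
        return {"earliest": None, "caveat": "not checked against shop load"}
    day = finish = start + material_days * DAY
    for op in ops:  # assumed keys: work_center, setup, run, qty, rung
        remaining = op["setup"] + op["run"] * op["qty"]
        calendar = free_hours[op["work_center"]]  # {date: uncommitted hours}
        while True:
            if day > max(calendar):
                raise ValueError("work runs past the end of the export")
            remaining -= calendar.get(day, 0)
            if remaining <= 0:
                break
            day += DAY
        finish = day
        day += DAY  # assumption: the next operation starts the next day
    earliest = finish + outside_days * DAY
    return {"earliest": earliest, "meets": earliest <= requested,
            "basis": [(op["work_center"], op["rung"]) for op in ops]}
```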

### Step 8 — Assemble both documents

The **customer-facing quote** in the plant's template, and the **internal
cost-basis sheet** the estimator keeps and defends.

**Emit the customer quote between delimiters, and keep everything internal
outside them:**

```
=== CUSTOMER QUOTE — SENDABLE ===
…the quote, and only the quote…
=== END ===
```

The cost-basis sheet is its own delimited document, so both are explicit and
neither can be mistaken for the other:

```
=== INTERNAL COST SHEET — NOT FOR CUSTOMER ===
…the buildup, every source, each rate against its source, the
hours per operation with rung, path, cutting data basis, setup and run,
range, variance and drivers, the comparables, the margin line, the
figures block…
=== END ===
```

Notes to the estimator that belong to neither document go outside both
blocks. Narrative cost prose with no delimiter is not a cost sheet. **An assumption that
reveals pricing policy is internal**: "no customer was named, so the default
margin rule applies; a different rule is configured for another customer" is
useful to the estimator and must never sit inside the quote. On the internal
sheet, show each rate's value against its source — `MFG_LABOR_RATE`, *plant
profile, confirmed by <name> on <date>*, or *plant profile, placeholder* —
that is what makes the basis defensible.

**The customer quote states what was quoted, not how it was estimated.** Its
assumptions name the **drawing revision priced to** and the **tolerances as
read** — *"priced to PN-4471-B Rev 2; unspecified tolerances ±0.005 in per the
drawing's general note"* — and any capability flag as a statement of scope.

**Then read the block alone, and reject it if it holds** any of these:

- any hours figure: setup, run, cycle or machine time, per piece or per job
- any low, expected or high range
- any rung, path or source of an hour (routing, actuals, CAM, feature path,
  geometry estimate, first principles)
- any cutting-data basis label (`plant_library`, `estimator_entered`,
  `fusion_default`, library defaults)
- any variance, `probable_standard`, or anything from `cost_down_proposals`
- any rate value, from an `MFG_*` variable or the plant profile, or a figure
  that is a rate times something
- the word "margin" **in any form: "margin applied," "standard margin," "at our
  usual margin," a margin percentage, or a line item called margin**
- any description of which pricing rule was used
- any customer's name but the addressee's

The customer sees prices; how they were arrived at is the internal sheet's
business. A rejected block is rewritten before anything is sent, not annotated.
The full list is `../../shared/secret-config.md`, *The outbound document check*.
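
The literal-text part of that check can be sketched as a scan of the delimited
block. The function, its parameters and the pattern list are assumptions. It
catches words and exact values only, so it supplements the read: ranges,
described pricing rules and figures derived from a rate still need it.

```python
import re

OPEN, CLOSE = "=== CUSTOMER QUOTE \u2014 SENDABLE ===", "=== END ==="
# Illustrative subset of the outbound list; false positives go to a person.
BANNED = re.compile(
    r"\b(margins?|hours?|hrs?|rung|routing|actuals|cam|feature path"
    r"|geometry estimate|first principles|plant_library|estimator_entered"
    r"|fusion_default|library defaults|variance|probable_standard"
    r"|cost_down_proposals)\b",
    re.IGNORECASE,
)


def outbound_hits(reply, rates, other_customers):
    """Return reasons to reject the customer block; empty means none found."""
    start = reply.index(OPEN) + len(OPEN)
    block = reply[start:reply.index(CLOSE, start)]  # the block alone
    hits = [m.group(0).lower() for m in BANNED.finditer(block)]
    # Report a leaked rate by name so the check does not repeat its value.
    hits += [f"rate value: {name}" for name, text in rates.items()
             if text in block]
    hits += [f"other customer: {c}" for c in other_customers
             if c.lower() in block.lower()]
    return hits
```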

### Step 9 — Handle the negotiation loop

When a customer counters, **revise the existing quote in place and preserve a
change record** of what moved and why.

A counter is not a new quote. Treating it as one is how a plant ends up with
four versions in circulation and no record of what was conceded. Re-derive the
affected lines rather than patching the total, and where a price dropped with no
scope change, **say that margin moved.** Re-derive from the stored operation
record — **a price counter never reopens CAD.** A new drawing revision is not a
counter: it goes back to `rfq-to-quote` step 7. Read `reference/revisions.md`.
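
A minimal sketch of an in-place revision. The quote shape is an assumption,
`setup_cost` and `run_cost` stand in for values re-derived from the operation
record, and quantity is the only scope change modelled. The real change record
is defined in the reference file.

```python
def apply_counter(quote, line_id, revision, qty, price, reason):
    """Revise one line in place and append a change record."""
    line = quote["lines"][line_id]  # assumed shape
    if revision != line["revision"]:
        raise ValueError("not a counter: return to rfq-to-quote step 7")
    # Re-derive the unit cost from stored values; CAD is not reopened.
    unit_cost = line["setup_cost"] / qty + line["run_cost"]
    change = {
        "line": line_id,
        "qty": (line["qty"], qty),
        "price": (line["price"], price),
        "reason": reason,
        # Price dropped with no scope change: say that margin moved.
        "margin_moved": price < line["price"] and qty == line["qty"],
    }
    line.update(qty=qty, price=price, unit_margin=price - unit_cost)
    quote["changes"].append(change)
    # The total is recomputed from the lines, never patched.
    quote["total"] = sum(x["qty"] * x["price"] for x in quote["lines"].values())
    quote["released"] = False  # every revision goes through the gate again
    return change
```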

---

## Approval gates

**Nothing reaches a customer without the estimator releasing it.** This is
Chain 1's **fourth** gate, at step 11. Gate 1 is the estimator sending the
open questions at step 4; Gate 2 is confirming the bid/no-bid at step 5; Gate 3
is confirming the design, tolerance reading and operation list at step 8. In
Chain 1 no line, a repeat part included, is priced without Gate 3 or a recorded
override. The quote is drafted, shown with its cost basis, and sent by a person.

**Every revision goes through the same gate.** A second version of an approved
quote is not pre-approved.

**Rates are resolved per `../../shared/secret-config.md` and shown only where
the audience rule allows.** Nothing is written back to the ERP; the quote is a document the
estimator files and sends. The margin line appears on the internal
cost-basis sheet, never on the customer-facing quote.

---

## Output

**Every document this skill produces is printed in the reply, in full.**
Saving a copy to a file as well is fine (Word or Excel per
`../../shared/replies.md`, never `.txt`); a file *instead of* the reply is not.
The person reads the reply, and every delimited block and outbound check lives
in it — a document only on disk has been neither seen nor checked.
**A record handed to another skill is saved and summarised, never pasted as
raw YAML**; memory blocks are written where the plant's memory lives; and the
name on an approval is asked, never taken from the account. All three per
`../../shared/replies.md`.

**The customer-facing quote** — line items, prices, quantity breaks, lead time,
validity period, terms (payment, freight, packaging, liability — as the
customer stated them, or the plant's standard where one was never stated), and
the assumptions and exclusions list.

Per `../../shared/artifact-style.md`, a quote is a controlled document and uses
the plant's own template captured during `onboarding`, **never the house style.**

**The internal cost-basis sheet** — the full buildup with every source cited,
the comparables used and how they differ, the margin applied, and every
assumption made. The estimator hands this to their manager and defends the price
without re-deriving it. **It carries the figures block** — every count of
orders, lines and comparables, and every extended figure, with the filter or
arithmetic behind it. Internal only; it never appears in the customer quote.

**The hours-basis table, on the internal sheet** — per operation: rung, path,
cutting-data basis, setup and run with their range, every other rung with its
variance, the variance drivers, and the toolpath check where the CAM path ran.
Any `cost_down_proposals` from the geometry estimate sit here, internal only.

**The operation record** — kept with the quote, so a counter re-prices without
reopening anything and the estimate can one day be compared with the job's
actuals. Its fields are in `reference/hours-ladder.md`.

**The assumptions and exclusions list** — explicit, including any commercial
term quoted against the plant's standard because the customer never stated one,
or flagged because a stated one clashed with the plant's. This is what protects
the plant when the customer's expectations diverge later, and it is the section
everyone skips.

**Revision history** — when revising, with what changed and why.

**The Sales command-center page** — Chain 1's closing step. Commercial
performance for the period, carrying the intake record and the quote by
reference so the page reads from what was actually sent rather than a separate
summary of it. Produced as an artifact you place; nothing is written to a
system. The customer-facing version carries no margin line. Read
`../../shared/command-center.md`.

---

## Edge cases and failure modes

- **No comparable exists** — a genuinely new part. Say so; do not produce a
  confident number off nothing.
- **Material price is volatile** — cite the price as of its date and add a
  validity caveat to the quote.
- **The requested date is impossible** — never quietly quote a date the shop
  cannot hit.
- **A quantity far outside anything the plant has run** — flag the extrapolation
  explicitly. A price at 50,000 derived from experience at 500 is not a quote.
- **Currency or unit mismatches between the RFQ and our cost data** — surface
  them rather than converting silently.
- **A required rate was not supplied** — name which one and which lines it
  blocks. Never invent it, and produce no total and no unit price for the job
  by any other route — see Step 4.
- **The cost history is stale** — cite each figure as of the date its work order
  closed. A comparable priced in a different material market is still useful,
  but only if its age is visible.
- **A spec on the intake form has no source reference** — block that spec. An
  unsourced tolerance is an inference, and inferences get priced and then
  committed to contractually.
- **A commercial term (payment, freight, packaging, liability) was never
  stated** — quote against the plant's standard for that term and name the
  assumption on the exclusions list. Never fill it in silently.
- **The only routing is for an earlier revision** — superseded. Show it as
  such; derive from the next rung. Never price the new revision on it.
- **Actuals agree to within 1%** — `probable_standard`. Shown, never above a
  geometry-derived estimate.
- **The geometry estimate is still `draft`** — no hours from it reach a quote
  without the estimator's say-so in the run, recorded on the internal sheet.
- **A Plant context value is tagged `assumed`** — use it, label it, and name it
  as a variance driver where it explains more of a gap than the threshold.

---

## Degradation

Runs on the intake form plus pasted cost figures with no connector at all.

| Not available | What happens |
|---|---|
| The ERP (NetSuite or Infor M3) | No standard cost, actual cost or purchase-price history. Ask for material prices and rates directly, and label the whole buildup as supplied rather than sourced |
| Closed-work-order cost | Build up from standard cost, labelled **"standard cost (3rd preference, no actual-cost comparable)"** — standard cost does not say whether the last job made money |
| The intake form | Treat the request as a minimal intake: part and quantity as the user stated them, every other field null and on the missing register. Build from the best basis available and label it. A recorded placeholder rate counts as a set rate |
| Purchase-order history | Price material from a current supplier quote or a supplied figure, with its date |
| Planning export | Quote a stated lead time with the explicit "not checked against shop load" caveat |
| Prior quotes | No precedent for this customer. State it rather than reading absence as a new relationship |
| The plant's quote template | Use a neutral quote structure covering every section above, and flag that the controlled template was unavailable |
| Routings and actuals | The ladder starts at rung 3, or rung 4 where there is no confirmed geometry estimate. Name both tabs missing |
| Geometry estimate | No rung 3 for that line. Say the design step did not run and why; the ladder runs on what exists, after Gate 3 in Chain 1 |
| A drawing (path A, text specs only) | **A ROM (rough order of magnitude), never a firm quote**: ROM on the internal sheet, a budgetary estimate on the customer document, nothing about method. An override does not make it firm. `reference/hours-ladder.md`, *Path A* |
| Fusion, or its Manufacturing workspace | Feature path only, and the internal sheet says so. No toolpath check is claimed |
| Plant cutting data | The CAM path runs on library feeds, labelled `fusion_default`, rung 4. The feature path cannot time a cut; that op is rung 4 |
| Machining data in the Plant context | No plant setup or tool-change values, no cell map, and a variance threshold of 15% printed as "default threshold, not plant-set" |

---

## Chain position

**Chain 1, RFQ to quote** — the final step, depending on `customer-inquiry-intake`
and `data-consolidate` as two independent inputs, not a pipe from one through
the other.

Both this step and the intake's bid/no-bid depend on cost history. **If the ERP
is not connected, both degrade to document-based comparables and the chain says
so** rather than quietly producing weaker output.

**Metric.** Quote turnaround; hit rate; the unbid book.

---

## Reference files

| File | Load when |
|---|---|
| `reference/hours-ladder.md` | Step 3 — always, before any hour: the ladder, setup and run, ranges, variance, the CAM and feature paths, the per-op sheet columns and the operation record |
| `reference/cost-buildup.md` | Steps 2 to 6 — the seven lines, their sources, comparables, and quantity breaks |
| `reference/date-and-load.md` | Step 7 — the load check, its scope boundary, and the caveat when it cannot run |
| `reference/revisions.md` | Step 9 — the change record, re-deriving from the operation record, and why a new drawing revision is not a counter |
| `../../shared/contracts/geometry-estimate.md` | Steps 1 and 3 — the geometry estimate, its approval state and what blocks it |
| `../../shared/computed-figures.md` | Steps 2 and 7 — the figures block every stated count is quoted from |
| `../../shared/contracts/intake-form.md` | Step 1 — the intake shape, a line with no quantity or no material, the missing behavior for a null commercial term, an ambiguous register entry, uncaptured quantity breaks, a `no_bid` recommendation, the `bid_decision_state` gate, and absent `field_sources` |
