# The cost buildup

**"Cost basis shown" is the whole point of this skill.**

An estimator will not trust a number with no derivation, and cannot defend it to
a customer. A quote that says *$14,720* is useless. One that says *$14,720, of
which $6,100 is material at the price we paid on PO-8841 in June, plus 8% scrap
allowance* is usable and defensible, and can be handed to a manager without
being re-derived.

So every line carries **its source and its assumption.**

---

## The seven lines

### Material

Quantity × price, **plus a scrap allowance**: you buy more material than the
finished part needs, because some is cut away or ruined.
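
A minimal sketch of that arithmetic, keeping the allowance visible as its own
figure. It assumes the allowance is a percentage added on top of the base cost;
`material_line` and the inputs are hypothetical, not plant data.

```python
from decimal import Decimal


def material_line(qty: int, unit_price: Decimal, scrap: Decimal) -> dict:
    """Return material cost with the scrap allowance reported separately."""
    base = unit_price * qty
    # Assumption: the allowance is added on top of the base cost.
    allowance = base * scrap
    return {"base": base, "scrap": allowance, "total": base + allowance}


# Hypothetical inputs: 250 pieces at $20.00 each, 8% scrap allowance.
line = material_line(250, Decimal("20.00"), Decimal("0.08"))
print(f"{line['base']:.2f} + {line['scrap']:.2f} = {line['total']:.2f}")
# 5000.00 + 400.00 = 5400.00
```

A plant that defines scrap as yield loss would divide by `1 - scrap` instead,
which gives about $5,434.78 on the same inputs.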

Cite the price to one of three things, in order of preference:

1. **An actual purchase price with its PO number and date.** The best basis
   available, and the only one that reflects what this plant actually pays.
2. **A current supplier quote**, with its validity period.
3. **Standard cost**, clearly labelled as standard, and labelled with its
   place in this list: **"standard cost (3rd preference, no actual-cost
   comparable)"**, with the reminder that standard cost does not say whether
   the last job of this kind made money.

**A missing intake form is not a reason to build nothing.** "Price 250 of
PN-4402-A" in conversation is a minimal intake: part and quantity stated by the
user, everything else null and on the missing register. Build from the highest
preference available (the third, when only standard cost is on file) and label
it as such. A buildup with a labelled weaker basis is what the estimator asked
for; stopping on the missing form hands back nothing.

**Always state the date of the price used.** Material markets move, and a
quote built on a price as of eight months ago is a different number from one
built last week. Where the price is volatile, say so and add a validity caveat
to the quote.
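
The preference order and the date rule can be sketched together. `PriceBasis`,
`pick_basis`, `cite` and the sample records are hypothetical, and taking the
most recent record within a tier is an assumption of this sketch.

```python
from dataclasses import dataclass
from datetime import date
from decimal import Decimal
from typing import Optional

PREFERENCE = ("purchase", "supplier_quote", "standard")  # best first
STANDARD_LABEL = "standard cost (3rd preference, no actual-cost comparable)"


@dataclass(frozen=True)
class PriceBasis:  # hypothetical record shape
    kind: str
    price: Decimal
    as_of: date
    ref: str = ""
    valid_until: Optional[date] = None


def pick_basis(candidates: list, today: date) -> Optional[PriceBasis]:
    """Return the highest-preference usable price, or None if there is none."""
    usable = [
        c for c in candidates
        # A supplier quote counts only while it is inside its validity period.
        if c.kind != "supplier_quote"
        or (c.valid_until is not None and c.valid_until >= today)
    ]
    if not usable:
        return None
    # Assumption: within a tier, the most recent record wins.
    return min(usable, key=lambda c: (PREFERENCE.index(c.kind), -c.as_of.toordinal()))


def cite(basis: PriceBasis) -> str:
    """Build the citation; the price date is always part of it."""
    if basis.kind == "purchase":
        what = f"actual purchase price, {basis.ref}"
    elif basis.kind == "supplier_quote":
        what = f"supplier quote {basis.ref}, valid until {basis.valid_until}"
    else:
        what = f"{STANDARD_LABEL}; does not say whether the last job made money"
    return f"{what}; price as of {basis.as_of}"


# Hypothetical records: the quote has expired, so standard cost is used.
on_file = [
    PriceBasis("supplier_quote", Decimal("19.50"), date(2025, 1, 2), "Q-1", date(2025, 1, 31)),
    PriceBasis("standard", Decimal("20.00"), date(2025, 1, 1)),
]
chosen = pick_basis(on_file, today=date(2025, 3, 1))
print(cite(chosen))
```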

### Labor

For each operation: **setup hours plus run hours at this quantity**, × the
labor rate.

The hours come from the ladder in `hours-ladder.md`, one rung per operation,
never a single rule for the whole job: a current-revision routing, cited; else
recorded closed-job actuals; else hours derived from the confirmed geometry
estimate; else first principles, naming what would firm them up. The rung, the
path and the cutting-data basis go on the internal sheet beside the line.

A routing for a superseded revision is not an estimate of anything. It is
shown as superseded and never priced from.
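
A minimal sketch of the labor line, choosing a rung per operation and skipping
superseded routings. It assumes the rungs are numbered 1 to 4 in the order
listed; `Hours`, `labor_lines`, the hours and the rate are hypothetical, and
`hours-ladder.md` remains the authority on the ladder itself.

```python
from dataclasses import dataclass
from decimal import Decimal


@dataclass(frozen=True)
class Hours:  # hypothetical record shape
    rung: int  # assumed: 1 routing, 2 actuals, 3 geometry, 4 first principles
    setup_h: Decimal
    run_h_each: Decimal
    superseded: bool = False


def labor_lines(operations: dict, qty: int, rate: Decimal) -> dict:
    """Price each operation from its own best rung; return (rung, cost) pairs."""
    lines = {}
    for name, sources in operations.items():
        # A superseded routing is never priced from.
        usable = [s for s in sources if not s.superseded]
        if not usable:
            raise ValueError(f"no usable hours for operation {name!r}")
        best = min(usable, key=lambda s: s.rung)
        lines[name] = (best.rung, (best.setup_h + best.run_h_each * qty) * rate)
    return lines


# Hypothetical job: the milling routing is superseded, so actuals are used.
job = {
    "mill": [
        Hours(1, Decimal("2"), Decimal("0.10"), superseded=True),
        Hours(2, Decimal("3"), Decimal("0.12")),
    ],
    "deburr": [Hours(4, Decimal("0.5"), Decimal("0.02"))],
}
lines = labor_lines(job, qty=250, rate=Decimal("40"))
for name, (rung, cost) in lines.items():
    print(f"{name}: rung {rung}, {cost:.2f}")
# mill: rung 2, 1320.00
# deburr: rung 4, 220.00
```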

### Machine and burden

Machine time × a rate covering the machine's cost of ownership. Same rule: the
rate cites its source, and the time cites its rung. The time is the same setup
and run hours the labor line used, never a second estimate of them.

### Setup

**The one-time cost of preparing a machine for the job, amortized across the
quantity.**

This is the single most important line for understanding a make-to-order quote,
because it is why unit price drops sharply with volume and why quantity breaks
exist at all. Show setup as a total *and* as its per-unit contribution at each
quantity — those two numbers together explain the entire shape of the price
curve to a customer who asks.
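
A short sketch of both figures. It assumes setup cost is the setup hours priced
at the labor and machine rates, reported on this line and not added a second
time on top of those lines; `setup_line`, the hours and the rates are
hypothetical.

```python
from decimal import Decimal

CENT = Decimal("0.01")


def setup_line(setup_h: Decimal, labor_rate: Decimal, machine_rate: Decimal,
               quantities: list) -> tuple:
    """Return the setup total and its per-unit contribution at each quantity."""
    # Assumption: setup consumes both labor time and machine time.
    total = setup_h * (labor_rate + machine_rate)
    per_unit = {q: (total / q).quantize(CENT) for q in quantities}
    return total, per_unit


# Hypothetical inputs: 3 setup hours, $40/h labor, $60/h machine.
total, per_unit = setup_line(Decimal("3"), Decimal("40"), Decimal("60"), [100, 250, 1000])
print(f"setup total {total:.2f}")  # setup total 300.00
for qty, share in per_unit.items():
    print(qty, share)
# 100 3.00
# 250 1.20
# 1000 0.30
```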

**Setup and run are carried separately at every rung.** A source that gives only
a lumped total has an unknown split: say so, and never re-amortize it across a
different quantity. Use the highest rung that carries a split for the break
arithmetic, and show the lumped figure beside it at the quantity it came from.
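
A sketch of that rule, assuming a lower rung number is the higher preference.
`Source`, `basis_for_breaks` and the sample hours are hypothetical.

```python
from dataclasses import dataclass
from decimal import Decimal
from typing import Optional


@dataclass(frozen=True)
class Source:  # hypothetical record shape
    rung: int  # assumed: lower number is the higher preference
    setup_h: Optional[Decimal] = None
    run_h_each: Optional[Decimal] = None
    lumped_h: Optional[Decimal] = None
    lumped_qty: Optional[int] = None


def basis_for_breaks(sources: list) -> tuple:
    """Return the best source with a split, plus notes for lumped sources."""
    split = [s for s in sources if s.setup_h is not None and s.run_h_each is not None]
    basis = min(split, key=lambda s: s.rung) if split else None
    # Lumped totals are shown only at their own quantity, never rescaled.
    notes = [
        f"rung {s.rung}: {s.lumped_h} h at qty {s.lumped_qty}, split unknown"
        for s in sources if s.lumped_h is not None
    ]
    return basis, notes


# Hypothetical sources: lumped actuals (rung 2) and a split estimate (rung 3).
basis, notes = basis_for_breaks([
    Source(2, lumped_h=Decimal("33"), lumped_qty=250),
    Source(3, setup_h=Decimal("3"), run_h_each=Decimal("0.12")),
])
print(basis.rung, notes)
# 3 ['rung 2: 33 h at qty 250, split unknown']
```

The lumped 33 h at 250 pieces fits 3 h of setup plus 0.12 h each, and it fits
13 h plus 0.08 h each equally well. At 1,000 pieces those splits give 123 h and
93 h, so rescaling the lumped total would mean guessing between them.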

### Outside processing

Heat treat, plating or coating done by a vendor. Cite the vendor price and its
date, and note the lead time it adds: outside processing, rather than the
machining, is frequently the constraint on the promised date.

**Where `supplier-quote-request` ran a sourcing event for this line and the
buyer recorded a decision**, the line is *sourced*: price it from the awarded
break in the selection record (`../../../shared/contracts/supplier-bid.md`)
and cite supplier, `bid_ref`, bid date, `decided_by` and `decided_at` on the
internal sheet. Its production lead time goes into the date check. A quantity
that no awarded break covers is named, never interpolated; an MOQ above the quote
quantity or an expired validity is flagged on the line. A bid with no
selection record is cited as *a supplier quote, not awarded*. The supplier's
name and price stay off the customer quote.
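
A minimal sketch of pricing a sourced line. Each awarded break carries one
quantity and one unit price, and `price_sourced` and its inputs
are hypothetical; the real record shape is in `supplier-bid.md`.

```python
from datetime import date
from decimal import Decimal


def price_sourced(qty: int, breaks: list, moq: int, valid_until: date,
                  today: date) -> tuple:
    """Return (line cost or None, flags) from the awarded breaks."""
    flags = []
    if moq > qty:
        flags.append(f"MOQ {moq} is above quote quantity {qty}")
    if valid_until < today:
        flags.append(f"bid validity expired {valid_until}")
    # Each break is (quantity, unit price).
    for quantity, unit_price in breaks:
        if qty == quantity:
            return unit_price * qty, flags
    # No interpolation between breaks: name the gap and leave the line unpriced.
    flags.append(f"qty {qty} not covered by any awarded break")
    return None, flags


# Hypothetical award with breaks at 250 and 1000 pieces.
awarded = [(250, Decimal("2.00")), (1000, Decimal("1.40"))]
args = dict(moq=100, valid_until=date(2025, 6, 30), today=date(2025, 6, 1))
print(price_sourced(250, awarded, **args))  # (Decimal('500.00'), [])
print(price_sourced(500, awarded, **args))
# (None, ['qty 500 not covered by any awarded break'])
```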

### Tooling

Fixtures or dies. Often charged separately as non-recurring engineering (NRE)
rather than amortized.

**Whether tooling is amortized or charged separately changes the comparison
entirely**, so state which, and state who owns the tooling at the end.
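
A small sketch of how the two treatments diverge on unit price while the first
order's total stays the same. `tooling_views` and the figures are hypothetical.

```python
from decimal import Decimal


def tooling_views(piece_price: Decimal, tooling: Decimal, qty: int) -> dict:
    """Return (unit price, separate NRE charge) under each treatment."""
    return {
        # Assumption: amortized over this order's quantity only.
        "amortized": (piece_price + tooling / qty, Decimal("0")),
        "nre": (piece_price, tooling),
    }


# Hypothetical inputs: $30 per piece, $2,000 fixture, 250 pieces.
views = tooling_views(Decimal("30"), Decimal("2000"), 250)
for name, (unit, nre) in views.items():
    print(f"{name}: unit {unit:.2f}, NRE {nre:.2f}, order {unit * 250 + nre:.2f}")
# amortized: unit 38.00, NRE 0.00, order 9500.00
# nre: unit 30.00, NRE 2000.00, order 9500.00
```

A customer comparing unit prices sees $38 against $30 for the same order total.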

### Margin

Applied on top, per the configured rules, **and always shown as its own line.**

**Never bury margin inside another line.** An estimator negotiating with a
customer needs to know exactly how much room they have, and a margin folded into
the material line is invisible to them and to their manager.
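
A sketch of margin as its own line. It shows two conventions (a markup on cost,
or a share of the sell price); `apply_margin`, `on_cost` and `on_price` are
this example's own names.

```python
from decimal import Decimal

CENT = Decimal("0.01")


def apply_margin(cost: Decimal, rate: Decimal, rule: str) -> dict:
    """Return cost, margin and price as three separate figures."""
    # This example's own names for the two conventions.
    if rule == "on_cost":
        price = cost * (1 + rate)
    elif rule == "on_price":
        price = cost / (1 - rate)
    else:
        raise ValueError(f"unknown margin rule {rule!r}")
    price = price.quantize(CENT)
    return {"cost": cost, "margin": price - cost, "price": price}


# Hypothetical inputs: $10,000 of cost and a 20% rate.
for rule in ("on_cost", "on_price"):
    quote = apply_margin(Decimal("10000.00"), Decimal("0.20"), rule)
    print(rule, quote["margin"], quote["price"])
# on_cost 2000.00 12000.00
# on_price 2500.00 12500.00
```

The same "20%" yields two different prices, which stays visible only while the
margin has its own line.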

---

## Rates are resolved, not asked for each run

Labor, burden and margin rates are commercially sensitive, but `onboarding`
captures the actual values, not a pointer to who holds them. This skill
resolves each one in the order set by *Resolving a rate* in
`../../../shared/secret-config.md`: the `MFG_*` variable if it is set, then a
confirmed rate in the plant profile, then a placeholder there. If none of these
exists, the rate is unset and the line is blocked.
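
A minimal sketch of that order, using `MFG_LABOR_RATE` from `secret-config.md`.
The profile shape and `resolve_rate` are hypothetical.

```python
from decimal import Decimal
from typing import Mapping


def resolve_rate(var: str, key: str, env: Mapping, profile: Mapping) -> tuple:
    """Return (rate, source); the rate is None when nothing is on file."""
    # Check by name that the variable is set.
    if var in env:
        return Decimal(env[var]), "variable"
    entry = profile.get(key, {})  # hypothetical profile shape
    for source in ("confirmed", "placeholder"):
        if entry.get(source) is not None:
            return Decimal(entry[source]), source
    # No default value is supplied here: a missing rate stays missing.
    return None, "unset"


# Hypothetical profile; in practice `env` would be os.environ.
profile = {"labor": {"placeholder": "40"}}
print(resolve_rate("MFG_LABOR_RATE", "labor", {}, profile)[1])  # placeholder
print(resolve_rate("MFG_LABOR_RATE", "labor", {}, {})[1])       # unset
```

Returning the source with the value lets the sheet label each line without a
second lookup.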

Sensitivity here is about storage and audience, not secrecy from this
skill: the burden rate is multiplied by hours and shown on the internal
cost-basis sheet, because the estimator cannot defend a cost basis without
it. It never appears on the customer-facing quote, and it is never restated
in conversation unprompted. If it needs mentioning at all, confirm it by
name, not by value.

Where a rate is a **marked placeholder** (recorded at onboarding with its
assumption because the person answering did not know the value), price on it, and label
every line it touches and the sheet "placeholder rate — not confirmed". The
plant supplied it and has seen it; it is their number until the real one
arrives.

Where a rate genuinely isn't on file at all (no variable, nothing confirmed and
no placeholder in the profile), **do not substitute a plausible one.**
Produce the buildup to the point the rate is needed and say exactly which
rate is missing and which lines it blocks. A quote built on an invented
burden rate is wrong in a way nobody will catch until the job runs.

**While a required rate is unset, no job-quantity total and no unit price for
this job appears, whether from standard cost or from price history.** Standard
cost times the quantity and last year's sell price times the quantity are
both prices arrived at by a side door, and once either is on the page it is
the number that gets quoted. Prior sales are listed as history, one order per
line, and are never extended by the requested quantity or headed "unit price."
A request for "just a ballpark" is declined the same way.
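
One way to enforce this is to leave the total out of the sheet entirely while
any rate is missing. In this sketch `build_sheet`, the line shapes and the
figures are hypothetical, and margin is omitted for brevity.

```python
from decimal import Decimal


def build_sheet(lines: dict, rates: dict, qty: int) -> dict:
    """Price what can be priced; add totals only when nothing is blocked."""
    priced, blocked = {}, {}
    # Hypothetical shape: name -> (amount or hours, rate name or None).
    for name, (driver, rate_name) in lines.items():
        if rate_name is None:
            priced[name] = driver
        elif rates.get(rate_name) is None:
            blocked.setdefault(rate_name, []).append(name)
        else:
            priced[name] = driver * rates[rate_name]
    sheet = {"lines": priced, "blocked": blocked}
    if not blocked:
        sheet["total"] = sum(priced.values())
        sheet["unit"] = sheet["total"] / qty
    return sheet


# Hypothetical job with no burden rate on file.
lines = {
    "material": (Decimal("5400"), None),
    "labor": (Decimal("33"), "labor"),
    "machine": (Decimal("33"), "burden"),
}
sheet = build_sheet(lines, {"labor": Decimal("40")}, qty=250)
print(sheet["blocked"], "total" in sheet)  # {'burden': ['machine']} False
```

The `total` and `unit` keys are absent rather than zero or partial, so there is
no figure on the sheet that could be read as a price.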

---

## Quantity breaks

**Recompute setup amortization at each quantity the customer asked for.**
Skipping this step is the most common arithmetic error in hand-built quotes, and
the step is the easiest to get right mechanically.

Material scales roughly linearly. Run labor scales with quantity, though hours
per piece often fall along a learning curve. **Setup does not scale at all**: it
is the same cost divided by more units.

Show the per-unit price at each break with the setup contribution visible, so
the customer can see why 1,000 is cheaper per piece than 100 and the estimator
can defend the spread.
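
A minimal sketch of a break table with setup recomputed on every row. It assumes
flat per-piece material and run costs (no learning curve) and margin as a markup
on cost; `break_table` and all figures are hypothetical.

```python
from decimal import Decimal

CENT = Decimal("0.01")


def break_table(material_each: Decimal, run_each: Decimal, setup_total: Decimal,
                markup: Decimal, quantities: list) -> list:
    """Return one per-unit row per quantity, with setup and margin visible."""
    rows = []
    for qty in quantities:
        setup_each = setup_total / qty  # recomputed for every break
        cost = material_each + run_each + setup_each
        margin = cost * markup  # assumption: markup on cost
        rows.append({
            "qty": qty,
            "setup": setup_each.quantize(CENT),
            "margin": margin.quantize(CENT),
            "price": (cost + margin).quantize(CENT),
        })
    return rows


# Hypothetical inputs; run cost is held flat (no learning curve).
rows = break_table(Decimal("21.60"), Decimal("12.00"), Decimal("300"),
                   Decimal("0.20"), [100, 1000])
for row in rows:
    print(row["qty"], row["setup"], row["margin"], row["price"])
# 100 3.00 7.32 43.92
# 1000 0.30 6.78 40.68
```

On these inputs the $3.24 spread is the $2.70 drop in setup per piece plus the
markup on it. The margin column belongs on the internal sheet.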

Where the customer asked for a quantity **far outside anything the plant has
run**, flag the extrapolation explicitly. A price at 50,000 derived from
experience at 500 is an extrapolation, not a quote, and saying so protects
everyone.
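
"Far outside" is a judgment call with no fixed threshold here. A mechanical
first check might look like this sketch, where `is_extrapolation` and the
`factor` of 10 are assumptions, not a plant rule.

```python
def is_extrapolation(qty: int, past_quantities: list, factor: int = 10) -> bool:
    """Flag a quantity far above or below anything previously run."""
    if not past_quantities:
        return True  # no history to compare against
    # Assumption: "far outside" means beyond `factor` times the range run.
    return qty > max(past_quantities) * factor or qty * factor < min(past_quantities)


print(is_extrapolation(50_000, [500]))  # True
print(is_extrapolation(1_000, [500]))   # False
```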

---

## Comparables

The fastest sanity check an estimator has: *we made something like this last
year for $X.*

Search in order: **the same part number**, then similar parts by material,
process and size.

For each comparable, show **what made it comparable and how the new job
differs.** A comparable presented without its differences is misleading. The
same part at half the quantity, with a different finish, priced in a material
market eighteen months older, is not the same job, and the estimator needs those
four facts to weigh it.
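
A sketch of the search order and the match-and-difference report. The field
names, the sample orders and the rule that a different part must match on at
least two of material, process and size are all assumptions.

```python
SIMILARITY = ("material", "process", "size")
REPORTED = SIMILARITY + ("finish", "qty", "material_as_of")  # hypothetical fields


def comparables(job: dict, history: list) -> list:
    """Rank past orders and report what matched and what differs."""
    found = []
    for past in history:
        same_part = past["part"] == job["part"]
        matched = [f for f in SIMILARITY if past[f] == job[f]]
        # Assumption: a different part needs two of the three attributes.
        if not same_part and len(matched) < 2:
            continue
        found.append({
            "order": past["order"],
            "same_part": same_part,
            "matched": matched,
            "differs": {f: (past[f], job[f]) for f in REPORTED if past[f] != job[f]},
        })
    # Same part number first, then the most attributes in common.
    return sorted(found, key=lambda c: (not c["same_part"], -len(c["matched"])))


# Hypothetical job and order history.
job = dict(part="PN-4402-A", material="aluminum", process="mill", size="small",
           finish="anodize", qty=250, material_as_of="2025-06")
history = [
    dict(job, order="H-1", part="PN-X"),
    dict(job, order="H-2", qty=500, finish="bare", material_as_of="2023-12"),
    dict(job, order="H-3", part="PN-Y", material="steel", process="turn"),
]
result = comparables(job, history)
print([c["order"] for c in result])  # ['H-2', 'H-1']
print(sorted(result[0]["differs"]))  # ['finish', 'material_as_of', 'qty']
```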

**Where no comparable exists (a genuinely new part), say so clearly and do not
produce a confident number from nothing.** That is what the ladder is for: hours
from the confirmed geometry estimate where there is one (rung 3), and first
principles only where there is nothing better (rung 4). Either way each
operation is labelled with its rung and names what would firm it up, and the
setup and run split is kept.
