# Checking the promised date against the shop

**Quoting a date the shop cannot hit is how a plant loses a customer twice**:
once when the job is late, and again when the customer remembers it at the next
RFQ.

A right price with a wrong date is a bad quote. The date is frequently the thing
the customer actually cares about.

---

## What the check does

Read the planning or schedule export and answer one question: **given what is
already committed, can this job be delivered by the requested date?**

Work through, in order:

1. **The work content this job adds**: setup plus run hours by work centre,
   from each operation's winning rung on the ladder (`hours-ladder.md`), with
   that basis named: *"Cell B: 31.4 h, rung 2, closed-job actuals"*. A load
   check built on first-principles hours must say so. Work centres come from
   the routing or, for a geometry-derived operation, from the
   machine-class-to-work-centre map in the Plant context.
2. **What is already loaded** on those work centres between now and the
   requested date.
3. **Material lead time**, which frequently dominates. A four-week steel lead
   time makes a three-week delivery impossible regardless of what the machines
   are doing.
4. **Outside processing lead time**, which is easy to forget and often the real
   constraint. Black oxide at five working days per lot is a week the machines
   cannot recover.
5. **Whether the requested date survives all four.**
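
The five steps can be sketched as a single function. This is a minimal sketch
under assumptions the export may not support: a Monday-to-Friday week with no
holidays, committed hours spread evenly up to the requested date, no machining
before material arrives, and outside processing as the last step. All names
are hypothetical, as are the start date, the setup/run split, and the capacity
and committed-hours figures.

```python
from collections import defaultdict
from dataclasses import dataclass
from datetime import date, timedelta


@dataclass
class Operation:  # hypothetical shape of one routing operation
    work_centre: str
    setup_h: float
    run_h: float
    basis: str  # the winning rung, named


def working_days(start: date, end: date) -> int:
    """Count Monday-to-Friday days in [start, end). Assumes no holidays."""
    return sum((start + timedelta(days=i)).weekday() < 5
               for i in range((end - start).days))


def check_date(today, requested, ops, capacity_h_per_day, committed_h,
               material_days, outside_days):
    """Return the reasons the date fails; an empty list means it survives."""
    # Step 1: setup plus run hours by work centre, keeping the basis.
    added = defaultdict(float)
    bases = defaultdict(set)
    for op in ops:
        added[op.work_centre] += op.setup_h + op.run_h
        bases[op.work_centre].add(op.basis)

    # Steps 3 and 4: the lead times bound the days left for machining.
    # Assumption: material in calendar days, outside work in working days.
    material_in = today + timedelta(days=material_days)
    window = working_days(material_in, requested) - outside_days
    if window <= 0:
        return ["lead times leave no working days for machining"]

    # Step 2: free hours in that window, assuming evenly spread commitments.
    horizon = working_days(today, requested)
    reasons = []
    for centre, hours in added.items():
        per_day = capacity_h_per_day[centre] - committed_h[centre] / horizon
        free = max(per_day, 0.0) * window
        if hours > free:
            basis = "; ".join(sorted(bases[centre]))
            reasons.append(
                f"{centre}: needs {hours:.1f} h ({basis}), {free:.1f} h free")
    return reasons  # Step 5


# Hypothetical job: four-week material against a three-week delivery.
ops = [Operation("Cell B", 3.0, 28.4, "rung 2, closed-job actuals")]
print(check_date(date(2025, 10, 6), date(2025, 10, 27), ops,
                 {"Cell B": 16.0}, {"Cell B": 0.0}, 28, 5))
# ['lead times leave no working days for machining']
```

Cell B is empty in this example and the date still fails, because the material
lead time alone rules it out.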

---

## What to report

**If the date can be met**, say so and say what it depends on, usually material
arriving on time and the current load holding.

**If it cannot, say so, and give the earliest date that can be met.** A quote
that silently promises an impossible date is the failure this step exists to
prevent; one that offers a realistic alternative opens a commercial
conversation the estimator can actually have.

> *"The requested 3 November is not achievable. Cell B is loaded to 92% through
> late October on committed work, and the 6061-T6 is on a four-week lead time
> against an order that has not been placed. The earliest defensible date is 21
> November, assuming material is ordered this week. If 3 November is firm, the
> conversation is about what gets displaced — worth flagging to scheduling
> before this goes out."*
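
One plausible way to reach an earliest date is to walk forward from material
arrival, fill only the hours left free by committed work, and then add outside
processing. The sketch assumes one constraining work centre, a Monday-to-Friday
week, and an export that gives booked hours per day. The function names and all
dates and daily figures are hypothetical.

```python
from datetime import date, timedelta
from typing import Optional


def next_working_day(day: date) -> date:
    """Return the next Monday-to-Friday day. Assumes no holidays."""
    day += timedelta(days=1)
    while day.weekday() >= 5:
        day += timedelta(days=1)
    return day


def earliest_date(material_in: date, added_h: float, capacity_h: float,
                  booked_h: dict, outside_days: int) -> Optional[date]:
    """Earliest finish without displacing committed work, or None if unknown."""
    day, remaining = material_in, added_h
    while remaining > 0:
        # Assumption: work starts the working day after material arrives.
        day = next_working_day(day)
        if day not in booked_h:
            return None  # not covered by the export: unknown, not empty
        remaining -= max(capacity_h - booked_h[day], 0.0)
    for _ in range(outside_days):
        day = next_working_day(day)
    return day


# Hypothetical load: 14 of 16 h booked for four days, then 8 of 16 h.
booked = {date(2025, 11, d): 14.0 for d in range(4, 8)}
booked.update({date(2025, 11, d): 8.0 for d in range(10, 15)})
print(earliest_date(date(2025, 11, 3), 31.4, 16.0, booked, 5))  # 2025-11-19
```

Returning `None` past the end of the export avoids treating days the export
does not cover as free capacity.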

**Name what was checked and what was not.** A load check that looked at machine
hours but could not see labour availability should say so. That is the
difference between a caveat the estimator can weigh and a promise they cannot.
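
A minimal sketch of one way to keep that statement honest: derive the "not
checked" list from a fixed list of constraints, so anything unseen is named by
default. The list and the function name are illustrative assumptions.

```python
# Hypothetical list of the constraints a date depends on.
CONSTRAINTS = ("machine hours", "labour availability",
               "material lead time", "outside processing lead time")


def scope_note(checked: set) -> str:
    """Name what was checked, then every constraint that was not."""
    seen = [c for c in CONSTRAINTS if c in checked]
    unseen = [c for c in CONSTRAINTS if c not in checked]
    note = "Checked: " + (", ".join(seen) or "nothing") + "."
    if unseen:
        note += " Not checked: " + ", ".join(unseen) + "."
    return note


print(scope_note({"machine hours", "material lead time",
                  "outside processing lead time"}))
```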

---

## This is not finite-capacity scheduling

The boundary that `daily-production-report` holds for reschedule proposals
applies here too, for the same reason.

**Producing an optimal shop schedule is a constraint-optimisation problem, and a
language model asked to solve it will return a plausible-looking answer that
quietly violates constraints.** That is worse than returning nothing, because
it looks authoritative.

What is in scope is a **load check with its reasoning shown**: here is the work
this job adds, here is what is already committed on those work centres, here is
where it does not fit. A re-optimised shop calendar is out of scope.
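
As a rough illustration of that boundary, the sketch below reports one line per
work centre and moves no jobs. It assumes total committed and available hours
over the period are known for each work centre in the export; the function
name, the second work centre, and the hour totals are hypothetical.

```python
def load_lines(added_h: dict, committed_h: dict, capacity_h: dict) -> list:
    """Show added, committed and available hours. Reschedules nothing."""
    lines = []
    for centre, added in added_h.items():
        if centre not in committed_h or centre not in capacity_h:
            lines.append(f"{centre}: not in the export, load not checked")
            continue
        committed, capacity = committed_h[centre], capacity_h[centre]
        over = committed + added - capacity
        verdict = f"over by {over:.1f} h" if over > 0 else "fits"
        lines.append(f"{centre}: adds {added:.1f} h to {committed:.1f} h "
                     f"committed of {capacity:.1f} h, {verdict}")
    return lines


# Hypothetical totals; "Cell C" is deliberately missing from the export.
report = load_lines({"Cell B": 31.4, "Cell C": 6.0},
                    {"Cell B": 147.2}, {"Cell B": 160.0})
print("\n".join(report))
# Cell B: adds 31.4 h to 147.2 h committed of 160.0 h, over by 18.6 h
# Cell C: not in the export, load not checked
```

Every figure in the output can be checked by hand, and the decision about what
to displace stays with scheduling.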

---

## Degradation — and it must not be silent

**Without a planning or schedule export**, the quote carries a stated lead time
with an explicit caveat:

> *"Lead time quoted at 8 weeks from receipt of order, based on the routing and
> normal material lead time. **This has not been checked against current shop
> load** — no schedule export was available. Confirm with scheduling before
> release."*

**Never a silent omission.** A quote with no date caveat reads as a date that
was checked, and that is precisely the wrong impression to leave with an
estimator about to commit to a customer.

Where the export exists but is stale, state the load **as of** the export's last
refresh rather than as current. A load picture from three weeks ago has missed
everything booked since, and per `../../../shared/absent-is-not-zero.md`, a
stale figure presented as current is the worst available outcome.
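
The missing and stale cases can be sketched as one function that always returns
a statement, so there is no silent path. The function name, the wording, and
the two-day staleness threshold are assumptions; the threshold would depend on
how often the plant books work.

```python
from datetime import date
from typing import Optional

STALE_AFTER_DAYS = 2  # assumption: a plant-specific threshold


def load_caveat(today: date, refreshed: Optional[date]) -> str:
    """Describe the basis of the load check. None means no export exists."""
    if refreshed is None:
        return ("Not checked against current shop load: no schedule export "
                "was available. Confirm with scheduling before release.")
    age = (today - refreshed).days
    note = f"Load checked as of {refreshed.isoformat()}."
    if age > STALE_AFTER_DAYS:
        note += (f" The export is {age} days old and misses anything booked "
                 "since. Confirm with scheduling before release.")
    return note


# Hypothetical dates: an export last refreshed three weeks ago.
print(load_caveat(date(2025, 10, 27), date(2025, 10, 6)))
```

The refresh date is stated even for a fresh export, so a badly chosen threshold
cannot make an old figure read as current.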
