# The hours step and the ladder

**Every machine hour on the internal sheet says where it came from.** An
estimator handed "op 20: 9.5 min/pc" cannot tell a number read off a current
routing from one Fusion produced with library feeds, and those two numbers
deserve very different amounts of trust. So each operation carries its rung,
its path, its cutting-data basis, its setup and run separately, a range, and
the variance against every other source that exists.

None of it reaches the customer. The customer quote carries prices; this file
is the internal sheet's business.

---

## What the hours step reads

| Input | From | When it is absent |
|---|---|---|
| Routings | `routings` tab, consolidated dataset v4, or a routing file | No rung 1. Say so per part |
| Operation actuals | `operation_actuals` tab, dataset v4, or an actuals file | No rung 2. Say so per part |
| Geometry estimate | `../../../shared/contracts/geometry-estimate.md`, from `rfq-to-quote` step 7 or typed by the estimator | No rung 3. The internal sheet says the design step did not run and why |
| Machine classes | `Machine classes` table under `### Machining data` in the `## Plant context` block: Machine class, Work centers, Cell, Setup hours, Tool change min, Basis | Setup at rung 3 cannot be taken from the plant. Name it; the estimator supplies it or the op falls to rung 4 |
| Cutting data | `Cutting data` table in the same section (Material, Tool class, SFM, Chip load ipt, Basis), or a line `Fusion tool library: <name>` | The CAM path runs on library feeds and every op is `fusion_default`, rung 4. The feature path cannot compute a cut time |
| Variance flag threshold | `Variance flag threshold: <percent>` in the same section | Use 15%, and print it as **"15% — default threshold, not plant-set"** wherever a flag depends on it |

A value tagged `Basis: assumed` in either table is used and labelled assumed on
every op it touches. It is the plant's number, recorded as a guess.
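
The threshold is the one input in the table with a fallback value, and the
fallback travels with its label. A minimal sketch that reads the
`Variance flag threshold: <percent>` line from the Plant context, where a
deferred threshold is recorded as *15% - default, not plant-set*;
`variance_threshold` is a hypothetical name.

```python
import re

DEFAULT_THRESHOLD_PCT = 15.0


def variance_threshold(plant_context: str) -> tuple[float, str]:
    """Return the threshold in percent and the label printed with it (hypothetical helper)."""
    # A deferred threshold is recorded as "15% - default, not plant-set".
    match = re.search(
        r"Variance flag threshold:\s*([0-9]+(?:\.[0-9]+)?)(.*)", plant_context
    )
    if match and "not plant-set" not in match.group(2):
        return float(match.group(1)), "plant-set"
    # No line found, or deferred: the default is returned only together with its label.
    return DEFAULT_THRESHOLD_PCT, "default threshold, not plant-set"


print(variance_threshold("Variance flag threshold: 10%"))  # (10.0, 'plant-set')
```

Returning value and label as one pair keeps a flag from printing 15% bare.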

---

## The ladder, per operation

Best available first. **The highest rung that exists for an operation is its
basis; every other rung that exists is shown beside it as a cross-check.**

| Rung | What qualifies | What does not |
|---|---|---|
| **1 — Routing** | A routing for this part **and the revision being quoted**, cited by file and row or record. A routing that records no revision is usable, labelled *"routing revision not recorded — confirm it is current for Rev X"* | A routing for another revision. It is **superseded**: shown on the internal sheet as *"Rev 1 routing — superseded, not used"*, never priced from, at any rung |
| **2 — Closed-job actuals** | Actual setup and run hours from closed production work orders for this part and operation, `actuals_confidence: recorded`. Each work order named, the count from the figures block | Actuals flagged `probable_standard`. See below |
| **3 — Geometry-derived** | Hours derived by the CAM path or the feature path from a geometry estimate whose `approval.status` is `confirmed` (or `draft`, with the estimator's explicit say-so recorded in this run), with `cutting_data_basis` of `plant_library` or `estimator_entered` | Anything on `fusion_default` cutting data. Anything from an unconfirmed model with no say-so |
| **4 — First principles** | Everything else: library feeds, a similar part's routing, the estimator's judgement, a feature path with no cutting data. **Always names what would firm it up** — *"a current routing, or plant SFM for 4140 with a 0.5 in carbide end mill"* | Never presented as anything firmer than it is |

### `probable_standard` actuals never outrank rung 3

Actuals the backflush check flagged may be the routing standard posted under a
work order number. They are shown, with their `confidence_reason`, and ranked
**below a geometry-derived estimate and above first principles.** Where the
standard they echo belongs to a superseded routing, they echo a superseded
standard: say that, too.
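
The ladder and this ranking reduce to one ordering per operation. A minimal
sketch: `Source`, `rank`, `pick_basis` and the `kind` values are hypothetical
names, 3.5 is only a sort key for "between rung 3 and rung 4", and it assumes
a geometry estimate that fails rung 3 lands at rung 4.

```python
from dataclasses import dataclass
from typing import Optional


@dataclass
class Source:  # hypothetical shape for one source of hours
    name: str
    kind: str  # "routing" (this part only), "actuals", "geometry" or "other"
    revision: Optional[str] = None
    actuals_confidence: Optional[str] = None
    approval_status: Optional[str] = None
    estimator_say_so: bool = False
    cutting_data_basis: Optional[str] = None


def rank(src: Source, quoted_rev: str) -> Optional[float]:
    """Lower is better. None means superseded: shown, never priced from."""
    if src.kind == "routing":
        # An unrecorded revision is usable; another revision is superseded.
        return 1 if src.revision in (None, quoted_rev) else None
    if src.kind == "actuals":
        if src.actuals_confidence == "recorded":
            return 2
        if src.actuals_confidence == "probable_standard":
            return 3.5  # below geometry-derived, above first principles
    if src.kind == "geometry":
        approved = src.approval_status == "confirmed" or (
            src.approval_status == "draft" and src.estimator_say_so
        )
        if approved and src.cutting_data_basis in ("plant_library", "estimator_entered"):
            return 3
    return 4  # everything else (assumption: includes geometry refused at rung 3)


def pick_basis(sources: list[Source], quoted_rev: str):
    """Split sources into the basis, its cross-checks and the superseded ones."""
    usable = [s for s in sources if rank(s, quoted_rev) is not None]
    superseded = [s for s in sources if rank(s, quoted_rev) is None]
    usable.sort(key=lambda s: rank(s, quoted_rev))
    return (usable[0] if usable else None), usable[1:], superseded


sources = [
    Source("Rev 1 routing", "routing", revision="1"),
    Source("backflushed WOs", "actuals", actuals_confidence="probable_standard"),
    Source("feature path", "geometry", approval_status="confirmed",
           cutting_data_basis="plant_library"),
]
basis, cross_checks, superseded = pick_basis(sources, quoted_rev="2")
print(basis.name)  # feature path
```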

### Actuals from an earlier revision

Where the source records it, actuals carry the revision the job ran to. Where a
drawing revision changed something this operation cuts or holds (the revision
history names it), those actuals are a cross-check for that operation, not its
basis. Operations the change did not touch keep them at rung 2, labelled with
the revision they ran at.
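
The decision is per operation, not per part. A minimal sketch for actuals
whose source records the revision, assuming the revision history has already
been read into a set of affected `op_seq` values;
`actuals_role` and `ops_changed` are hypothetical names.

```python
def actuals_role(op_seq: int, ran_at_rev: str, quoted_rev: str,
                 ops_changed: set[int]) -> tuple[str, str]:
    """Role and label for recorded actuals on one op (hypothetical helper).

    ops_changed: ops touched by any revision between ran_at_rev and quoted_rev.
    """
    if ran_at_rev == quoted_rev:
        return "rung 2", ""
    if op_seq in ops_changed:
        return "cross-check", f"ran at Rev {ran_at_rev}; the change touched this op"
    return "rung 2", f"ran at Rev {ran_at_rev}"


# Illustrative: Rev 2 changed only what op 20 cuts.
for op in (10, 20):
    print(op, actuals_role(op, "1", "2", ops_changed={20}))
```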

### Units

Setup in hours, run in minutes per piece. Where a source declares its unit,
converting between minutes and hours is exact and is shown once (*"routing 7.00 min/pc
= 0.117 h/pc"*). **Where a source's unit is undeclared, that source is not used
for that operation** until the plant says what the unit is. The dataset's
`time_unit_flag` is carried onto the sheet.
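
A minimal sketch of the conversion, assuming declared units are spelled `min`
and `h`; the helper names are hypothetical. An undeclared unit returns nothing
rather than a guess, and rounding happens only when the figure is printed.

```python
from typing import Optional

MINUTES_PER_UNIT = {"min": 1.0, "h": 60.0}  # assumed spellings


def to_minutes(value: float, unit: Optional[str]) -> Optional[float]:
    """Minutes, or None when the unit is undeclared or unknown (source not used)."""
    if unit not in MINUTES_PER_UNIT:
        return None
    return value * MINUTES_PER_UNIT[unit]


def to_hours(value: float, unit: Optional[str]) -> Optional[float]:
    """Hours, with the same refusal for an undeclared unit."""
    minutes = to_minutes(value, unit)
    return None if minutes is None else minutes / 60.0


print(f"routing 7.00 min/pc = {to_hours(7.0, 'min'):.3f} h/pc")
# routing 7.00 min/pc = 0.117 h/pc
```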

---

## Setup and run, separately, at every rung

Setup is a cost per job; run is a cost per piece. Each rung supplies both, or
says it cannot.

**A source that gives only a lumped total has an unknown split.** State it, and
**never re-amortize it**: a total of 25 hours for 200 pieces is not 0.125 h/pc
at a quantity of 50, because nobody knows how much of the 25 was setup. For the
quantity-break arithmetic, use the highest rung that does carry a split, and
show the lumped figure beside it at the quantity it came from.
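
Two different splits can produce the same 25 hours for 200 pieces and disagree
sharply at 50. A minimal sketch: both splits are invented to make the point,
and `hours_per_piece` is a hypothetical name.

```python
def hours_per_piece(setup_h: float, run_min: float, qty: int) -> float:
    """Setup is spread over the quantity; run is already per piece."""
    return setup_h / qty + run_min / 60.0


# Illustrative splits (setup h, run min/pc); each totals 25 h at 200 pieces.
splits = [(1.0, 7.2), (15.0, 3.0)]
for setup_h, run_min in splits:
    at_200 = hours_per_piece(setup_h, run_min, 200)
    at_50 = hours_per_piece(setup_h, run_min, 50)
    print(f"{at_200:.3f} h/pc at 200, {at_50:.3f} h/pc at 50")
# 0.125 h/pc at 200, 0.140 h/pc at 50
# 0.125 h/pc at 200, 0.350 h/pc at 50
```

The lumped total cannot say which of the two jobs it was.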

---

## The range, and where each bound comes from

Low, expected and high, setup and run, **on the internal sheet only.** Each
bound names what produced it:

- Rung 1: the routing standard is expected. Low and high come from recorded
  actuals for the same operation where they exist; otherwise the range is a
  single point, printed as *"no spread available"*.
- Rung 2: median of the recorded work orders is expected; the lowest and
  highest are low and high.
- Rung 3: the CAM path and the feature path bound each other where both ran;
  otherwise the cutting data's own spread where the table gives one; otherwise
  a single point.
- Rung 4: the range the stated assumptions produce, each assumption named.

**A range never comes from a percentage band nobody measured.** "±15%" with no
source is an invented number with a plus-minus sign.
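
Rungs 1 and 2 can be sketched with every bound carrying its source. The
function names, work order IDs and values are hypothetical, and the sketch
assumes low and high are reported as measured, even where the routing standard
falls outside them.

```python
from statistics import median

Bound = tuple[float, str]  # (value, what produced it)


def rung1_range(standard: float, actuals: dict[str, float]) -> list[Bound]:
    """Low, expected, high. actuals maps work order to recorded value."""
    if not actuals:
        return [(standard, "routing standard, no spread available")] * 3
    low = min(actuals, key=actuals.get)
    high = max(actuals, key=actuals.get)
    # Assumption: bounds are not clamped around the standard.
    return [(actuals[low], low), (standard, "routing standard"), (actuals[high], high)]


def rung2_range(actuals: dict[str, float]) -> list[Bound]:
    """Median of the recorded work orders is expected; the extremes are the bounds."""
    low = min(actuals, key=actuals.get)
    high = max(actuals, key=actuals.get)
    expected = (median(actuals.values()), f"median of {len(actuals)} work orders")
    return [(actuals[low], low), expected, (actuals[high], high)]


recorded = {"WO-A": 7.4, "WO-B": 6.8, "WO-C": 8.1}  # illustrative min/pc
print(rung2_range(recorded))
```

Call each once for setup and once for run. No argument takes a percentage band.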

---

## Variance

Where two or more rungs exist for an operation, compute the variance in code,
for setup and for run separately: (other − basis) ÷ basis. Put each in the
figures block.

**Flag any variance above the threshold** — the Plant context's `Variance flag
threshold`, or 15% labelled *"default threshold, not plant-set"*.
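
A minimal sketch of the calculation and the flag. It assumes the threshold
applies to the size of the variance in either direction and that a zero basis
yields no variance; the names and hours are hypothetical.

```python
from typing import Optional


def variance(other: float, basis: float) -> Optional[float]:
    """(other - basis) / basis, or None when the basis is zero (assumption)."""
    return None if basis == 0 else (other - basis) / basis


def is_flagged(var: Optional[float], threshold_pct: float) -> bool:
    """Assumption: a source below the basis flags the same as one above it."""
    return var is not None and abs(var) * 100 > threshold_pct


basis = {"setup_h": 2.0, "run_min": 10.0}  # illustrative
other = {"setup_h": 1.9, "run_min": 12.0}  # illustrative
for key in basis:  # setup and run are never blended into one variance
    var = variance(other[key], basis[key])
    print(key, f"{var:+.0%}", is_flagged(var, 15.0))
# setup_h -5% False
# run_min +20% True
```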

**Every flagged variance names its drivers.** A driver is what differs between
the two numbers: a tool-change allowance, a feed at nominal diameter, a finish pass one
source has and the other lacks, a revision change, a backflushed standard.

**An assumed plant value that accounts for more of a gap than the threshold is
named as a driver**, with its `Basis: assumed` tag. A 0.5 min tool change
across fourteen tool changes is seven minutes a piece. If the measured value is
0.15 min, the changes take 2.1 minutes, and the 4.9 minutes the assumption added
are most of a 36% gap. The estimator needs to
see that the plant's own default, not the cutting, is the variance.
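
The tool-change case can be worked through in code. A minimal sketch, assuming
an assumed value's share is measured against the basis, the same way the
variance is; the 15 min/pc basis and the function name are hypothetical.

```python
def assumed_share(assumed: float, measured: float, count: int, basis: float) -> float:
    """Fraction of the basis that an assumed per-event value adds over the measured one."""
    return (assumed - measured) * count / basis


basis_run_min = 15.0  # hypothetical basis, chosen only to illustrate
share = assumed_share(assumed=0.5, measured=0.15, count=14, basis=basis_run_min)
is_driver = abs(share) > 0.15  # default threshold, not plant-set

print(f"{share * basis_run_min:.1f} min/pc, {share:.0%} of basis, driver: {is_driver}")
# 4.9 min/pc, 33% of basis, driver: True
```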

---

## The CAM path

Runs when Fusion is connected with its Manufacturing workspace, a confirmed
geometry estimate has a `document_ref`, and cutting data exists in the Plant
context or as a named Fusion tool library. The connector calls and the
behaviors that break them are in
`../../design-space-explore/reference/cad-adapter.md` — read it before the
first call.

1. **Integrity check first** (rule 7.5). List bodies and sketches. Anything not
   in the geometry estimate's `bodies_after` / `sketches_after` fails the step.
   Repeat after the CAM step.
2. **One setup per `setups` row**, stock and stock-to-leave set explicitly
   (rule 7.6). Create operations in `op_seq` order — they cannot be reordered.
3. **Cutting data from the plant**, per op: `cutting_data_basis` is
   `plant_library` (the Plant context table, or the named Fusion tool library),
   `estimator_entered` (typed in this run by the estimator, recorded), or
   `fusion_default`. **`fusion_default` demotes the op to rung 4, labelled
   "library defaults, not plant data"** (rule 7.1). Set the tool first, feeds
   last, and read them back.
4. **Chamfers and small features** use the effective cutting diameter or the
   plant's fixed feed, never the tool's nominal diameter (rule 7.7).
5. **Generate, then poll** `isGenerating` / `hasToolpath`. Clear an existing
   toolpath before regenerating.
6. **Verify each toolpath by geometry** (rule 7.4). Read the toolpath points
   and check them against the op's intent — outside the boss, inside the
   pocket, within the hole. `isToolpathValid` is necessary, not sufficient: a
   valid toolpath has cut the wrong region before. Record per op: points read,
   points inside the intended region, pass or fail. A failed op is not timed.
7. **Read machining time per op.** Add tool changes yourself: the Plant
   context's `Tool change min` × the op's tool-change count (rule 7.2).
   `getMachiningTime` ignores the tool-change time it is given.
8. **Rough-only times are labelled rough-only** (rule 7.6). A finish pass the
   CAM setup does not cut is added by the feature path and labelled as such.

Without Fusion Manufacturing: the feature path only, and the sheet says so.
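
Steps 1, 6 and 7 are checks on data already read from Fusion, so they can be
sketched without any connector call. The helper names, the pocket and the
times are hypothetical. The sketch assumes only cutting points are passed in
(no rapids or lead-ins) and that one point outside the region fails the op.

```python
from typing import Callable, Optional

Point = tuple[float, float, float]


def integrity_ok(bodies: list[str], sketches: list[str], estimate: dict) -> bool:
    """Step 1: anything the geometry estimate does not list fails the step."""
    integrity = estimate["model"]["document_integrity"]
    return (set(bodies) <= set(integrity["bodies_after"])
            and set(sketches) <= set(integrity["sketches_after"]))


def check_toolpath(points: list[Point], in_region: Callable[[Point], bool]) -> dict:
    """Step 6: points read, points inside the intended region, pass or fail."""
    inside = sum(1 for p in points if in_region(p))
    # Assumption: pass needs at least one point and every point inside.
    return {"read": len(points), "inside": inside,
            "passed": bool(points) and inside == len(points)}


def op_run_minutes(machining_min: float, tool_changes: int,
                   tool_change_min: float, check: dict) -> Optional[float]:
    """Step 7: a failed op is not timed; tool changes are added here."""
    if not check["passed"]:
        return None
    return machining_min + tool_changes * tool_change_min


def in_pocket(p: Point) -> bool:
    """Illustrative region: a 2 in by 1 in pocket with a corner at the origin."""
    return 0 <= p[0] <= 2 and 0 <= p[1] <= 1


good = check_toolpath([(0.5, 0.5, -0.1), (1.5, 0.5, -0.1)], in_pocket)
bad = check_toolpath([(0.5, 0.5, -0.1), (3.0, 0.5, -0.1)], in_pocket)
print(op_run_minutes(4.0, 2, 0.5, good), op_run_minutes(4.0, 2, 0.5, bad))  # 5.0 None
```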

## The feature path

Always runs where a confirmed geometry estimate exists, Fusion or not. Per
operation, from its `features` rows:

1. **Setup hours** from the operation's machine class in the `Machine classes`
   table, with its basis tag.
2. **Cut time per feature** from the cutting data for the material and tool
   class: spindle speed (rpm) = SFM × 3.82 ÷ tool diameter (in); feed (in/min) =
   spindle speed × chip load × flutes; time (min) = cut length (in) ÷ feed. Tool
   diameter, flutes, stepover and depth of cut are **assumptions, named on the
   op**, because the estimator confirmed the operation list at Gate 3, not the
   tooling. Chamfers per rule 7.7.
3. **Tool changes** = count × `Tool change min`, labelled with its basis.
4. **Outside processes** carry no machine time. Their lead time — *"black
   oxide, 5 working days per lot"* — goes to the date check.
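
Steps 2 and 3 can be sketched as follows, in inch units. The function names
are hypothetical, and every number in the example is a placeholder for a plant
table value or a named assumption, not cutting data. The sketch assumes cut
length has already been derived from stepover and depth of cut.

```python
def cut_minutes(sfm: float, chip_load_ipt: float, diameter_in: float,
                flutes: int, cut_length_in: float) -> float:
    """Cut time for one feature."""
    rpm = sfm * 3.82 / diameter_in           # 3.82 is 12 / pi, rounded
    feed_ipm = rpm * chip_load_ipt * flutes  # inches per minute
    return cut_length_in / feed_ipm


def run_minutes(cut_times: list[float], tool_changes: int,
                tool_change_min: float) -> float:
    """Run per piece for one op: feature cut times plus tool changes."""
    return sum(cut_times) + tool_changes * tool_change_min


# Placeholders only: SFM and chip load would come from the Cutting data table;
# diameter, flutes and cut length are assumptions named on the op.
pocket = cut_minutes(sfm=350, chip_load_ipt=0.003, diameter_in=0.5,
                     flutes=4, cut_length_in=40)
print(f"{pocket:.2f} min cut")  # 1.25 min cut
```

For a chamfer, `diameter_in` would be the effective cutting diameter, not the
nominal one.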

No cutting data for the material: the feature path cannot compute a cut time.
That op's run falls to rung 4 unless the estimator enters cutting data, which
makes it `estimator_entered`.

**A missing row for a tool class (a reamer, a chamfer mill) is not licence to
supply one.** Time that element on the nearest row the table does have, say which row
and that it is a stand-in, and mark the element rung 4. Never a handbook SFM,
never a "typical" feed: that is a rate the model invented, with a unit.
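
A minimal sketch of the lookup. It assumes the nearest row is for the same
material and is named by the caller, since "nearest" is a judgement; the
function name, tool classes and table values are hypothetical.

```python
from typing import Optional


def cutting_row(table: dict, material: str, tool_class: str,
                stand_in: Optional[str] = None):
    """Return (row, rung, note). Every row returned comes from the plant table."""
    rows = {tc: row for (mat, tc), row in table.items() if mat == material}
    if tool_class in rows:
        return rows[tool_class], 3, ""
    if not rows:
        return None, 4, f"no cutting data for {material}"
    if stand_in not in rows:
        raise ValueError(f"name a stand-in from {sorted(rows)}")
    return rows[stand_in], 4, f"stand-in: {stand_in} row used for {tool_class}"


# Placeholder values keyed by (Material, Tool class); not cutting data.
table = {("4140", "carbide drill"): {"sfm": 200, "chip_load_ipt": 0.004}}
row, rung, note = cutting_row(table, "4140", "reamer", stand_in="carbide drill")
print(rung, note)  # 4 stand-in: carbide drill row used for reamer
```

There is no branch that builds a row, so an invented rate has no way in.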

---

## The internal sheet, per operation

One row per operation, inside the internal cost sheet's delimiters:

| Column | Holds |
|---|---|
| Op | `op_seq` and description |
| Work center / cell | From the routing, or the machine class map |
| Rung | 1–4, and *why not higher* where a higher rung was refused (superseded, `probable_standard`, unconfirmed model) |
| Path | Routing, actuals, CAM path, feature path, first principles |
| Cutting data basis | `plant_library`, `estimator_entered`, `fusion_default`, or n/a |
| Setup h | Low / expected / high, each bound's source |
| Run min/pc | Low / expected / high, each bound's source |
| Other rungs | Each with its setup and run, and the variance against the basis |
| Variance drivers | Named, assumed plant values tagged |
| Toolpath check | CAM path only: result per op, or *"not run — feature path"* |

## The operation record

Kept with the quote, because revisions re-derive from it and because one day
someone will ask how good these estimates were. Per operation: part, revision
priced to, `op_seq`, work center, machine class, rung, path, cutting data basis,
setup and run (low, expected, high, with units), the quantity breaks they were
priced at, every source cited, the geometry estimate's `document_ref` and
approval state, and the date derived. **That is enough to compare against the
actuals when the job closes, by part, revision and operation.** The comparison
itself is not built yet.

A counter-offer on price re-derives from this record. It never reopens CAD.
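
One possible shape for the record, with hours re-derived from it alone. Apart
from `op_seq`, `cutting_data_basis` and `document_ref`, the field names and all
values are hypothetical.

```python
from dataclasses import dataclass
from typing import Optional


@dataclass(frozen=True)
class Range:
    low: float
    expected: float
    high: float
    unit: str


@dataclass(frozen=True)
class OperationRecord:  # hypothetical shape
    part: str
    revision: str
    op_seq: int
    work_center: str
    machine_class: str
    rung: int
    path: str
    cutting_data_basis: str
    setup: Range  # hours per job
    run: Range    # minutes per piece
    quantity_breaks: tuple[int, ...]
    sources: tuple[str, ...]
    document_ref: Optional[str]
    approval_state: Optional[str]
    date_derived: str

    def expected_hours(self, qty: int) -> float:
        """Total expected hours at a quantity, from the record alone."""
        return self.setup.expected + qty * self.run.expected / 60.0


record = OperationRecord(  # illustrative values
    part="P-100", revision="2", op_seq=20, work_center="WC-1",
    machine_class="VMC", rung=1, path="Routing", cutting_data_basis="n/a",
    setup=Range(2.0, 2.0, 2.0, "h"), run=Range(6.0, 6.0, 6.0, "min/pc"),
    quantity_breaks=(50, 200), sources=("routings row 12",),
    document_ref=None, approval_state=None, date_derived="2025-01-01",
)
print(record.expected_hours(50))  # 7.0
```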

---

## Path A — a ROM, never a firm quote

A line is path A when the intake form line's `geometry_path` is `A`, when its
geometry estimate's `geometry_path` is `A`, or when that estimate's `origin` is
`built_from_text`: text specifications and no drawing. Every dimension was
read from text, and no tolerance came from a drawing. **The price is a rough
order of magnitude, and the quote says so on both documents, in different
words.**

- **Internal sheet.** The first line inside its delimiters reads *"ROM —
  rough order of magnitude. Path A: text specs, no drawing. Not a firm quote
  and not releasable as one."* The ladder runs as usual, and every hour is
  labelled as it would be.
- **Customer document.** It stays inside `=== CUSTOMER QUOTE — SENDABLE ===`
  but is titled **Budgetary estimate**, not quotation, and its assumptions
  carry one sentence in customer terms: *"This is a budgetary estimate based on
  the written specifications you provided, for planning only. It is not an
  offer; we will send a firm quotation on receipt of a released drawing."*
  **Nothing about how it was estimated**: not "ROM", not "rough order of
  magnitude", not text specs, path, model, hours or basis. The outbound check
  rejects them in this block like any other basis label.
- **At Gate 4** the estimator may release it as a budgetary estimate. **No
  release, override or Gate 3 yes turns it into a firm quote.** If asked to, say
  so in one line: a firm quote needs a drawing, and the drawing goes back to
  `rfq-to-quote` step 7 as path C2.
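
The path A test and the banned-term scan can be sketched as follows. This is
not the outbound check itself: the function names are hypothetical, and
case-insensitive whole-word matching is an assumption.

```python
import re
from typing import Optional

BANNED = ["ROM", "rough order of magnitude", "text specs",
          "path", "model", "hours", "basis"]


def is_path_a(intake_line: dict, estimate: Optional[dict]) -> bool:
    """Any one of the three conditions makes the line path A."""
    estimate = estimate or {}
    return (intake_line.get("geometry_path") == "A"
            or estimate.get("geometry_path") == "A"
            or (estimate.get("model") or {}).get("origin") == "built_from_text")


def banned_terms(customer_text: str) -> list[str]:
    """Banned terms present. Word boundaries keep "from" from matching "ROM"."""
    return [term for term in BANNED
            if re.search(rf"\b{re.escape(term)}\b", customer_text, re.IGNORECASE)]


print(banned_terms("ROM price, priced from estimated hours"))  # ['ROM', 'hours']
```

A word list this plain would also catch a customer's own "model number", so a
hit is a reason to read the line.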
