# The negotiation loop

**Most of an estimator's time goes into revisions, not first drafts.** That is
why the negotiation loop is core behaviour rather than a follow-up feature.

---

## A counter is not a new quote

When a customer comes back ("can you do better at 1,000?", "we need it two
weeks earlier", "drop the anodize"), **revise the existing quote in place and
preserve a change record.**

Treating a counter as a fresh quote is how a plant ends up with four versions in
circulation, no record of what was conceded, and two people quoting the same job
to the same customer at different prices. It happens constantly, and it is
entirely a bookkeeping failure.

---

## What the change record holds

Per revision:

| Field | What it holds |
|---|---|
| Revision number and date | Sequential, on one quote, not a new reference |
| What the customer asked for | In their words |
| What changed in the quote | Line by line, old value to new value |
| **Why it changed** | The reason, not just the delta |
| What was asked about but did not change | The concessions that were declined |

**That "why" row is the one that matters.** Six months later somebody needs
to know whether the price dropped because the quantity went up, because a
material price was re-checked and had fallen, or because somebody gave away four
points of margin to win the job. Those are three completely different facts, and
only one of them is repeatable.

**Record what was declined, too.** A customer who asked for 60-day terms and did
not get them will ask again on the next order, and the estimator should walk in
knowing that.
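
One way to picture the record is a single quote reference holding an
append-only list of revisions. This is a minimal sketch, not the plugin's
storage format: the class names, field names, reference, date and quantities
are all hypothetical.

```python
from dataclasses import dataclass, field
from datetime import date


# All names below are hypothetical, chosen to mirror the change record fields.
@dataclass(frozen=True)
class LineChange:
    line: str  # which quote line moved
    old: str
    new: str
    why: str   # the reason, not just the delta


@dataclass(frozen=True)
class Revision:
    number: int
    on: date
    customer_ask: str  # in the customer's words
    changes: tuple     # LineChange entries, old value to new value
    declined: tuple    # asked about, did not change


@dataclass
class Quote:
    reference: str  # one reference for the whole negotiation
    revisions: list = field(default_factory=list)

    def revise(self, on, customer_ask, changes, declined=()):
        # Refuse a change that carries no reason.
        if any(not change.why.strip() for change in changes):
            raise ValueError("every changed line needs a reason")
        # Numbering is sequential within this quote; no new reference is issued.
        number = len(self.revisions) + 1
        revision = Revision(number, on, customer_ask, tuple(changes), tuple(declined))
        self.revisions.append(revision)
        return revision

    def declined_so_far(self):
        # Every declined ask across all rounds, oldest first.
        return [ask for rev in self.revisions for ask in rev.declined]


# Illustrative values only.
quote = Quote("Q-EXAMPLE")
quote.revise(
    date(2025, 1, 15),
    "can you do better at 1,000?",
    [LineChange("quantity", "500", "1,000", "customer raised the quantity")],
    declined=["60-day terms"],
)
print(quote.declined_so_far())  # ['60-day terms']
```

Freezing each `Revision` means a later round adds to the history instead of
overwriting it.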

---

## Re-derive, do not patch

When a parameter changes, **re-run the affected buildup lines rather than
adjusting the total.**

A quantity change means setup re-amortizes across the new quantity. A material
change means a new price at a new date, a new scrap allowance, and possibly a
new routing. Patching a total by hand loses those knock-on effects and produces
a quote whose cost-basis sheet no longer reconciles with its own front page.
That sheet is exactly the document the estimator was going to defend to their
manager.

Re-derive, then show the diff against the prior revision.
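
For a quantity change, that might look like the sketch below. It assumes a
simplified three-line buildup (setup, run, material) at a single hourly rate;
the function names and every number are hypothetical.

```python
from decimal import Decimal


def buildup(qty, setup_hours, run_hours, rate, material):
    """Per-piece cost lines. Hypothetical three-line buildup, one hourly rate."""
    return {
        "setup": setup_hours * rate / qty,  # amortized across the quantity
        "run": run_hours * rate,            # per piece, independent of quantity
        "material": material,               # assumed unchanged by quantity here
    }


def diff(old, new):
    """Lines whose value moved, as (old, new) pairs."""
    return {line: (old[line], new[line]) for line in new if old[line] != new[line]}


# Illustrative inputs, shared by both revisions.
inputs = dict(
    setup_hours=Decimal("4"),
    run_hours=Decimal("0.02"),
    rate=Decimal("75"),
    material=Decimal("0.90"),
)
prior = buildup(500, **inputs)
revised = buildup(1000, **inputs)  # re-run the lines, do not adjust the total

# The total is always the sum of the lines, so the two cannot drift apart.
print(f"{sum(prior.values()):.2f} -> {sum(revised.values()):.2f}")  # 3.00 -> 2.70
print(list(diff(prior, revised)))  # ['setup']
```

The diff names the one line that moved, so the $0.30 drop is traceable to setup
amortization rather than appearing as an unexplained change in the total.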

**Re-derive from the stored operation record** (`hours-ladder.md`, *The
operation record*): the rung, path, setup and run per operation as priced. A
quantity change re-amortizes setup from it; a price counter re-prices from it.
**A price counter never reopens CAD** and never re-runs the hours step, because
nothing about the part changed.

**A drawing revision is not a counter.** A new revision can change what every
operation cuts, so it goes back to `rfq-to-quote` step 7 for a new geometry
estimate and a new Gate 3, and the hours are derived again. Pricing a new
revision on the old revision's hours is the same mistake as pricing it on a
superseded routing.
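
The split between a counter and a drawing revision can be sketched as a guard
on the stored hours. The class names, field types and values
are hypothetical, and `hours-ladder.md` defines the real record.

```python
from dataclasses import dataclass
from decimal import Decimal


@dataclass(frozen=True)
class Operation:  # hypothetical shape for one operation as priced
    rung: str
    path: str
    setup_hours: Decimal  # per lot
    run_hours: Decimal    # per piece


@dataclass(frozen=True)
class OperationRecord:
    operations: tuple


class NeedsNewEstimate(Exception):
    """The stored hours do not apply to this drawing revision."""


def hours_per_piece(record, priced_rev, drawing_rev, qty):
    # A different drawing revision must not reuse the stored hours.
    if drawing_rev != priced_rev:
        raise NeedsNewEstimate("back to rfq-to-quote step 7 and a new Gate 3")
    # Same drawing: only the setup amortization depends on the quantity.
    return sum(op.setup_hours / qty + op.run_hours for op in record.operations)


# Illustrative values only; the rung and path labels are placeholders.
record = OperationRecord((
    Operation("rung-x", "path-1", Decimal("2"), Decimal("0.01")),
    Operation("rung-x", "path-2", Decimal("1"), Decimal("0.005")),
))
print(hours_per_piece(record, "A", "A", 500))   # 0.021
print(hours_per_piece(record, "A", "A", 1000))  # 0.018
```

A price counter calls `hours_per_piece` with the same revision and quantity and
gets the same hours back. Asking for revision `"B"` raises instead of returning
a number that looks usable.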

---

## Margin concessions are shown, never absorbed

If the revision is a price drop with no change in scope, then **margin moved**,
and the change record says so explicitly with the before and after.

The temptation is to present a lower price as though something in the cost
changed. It did not. An estimator needs to see the margin line move so they know
how much room is left before the next round, and a manager needs to see it to
know what the job is actually worth.
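
A short worked example of the before and after, assuming margin is measured as
a share of price, (price - cost) / price; a shop that quotes on markup would use
a different formula. The function names and the figures are hypothetical.

```python
from decimal import Decimal


def margin_pct(price, cost):
    # Assumption: margin as a percentage of price, not markup on cost.
    return (price - cost) / price * 100


def concession_line(cost, old_price, new_price):
    """Change record text for a price drop at unchanged cost."""
    before = margin_pct(old_price, cost)
    after = margin_pct(new_price, cost)
    return f"margin {before:.1f}% -> {after:.1f}% ({after - before:+.1f} points)"


# Illustrative values: one cost figure is used for both revisions.
line = concession_line(Decimal("3.00"), Decimal("4.00"), Decimal("3.80"))
print(line)  # margin 25.0% -> 21.1% (-3.9 points)
```

Taking a single `cost` argument is deliberate: the drop has nowhere to land
except the margin line.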

---

## Watch for scope creeping in with the counter

Customers frequently bundle a scope change into what sounds like a price
negotiation. *"Can you do $3.80? And we'd need the first article two weeks
earlier."*

**Separate those.** Price the scope change as a scope change, show it as its own
line in the revision, and let the estimator decide whether it is a concession or
a new requirement. A scope change absorbed silently into a price negotiation is
how margin disappears without anyone being able to point at where.
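
A minimal sketch of separating the $3.80 counter into two lines. Only the $3.80
comes from the example; the prior price, unit cost, expedite cost, quantity and
function name are hypothetical. It also assumes margin is a share of price and
that a billed scope change is passed through at cost.

```python
from decimal import Decimal


def split_counter(prior_price, asked_price, unit_cost, scope_cost, qty):
    """Show price and scope as separate lines, with the margin for each choice."""
    scope_per_piece = scope_cost / qty
    cost = unit_cost + scope_per_piece  # the scope change is a real cost either way

    def margin(price):
        # Assumption: margin as a percentage of price, rounded to one decimal.
        return round((price - cost) / price * 100, 1)

    return {
        "price change": asked_price - prior_price,
        "scope change cost": scope_per_piece,
        # The plant carries the scope cost at the asked price.
        "margin if concession": margin(asked_price),
        # Assumption: the scope cost is added to the asked price with no markup.
        "margin if new requirement": margin(asked_price + scope_per_piece),
    }


# Illustrative values, apart from the 3.80 asked price.
result = split_counter(
    prior_price=Decimal("4.00"),
    asked_price=Decimal("3.80"),
    unit_cost=Decimal("3.00"),
    scope_cost=Decimal("150"),  # hypothetical cost of the earlier first article
    qty=1000,
)
print(result["margin if concession"])       # 17.1
print(result["margin if new requirement"])  # 20.3
```

The function returns both outcomes and picks neither; that choice stays with
the estimator.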

---

## Every revision goes through the gate

A revision is a customer-facing document like any other. It is drafted, shown
with its diff, and **released by the estimator.** Nothing goes out merely
because it is the second version of something already approved.
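
As a rough model of that rule, release state can live on each revision so that
it never carries forward. The class, fields and method names are hypothetical.

```python
from dataclasses import dataclass
from typing import Optional


@dataclass
class Revision:  # hypothetical model of the gate
    number: int
    diff_shown: bool = False
    released_by: Optional[str] = None

    def release(self, estimator):
        # The diff has to be shown before the estimator can release.
        if not self.diff_shown:
            raise RuntimeError("show the diff before release")
        self.released_by = estimator

    def can_send(self):
        return self.released_by is not None

    def next_revision(self):
        # Starts as a fresh draft: neither diff nor release state is inherited.
        return Revision(self.number + 1)


first = Revision(1, diff_shown=True)
first.release("estimator")
second = first.next_revision()
print(first.can_send(), second.can_send())  # True False
```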
