---
name: rfq-to-quote
description: "Runs the whole RFQ-to-quote chain end to end: reads the inquiry and its drawings, checks it against what the plant can build, drafts the questions back, returns a provisional bid/no-bid, pulls cost history, routings and closed-job actuals, builds an internal estimating model in Fusion where connected (from the drawing, a prior part's model saved as new, text specs as a ROM only, or a STEP file), derives machine hours per operation with each hour's basis labelled, and drafts the quote with its cost basis shown. Four approval gates, and the chain pauses for days while the customer answers. Use when someone says \"run the RFQ chain,\" \"take this RFQ all the way to a quote,\" \"quote this end to end,\" \"quote this from the drawing,\" or names an inquiry and asks for the full workflow."
compatibility: "Requires none. Chains customer-inquiry-intake, data-consolidate and quote-build, and runs the design step itself. Reads Microsoft 365 and NetSuite or Infor M3 where connected, and Autodesk Fusion (desktop, open) for the design step and CAM hours; runs on a pasted RFQ and file exports with no connector, with every missing piece labelled. Nothing reaches a customer without the estimator releasing it. Resumable: answers arriving days later re-enter the chain rather than starting a new one."
---

# RFQ to Quote

Chain 1. `customer-inquiry-intake` → `data-consolidate` → design step →
`quote-build`.

**This chain does not run in one sitting**, and building it as though it does
is the main way it goes wrong. Steps 1 to 5 happen when the RFQ lands. Then it
pauses while the customer answers, often for days, which is usually the longest
single stretch in quote turnaround. Treat the inquiry as resumable state.

**Every member step runs through its member skill: load that skill's SKILL.md
before the step, and produce what it produces.** Steps 1 to 5 are
`customer-inquiry-intake`; step 6 is `data-consolidate`, backflush check
included; steps 9 to 11 are `quote-build` with its
`../quote-build/reference/hours-ladder.md`, ending in its two delimited
documents. A chain that prices from what it remembers of its members, rather
than from their files, drops exactly the rules that make the price defensible:
the ladder, the default variance threshold, the outbound check.

**Quick start**

```
→ Steps 1-5 on arrival. Then STOP and wait for the customer
→ Step 3 can short-circuit: a hard disqualifier ends the sequence before we ask anything
→ Step 5 never waits. Provisional score on what is known
→ Answers re-enter at step 2, NOT step 5. The gaps register shrinks and step 5 re-scores
→ No answer? Stale. Never cancelled, never declined
→ Step 6 BEFORE step 7: a current-revision routing makes the design a cross-check, not the basis
→ Step 7 builds an internal model per path: C2 drawing, B prior model saved as new, A text (ROM only), C1 STEP (unverified)
→ Integrity check before and after every CAD step. The prior model is never overwritten
→ Fusion missing? Hand-entered features or no design step. Labelled, never a stop at step 7
→ Step 7 can be skipped; Gate 3 never is. A repeat part stops there too, on its routing and tolerances
→ Four gates: send questions, confirm bid/no-bid, confirm the design, release the quote
```

---

## Inputs

**First, find the plant setup.** From the task's own folder (never `cd` into
the plugin), run
`python3 -I <this skill's folder>/../../shared/scripts/plant_setup.py find`.
Carry out its `setup_page_first` step, then read the profile at `profile_path`
and any rates at `rates_path`, per `../../shared/replies.md`.

| Input | Source | Form |
|---|---|---|
| The RFQ and its drawings | M365 mail and attachments, a folder, or pasted | PDF, XLSX, DOCX, image, email body, STEP |
| Customer answers, when they arrive | Conversation, or a forwarded reply | Text |
| Routings and closed-job operation actuals | Through `data-consolidate` | Dataset v4 |
| Machining data | `### Machining data` in the `## Plant context` block | Config |
| Fusion, for the design step | The desktop app, with the connector | Live CAD connection |
| Everything else | Whatever the three member skills read | See each skill |

---

## The twelve steps

**1. The RFQ arrives**, in whatever format the customer sent it. Hand it to
`customer-inquiry-intake`. A multi-attachment package is one inquiry.

**2. Extract into the intake form**, with missing fields and ambiguous fields
flagged separately, every tolerance recording how it was read, and **each
line's `geometry_path` classified**: `C2` drawing, `C1` STEP, `B` prior part,
`A` text only, or `none`. This is also where a customer's later answer
re-enters.
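
When a line arrives with more than one kind of source, the classification needs
an order. A minimal sketch follows. The function and its flags are hypothetical,
and the precedence is an assumption inferred from how step 7 describes each path
(B applies a drawing's changes; C1 is a STEP file with no drawing). The intake
form contract is the authority.

```python
def classify_geometry_path(has_drawing: bool, has_step: bool,
                           has_prior_part: bool, has_text_specs: bool) -> str:
    """Hypothetical helper: return the `geometry_path` code for one RFQ line."""
    # Assumption: B needs a drawing, because it applies the drawing's changes.
    if has_drawing and has_prior_part:
        return "B"
    if has_drawing:
        return "C2"
    # Assumption: a STEP file decides the path only when no drawing came with it.
    if has_step:
        return "C1"
    if has_text_specs:
        return "A"
    return "none"


# A drawing and a STEP file together classify as C2 under this ordering.
print(classify_geometry_path(True, True, False, False))  # C2
```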

**3. Check against the plant's constraints.** A **hard disqualifier stops the
sequence here** with a no-bid recommendation and its specific reason, before
the plant engages the customer at all. There is no point asking five questions
about a part the plant cannot make.

Two limits, both load-bearing. It stops the *sequence*, not the inquiry: the
estimator can override and proceed, and the inquiry stays open. And only
violations determinable from **stated facts** qualify. Anything resting on a
missing field is a scoring input for step 5, not a stop.
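
Both limits can be sketched in one screen. The function, its result keys and
the limit values are hypothetical, and it assumes every plant limit is a simple
upper bound, which a real capability profile will not be.

```python
def screen_line(stated: dict, limits: dict, override: bool = False) -> dict:
    """Hypothetical step 3 screen. Assumes each limit is an upper bound."""
    violations, unknowns = [], []
    for field, limit in limits.items():
        value = stated.get(field)
        if value is None:
            # A missing field never stops the sequence; step 5 scores it.
            unknowns.append(field)
        elif value > limit:
            # Only a stated fact can be a hard disqualifier.
            violations.append(f"{field} {value} exceeds plant limit {limit}")
    return {
        "stop_sequence": bool(violations) and not override,
        "inquiry_open": True,  # the stop never closes the inquiry
        "reasons": violations,
        "score_at_step_5": unknowns,
    }


# Illustrative values only: length is stated and too long, weight is missing.
result = screen_line({"length_mm": 620}, {"length_mm": 500, "weight_kg": 50})
print(result["reasons"])  # ['length_mm 620 exceeds plant limit 500']
```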

**4. Draft the open questions** back to the customer, as sendable email text.
Include a question for any drawing with no revision and for any change the
customer says is pending. **Gate 1:** the estimator sends them. Nothing goes to
a customer from here. When the estimator says the questions are sent, record
`questions_sent_at` and `_by`, and add Gate 1 to `gates_passed`: the stale
clock starts there.

**5. Return the provisional bid/no-bid**, with its reasoning and the specific
unanswered questions that would change it, **per line as well as overall**: an
RFQ whose lines deserve different answers is `partial`, and each line carries
its own `line_recommendation`. **Gate 2:** the estimator confirms or declines,
per line where the lines differ, and `bid_decision_basis` records the
recommendation they ruled on. Record a yes as Gate 2 in `gates_passed`.
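
The roll-up from lines to the overall answer is small enough to sketch. The
values `bid`, `no_bid` and `partial` come from the intake form contract; the
function name is a placeholder.

```python
def overall_recommendation(line_recommendations: dict) -> str:
    """Hypothetical roll-up of {line number: line_recommendation}."""
    distinct = set(line_recommendations.values())
    if not distinct:
        raise ValueError("an inquiry needs at least one line")
    # All lines agree: that answer is the overall one. Otherwise it is partial.
    return distinct.pop() if len(distinct) == 1 else "partial"


# "bid" and "no_bid" are the intake form contract's values.
print(overall_recommendation({1: "bid", 2: "no_bid"}))  # partial
```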

**Step 5 never waits.** Most RFQs arrive with at least one gap, so a
recommendation that blocked on answers would stall the chain on nearly all of
them. It sits after the questions rather than at the front because a sound call
often needs those questions already in flight, but it is still ahead of every
costing step.

**Then the chain stops.** While any drafted question is unanswered, the first
pass ends here, and says so in these terms: *"Paused after step 5, at Gate 1 and
Gate 2 — the questions are drafted for you to send, and the bid/no-bid is
provisional until you confirm it. Steps 6 to 11 run when the customer answers,
or when you tell me to quote with those questions as exclusions."* **No
customer-facing quote — no price, no lead time, no terms — is drafted in the
same pass as the questions it depends on**, even when the request was "take
this all the way to a quote." A quote built on an open question prices a guess,
and once it exists it gets sent. The estimator may still choose to quote on
exclusions; that is their call at Gate 2, made after seeing the questions, not
a default.
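
One way to read the pause rule is as a guard in front of step 6. This is a
sketch; the function and all four parameters are hypothetical names for facts
the chain already holds.

```python
def may_continue_past_step_5(open_questions: list,
                             gate2_yes: bool,
                             questions_drafted_this_pass: bool,
                             quote_on_exclusions: bool) -> bool:
    """Hypothetical guard: True when costing and quoting may begin."""
    if not gate2_yes:
        return False
    if not open_questions:
        return True
    # Never the same pass as the questions the quote depends on.
    if questions_drafted_this_pass:
        return False
    # Questions still open: only the estimator's explicit choice proceeds.
    return quote_on_exclusions
```

The same-pass test comes before the exclusions test on purpose: the estimator
has to have seen the questions before choosing to quote around them.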

**A pause is saved, so a new session can resume it.** Save the intake form on
the Open work page under the name the contract gives it, with `open_questions`
word for word as sent. Set `paused_at_step` and `waiting_on`, and write the
inquiry's line to the page's `## Open inquiries` block, per
`../../shared/contracts/intake-form.md` and `../../shared/replies.md`. Name the
page and the file on it. On resume, bring in the page, read the inquiry's line,
open the form from it, and continue at `paused_at_step`; never start the
inquiry over.
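
A minimal sketch of the save and resume pair, with an in-memory dict standing in
for the Open work page. That stand-in and both function names are assumptions;
the field names are the ones above.

```python
import copy


def save_pause(page: dict, inquiry_id: str, form: dict,
               step: int, waiting_on: str) -> None:
    """Hypothetical: store a snapshot of the intake form with its pause point."""
    saved = copy.deepcopy(form)  # later edits to `form` cannot alter the snapshot
    saved["paused_at_step"] = step
    saved["waiting_on"] = waiting_on
    page[inquiry_id] = saved


def resume(page: dict, inquiry_id: str) -> tuple:
    """Hypothetical: return (step, form). An unknown id raises KeyError
    rather than silently starting a fresh inquiry."""
    form = page[inquiry_id]
    return form["paused_at_step"], form


open_work = {}  # assumption: stands in for the Open work page
save_pause(open_work, "EH-RFQ-0912",
           {"open_questions": "1. Which drawing revision applies?"},
           step=5, waiting_on="customer")
print(resume(open_work, "EH-RFQ-0912")[0])  # 5
```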

**6. Pull cost history, comparables, routings and operation actuals** via
`data-consolidate` and the ERP, with the backflush check. Load
`../data-consolidate/SKILL.md` first. When actuals agree within 1%, all of them
are `probable_standard`, not only the one that happens to equal the routing.
**This runs before the design step on purpose:** where a current-revision
routing or trustworthy actuals exist, the model is a cross-check, not the basis.
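
The labelling can be sketched as below, with the two tests `data-consolidate`
runs on run hours per unit: within 1% of the routing's run standard, or two or
more work orders within about 1% of each other. Everything else is `recorded`.
The function name is hypothetical; `data-consolidate` owns the real check.

```python
def label_actuals(hours: list, run_standard=None,
                  tolerance: float = 0.01) -> list:
    """Hypothetical backflush check over one operation's run hours per unit."""
    def close(a, b):
        return abs(a - b) <= tolerance * min(a, b)

    labels = []
    for i, value in enumerate(hours):
        matches_routing = run_standard is not None and close(value, run_standard)
        # Every work order that agrees with another one is flagged.
        matches_other = any(close(value, other)
                            for j, other in enumerate(hours) if j != i)
        flagged = matches_routing or matches_other
        labels.append("probable_standard" if flagged else "recorded")
    return labels


# Illustrative hours: 2.01 does not equal a 2.00 routing, but is flagged too.
# 2.60 agrees with nothing and stays recorded.
print(label_actuals([2.00, 2.01, 2.00, 2.60], run_standard=2.00))
```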

**7. The design step.** Read `reference/design-step.md` before the first CAD
call. For each line, build the internal estimating model in a new Fusion
document by that line's path, every feature citing its source, with the
document-integrity check before and after:

- **C2:** build from the drawing.
- **B:** open a different prior part's model, apply the drawing's changes and
  save as a new document. The prior model is never overwritten. Fall back to C2
  when it is unavailable.
- **A:** build from text specs, every dimension `from_text`. **A ROM only,
  never a firm quote.**
- **C1:** import the STEP and read it. Nothing is generated, and **the import
  is unverified**.

Emit the **geometry estimate**, `approval.status: draft`, per
`../../shared/contracts/geometry-estimate.md`. The step is **skipped for a line
with a current-revision routing** unless the estimator asks for a cross-check.
Skipping step 7 never skips step 8.
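
The skip and fallback rules, together with the Fusion rows under *Degradation*,
amount to a small decision function. This sketch makes no CAD calls; the action
names are hypothetical, and skipping a `none` line is an assumption.

```python
BUILD_ACTIONS = {  # hypothetical action names
    "C2": "build_from_drawing",
    "B": "adapt_prior_and_save_as_new",
    "A": "build_rom_from_text",
    "C1": "import_step_unverified",
}


def plan_design_step(path: str, fusion: bool, current_routing: bool,
                     cross_check: bool = False,
                     prior_model_available: bool = True) -> dict:
    """Hypothetical: choose step 7's action for one line."""
    if current_routing and not cross_check:
        action = "skip"
    elif path == "none":
        action = "skip"  # assumption: nothing to model from
    elif not fusion:
        action = ("read_step_as_text_unverified" if path == "C1"
                  else "offer_hand_entered_features")
    elif path == "B" and not prior_model_available:
        action = BUILD_ACTIONS["C2"]  # B falls back to C2
    else:
        action = BUILD_ACTIONS[path]
    # Every branch, including a skip, leads to Gate 3.
    return {"action": action, "next_step": 8}
```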

**8. Gate 3 — the estimator confirms the design.** The model, the tolerance
reading, the datum assumptions (every `inferred` datum, by name), the operation
list, and the open questions the model raised. **Every line stops here,
a repeat part included.** A line with no model (a repeat part, a current
routing, no Fusion) is shown the operation list it would be priced from and the
tolerance reading (for a part named by number only, the revision its routing is for, and
that no drawing was read): *"Paused at Gate 3, step 8. Line 1 is a repeat part, so no
model was built. Confirm or correct its operation list and tolerance reading
below; I price it after your yes."* A Gate 2 yes or "same as last time" is not a Gate 3 yes, and the
turn that shows the list does not also price it. **No hour or price is computed
for a line until this yes, or an override the estimator gives and the record
keeps.** Record the yes, with its lines and revision, in the intake form's
`gates_passed`.
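
Because the yes is recorded with its lines and revision, checking it is a
lookup on all three. A sketch: a Gate 3 entry in `gates_passed` names its
lines and revision; the key names are placeholders and the function name is
hypothetical.

```python
def may_price(gates_passed: list, line: int, revision: str,
              recorded_override: bool = False) -> bool:
    """Hypothetical: True when hours and price may be computed for this line."""
    if recorded_override:
        return True
    # The gate number is tested first, so entries for other gates
    # need no `lines` or `revision` keys.
    return any(
        entry["gate"] == 3
        and line in entry["lines"]
        and entry["revision"] == revision
        for entry in gates_passed
    )


# Illustrative values.
gates = [{"gate": 2},
         {"gate": 3, "lines": [1], "revision": "B"}]
print(may_price(gates, 1, "B"), may_price(gates, 1, "C"))  # True False
```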

**9. The hours step**, through `quote-build`. Load `../quote-build/SKILL.md`
and `../quote-build/reference/hours-ladder.md` first. Run the CAM path where
Fusion Manufacturing and plant cutting data exist, and the feature path always.
The result is setup hours and run minutes per operation, low, expected and
high, each labelled with its basis, each toolpath verified by geometry.
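
Setup is in hours and run is in minutes, so the two need converting before they
can be compared. A sketch, assuming run minutes are per piece and setup is paid
once per order; the function, the basis label and the numbers are illustrative.

```python
def operation_hours(setup_hours: dict, run_minutes: dict,
                    quantity: int, basis: str) -> dict:
    """Hypothetical: low/expected/high hours for one operation."""
    result = {"basis": basis}
    for case in ("low", "expected", "high"):
        # Assumption: run minutes are per piece; setup occurs once.
        result[case] = {
            "setup_h": setup_hours[case],
            "run_h": quantity * run_minutes[case] / 60,
        }
    return result


op = operation_hours({"low": 1.0, "expected": 1.5, "high": 2.0},
                     {"low": 5, "expected": 6, "high": 9},
                     quantity=60, basis="feature path")
print(op["expected"])  # {'setup_h': 1.5, 'run_h': 6.0}
```

Setup and run stay in separate keys rather than one total, since the ladder in
step 10 treats them apart.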

**10. The ladder per operation**, through `quote-build`: routing, then
recorded actuals, then geometry-derived, then first principles. Report the
variance where two rungs exist, keep setup and run apart, raise capability
flags, and run the load check by work center.
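
The rung order can be sketched as a first-available pick, with every other rung
that exists shown beside it as a cross-check. The key names are placeholders.
Variance and its threshold belong to `quote-build` and are left out, as are
`probable_standard` actuals, which rank below a geometry-derived estimate and
above first principles.

```python
RUNGS = ("routing", "recorded_actuals", "geometry_derived", "first_principles")


def climb_ladder(estimates: dict) -> dict:
    """Hypothetical: pick the basis for one operation's setup or run figure.
    Pass None (or omit the key) for a missing or superseded rung, and never
    pass probable_standard actuals as recorded_actuals."""
    available = [(number, name, estimates[name])
                 for number, name in enumerate(RUNGS, start=1)
                 if estimates.get(name) is not None]
    if not available:
        raise ValueError("no rung available")
    rung, basis, hours = available[0]
    return {"rung": rung, "basis": basis, "hours": hours,
            "cross_checks": available[1:]}


# Illustrative hours.
pick = climb_ladder({"routing": 2.0, "geometry_derived": 2.5})
print(pick["rung"], pick["cross_checks"])  # 1 [(3, 'geometry_derived', 2.5)]
```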

**11. The customer quote and the internal sheet**, as `quote-build` emits them:
`=== CUSTOMER QUOTE — SENDABLE ===` and
`=== INTERNAL COST SHEET — NOT FOR CUSTOMER ===`, each closed with
`=== END ===`, the outbound check run on the first. **Gate 4:** the estimator
reviews and releases.
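
The delimiters let a check run on the customer document alone. In this sketch
both functions are hypothetical, and the term scan is a simple stand-in, not
the outbound check that `quote-build` defines.

```python
CUSTOMER = "=== CUSTOMER QUOTE \u2014 SENDABLE ==="
INTERNAL = "=== INTERNAL COST SHEET \u2014 NOT FOR CUSTOMER ==="
END = "=== END ==="


def extract_block(reply: str, header: str) -> str:
    """Hypothetical: text between `header` and the next END line.
    Raises ValueError if either delimiter is missing."""
    lines = reply.splitlines()
    start = lines.index(header) + 1
    stop = lines.index(END, start)
    return "\n".join(lines[start:stop])


def leaked_terms(customer_text: str, internal_terms: list) -> list:
    """Stand-in scan: internal terms found in the customer text, any case."""
    lowered = customer_text.lower()
    return [term for term in internal_terms if term.lower() in lowered]


# Illustrative reply; the term list is an assumption.
reply = "\n".join([CUSTOMER, "Line 1: 60 pcs", END,
                   INTERNAL, "Line 1: rung 3", END])
print(leaked_terms(extract_block(reply, CUSTOMER), ["rung", "variance"]))  # []
```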

**12. When something comes back.** See *Resuming*, below.

---

## Approval gates

**Four, and the count matters** — a reader who thinks there are three has lost
the one that stops an unconfirmed model pricing a job, and a reader who thinks
there are two has lost the one that stops mail reaching a customer.

| Gate | Where | What it protects |
|---|---|---|
| 1 | Step 4 | The estimator sends the questions. No mail leaves on anyone's behalf |
| 2 | Step 5 | The estimator confirms bid/no-bid. This is what makes the chain valuable rather than merely fast |
| 3 | Step 8 | The estimator confirms the model, the tolerance reading, the datum assumptions and the operation list; for a repeat part, the operation list and tolerance reading. Hours are derived from what was confirmed, not from what was generated |
| 4 | Step 11 | The estimator releases the quote |

Nothing reaches a customer without human release. The generated model never
reaches a customer at all.

**Asked where sign-off is needed, answer with this table**: each gate, its
step, and what the estimator does there. "All four gates are still with the
estimator" is true and tells them nothing. Whenever the chain stops, it names
the gate and the step it stopped at. What a yes at a gate does and does not
cover, including that a Gate 3 yes does not carry to a later drawing revision,
is set out in `../../shared/approval-gates.md`.

---

## Resuming

### When the answers come back

**An answer is new source material.** It re-enters at **step 2**, not step 5 —
it is extracted like anything else with its own source reference, the gaps
register shrinks, and step 5 re-scores on the fuller picture.

It **revises the existing inquiry**. It never opens a new one. When the
inquiry came from the Open work page, **the reply's first line says so**:
*"Picking up EH-RFQ-0912 from your Open work page, paused at step 5."* Match
each answer to its question by the numbers in the saved `open_questions`.
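
Matching by number might look like this sketch. `open_questions` is saved as
text, numbered as sent; here its questions and the answers have already been
split out by question number. The function, its result keys and the sample
text are hypothetical.

```python
def match_answers(questions: dict, answers: dict) -> dict:
    """Hypothetical: pair answers with saved questions by number."""
    return {
        # Each pair re-enters at step 2 as new source material.
        "answered": {n: (questions[n], text)
                     for n, text in answers.items() if n in questions},
        # Partial answers are normal: the rest stay open.
        "still_open": {n: q for n, q in questions.items()
                       if n not in answers},
        # Numbers that match no saved question are surfaced, not guessed at.
        "unmatched": sorted(set(answers) - set(questions)),
    }


matched = match_answers({1: "Which revision?", 2: "Which finish?"},
                        {1: "Rev C", 7: "See attached"})
print(matched["still_open"], matched["unmatched"])  # {2: 'Which finish?'} [7]
```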

**Where an answer flips the recommendation, say so and say why.** A
recommendation that silently reverses between two readings is worse than either
version of it. **And an earlier Gate 2 yes lapses**: it covered the
recommendation as shown in `bid_decision_basis`, not the new one. Return the
overall decision, and the changed line's decision, to `draft`, set
`bid_decision_reset` to what changed, and ask Gate 2 again, naming the change.
Never quote a line on a yes given before it flipped.
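
A sketch of the lapse. `shown_recs` stands for the per-line recommendations the
estimator ruled on, as recorded in `bid_decision_basis`, and `lines` for the
line items by number. A decline is not reset this way. The function and its
arguments are hypothetical.

```python
def lapse_gate2_if_flipped(form: dict, lines: dict, shown_recs: dict,
                           new_recs: dict, when: str) -> list:
    """Hypothetical: reset the Gate 2 yes when a re-score changes a line.
    Mutates `form` and `lines` and returns the flipped line numbers."""
    flipped = [line for line, rec in new_recs.items()
               if shown_recs.get(line) != rec]
    if flipped and form["bid_decision_state"] == "confirmed":
        form["bid_decision_state"] = "draft"
        for line in flipped:
            if lines[line]["line_bid_decision"] != "declined":
                lines[line]["line_bid_decision"] = "draft"
        changes = "; ".join(
            f"line {line}: {shown_recs.get(line)} -> {new_recs[line]}"
            for line in flipped)
        form["bid_decision_reset"] = f"{changes} ({when})"
    return flipped


form = {"bid_decision_state": "confirmed"}
lines = {1: {"line_bid_decision": "confirmed"},
         2: {"line_bid_decision": "confirmed"}}
lapse_gate2_if_flipped(form, lines, {1: "bid", 2: "bid"},
                       {1: "bid", 2: "no_bid"}, "2026-11-12")
print(form["bid_decision_reset"])  # line 2: bid -> no_bid (2026-11-12)
```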

### When a revised drawing arrives

**A new drawing revision re-runs step 7** for the lines it touches: a new
model, a new geometry estimate, a new Gate 3. The previous Gate 3 yes covered
the previous revision and nothing else. Hours and price follow from the new
confirmation.

### When the customer counters on price

**A price counter does not re-run step 7 and never reopens CAD.** Nothing about
the part changed. `quote-build` re-derives from the stored operation record,
and the revision goes through Gate 4 like any other.
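
The three kinds of return differ mainly in where they re-enter. A sketch of that
routing: the event names are hypothetical. A price counter never re-runs the
hours step; it is re-priced from the stored operation record and goes through
Gate 4 at step 11.

```python
REENTRY = {  # hypothetical event names
    "customer_answer": {"step": 2},
    "revised_drawing": {"step": 7, "reruns_step_7": True},
    # Re-derive from the stored operation record, then Gate 4 at step 11.
    "price_counter": {"step": 11, "reruns_step_7": False},
}


def reentry_point(event: str) -> dict:
    """Hypothetical: where a returning event re-enters the same inquiry."""
    if event not in REENTRY:
        raise ValueError(f"unknown event: {event}")
    # No event opens a new inquiry; each revises the existing one.
    return {**REENTRY[event], "new_inquiry": False}
```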

### When they never come back

After the stale interval (`MFG_RFQ_STALE_DAYS`, the profile, or 5 business days
by default, per `customer-inquiry-intake`), the inquiry surfaces as **stale**,
carrying its provisional recommendation and its still-open questions, so the
estimator either quotes it with exclusions or drops it deliberately.

**A declined inquiry is never surfaced as stale**: it has been decided.

**Stale is a visibility change, never a status change.** Nothing here cancels,
declines, closes or no-bids an inquiry because a customer went quiet. Letting
it go quiet is how an RFQ joins the unbid book, which is one of this chain's
own metrics.
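
A sketch of the interval and the check. The environment variable outranks the
profile, and the check reads the `stale_after` date saved on the inquiry's line
on the Open work page. The function names are hypothetical.

```python
import os
from datetime import date


def stale_interval(profile_days=None, env=None) -> int:
    """Order: MFG_RFQ_STALE_DAYS, then the profile, then 5."""
    env = os.environ if env is None else env
    raw = env.get("MFG_RFQ_STALE_DAYS")
    if raw:
        return int(raw)
    return profile_days if profile_days is not None else 5


def is_stale(stale_after: date, today: date,
             has_open_questions: bool, declined: bool) -> bool:
    """Read-only: reports visibility and changes no status."""
    # A declined inquiry is already decided.
    if declined or not has_open_questions:
        return False
    return today > stale_after


print(stale_interval(env={}))  # 5
print(is_stale(date(2026, 11, 17), date(2026, 11, 18), True, False))  # True
```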

---

## Output

**Every document this skill produces is printed in the reply, in full.**
Saving a copy to a file as well is fine (Word or Excel per
`../../shared/replies.md`, never `.txt`); a file *instead of* the reply is not.
The person reads the reply, and every delimited block and outbound check lives
in it. A document only on disk has been neither seen nor checked.
**A record handed to another skill is saved and summarised, never pasted as
raw YAML**; memory blocks are written where the plant's memory lives; and the
name on an approval is asked, never taken from the account. All three per
`../../shared/replies.md`.

The chain outputs everything the member skills produce, in order: the intake
form, the open questions as sendable text, the provisional recommendation with
what would change it, the **geometry estimate** per line (or the reason there
is none), the customer-facing quote, the internal cost-basis sheet with its
**hours-basis table** (rung, path, cutting-data basis, setup and run, range,
variance and drivers per operation), and the assumptions and exclusions list.

**The Sales command-center page** shows commercial performance for the period,
carrying the intake record and the quote by reference. It is an artifact you
place; nothing is written to a system. Read `../../shared/command-center.md`.

---

## Edge cases and failure modes

- **A hard disqualifier fires at step 3** — the chain stops before step 4. The
  inquiry stays open and the estimator may override.
- **The estimator declines at Gate 2** — `quote-build` blocks. Reopening is a
  new decision, not a quote.
- **The estimator declines the model at Gate 3** — no geometry-derived hours.
  Correct the model and re-confirm, or confirm the operation list from the
  rungs that remain, then price.
- **A repeat part with a current routing** — no model, and Gate 3 still runs.
  The routing or the drawing may have changed since the last job.
- **A revised RFQ arrives mid-chain** — it supersedes, and the chain resumes
  against the revision rather than running twice.
- **The customer answers only some questions** — re-score on what arrived, and
  keep the rest open. Partial is normal.
- **The only routing is for an earlier revision** — superseded. Step 7 runs as
  though there were no routing, and the old routing is shown, never priced.
- **Foreign geometry appears in the Fusion document** — the step fails. Ask
  the user to restart Fusion. Never build on top of it.
- **Asked to update the prior part's model in place (path B)** — decline in
  one line. The adapted model is always a new document.
- **Asked to send a path A line as a firm quote** — decline. A firm quote
  needs a drawing, and the drawing re-runs step 7.
- **The model suggests a cheaper way to make the part** — it goes in
  `cost_down_proposals`, on the internal sheet. Never to the customer.

---

## Degradation

| Not available | What happens |
|---|---|
| The ERP (NetSuite or Infor M3) | **Steps 5 and 6 both degrade** to document-based comparables, and the chain says so rather than quietly producing weaker output |
| The capability profile | Step 3 cannot run its constraint check. Say so; do not report a clean check that never happened |
| M365 | Accept the RFQ pasted or uploaded. The chain is otherwise unchanged |
| Fusion | **The chain still completes.** Step 7 offers a hand-entered feature list (prefilled from the drawing as read, every row cited, `origin: hand_entered`) for the estimator to confirm at Gate 3. Without that list, step 7 is skipped and, after Gate 3, the ladder starts at whatever rung exists, down to first principles, labelled. Say "Fusion not connected — no model built" on the internal sheet |
| Fusion Manufacturing (CAM) | Feature path only, and the label says so |
| Plant cutting data | The CAM path runs on library feeds, labelled `fusion_default`, rung 4 |
| Routings and actuals | Tabs named missing. The ladder starts at rung 3 |
| A prior part model (path B) | **Falls back to C2**, built from the drawing in a new document, and says so with the reason. The prior model is never written to |
| CAD, on a STEP file with no drawing (path C1) | **"C1: STEP read without CAD (unverified)"** — the STEP read as a text file, every value cited and labelled unverified. Else a hand-entered feature list, else skip step 7, labelled |
| A drawing (path A, text specs only) | Built from the text, every dimension `from_text`. **A ROM, never a firm quote**: marked budgetary on the customer document, which says nothing about how it was estimated |
| Foreign geometry in the document | Step 7 fails for that line. The user restarts Fusion |

---

## Chain position

**This is Chain 1 itself.** Members: `customer-inquiry-intake`,
`data-consolidate`, `quote-build`, with the design step run here.

**Metric.** Quote turnaround, owned jointly by `customer-inquiry-intake` and
`quote-build`. Hit rate and the unbid book, owned by `quote-build`.

---

## Reference files

| File | Load when |
|---|---|
| `../customer-inquiry-intake/SKILL.md` | Steps 1 to 5, and step 2 again when answers return |
| `../data-consolidate/SKILL.md` | Step 6 — routings, actuals and the backflush check |
| `reference/design-step.md` | Steps 7 and 8 — the paths, the build, the integrity check and Gate 3 |
| `../design-space-explore/reference/cad-adapter.md` | Step 7, before the first Fusion call — the create-from-scratch, save-as-new and STEP import calls, and the connector behaviors that break them |
| `../design-space-explore/reference/adapt-prior-model.md` | Step 7, path B — open the prior model, apply, save as new, never overwrite |
| `../quote-build/SKILL.md` | Steps 9 to 11 |
| `../../shared/contracts/intake-form.md` | The handoff, including `geometry_path`, `bid_decision_state` and `inquiry_state` |
| `../../shared/contracts/geometry-estimate.md` | Step 7's output and what Gate 3 moves |
| `../../shared/command-center.md` | The Sales page, and why it is never a write |
| `../../shared/approval-gates.md` | At every gate — what a yes covers, and how to say where the chain stopped |
