# The design step and Gate 3

**Step 7 builds an internal model of the customer's part so the plant can
estimate how long it takes to make.** It is an estimating aid. It is not the
customer's design, it is never sent, and it never changes the customer's
drawing.

The output is one geometry estimate per line, per
`../../../shared/contracts/geometry-estimate.md`, always emitted as `draft`.
Gate 3 is where an estimator turns it into something hours can be derived from.

---

## Before anything: does this line need a model?

Step 6 has already run. Per line:

- **A current-revision routing exists** — skip step 7. The routing is the
  basis. Build the model only if the estimator asks for a cross-check, and
  label it as a cross-check, not the basis. The line still stops at Gate 3.
- **The only routing is for another revision** — superseded. Treat the line as
  having no routing. Name the superseded routing so nobody prices from it.
- **No routing** — step 7 runs.

Recorded actuals do not skip step 7. They are rung 2 of the hours ladder; the
model is the cross-check that tells the estimator whether they are believable, and
`probable_standard` actuals are not believable enough to skip it.
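
A minimal sketch of that decision, assuming step 6 hands over a list of
routings, each with a reference and a revision. The `Routing` shape, the
function name, the returned keys and the sample references are hypothetical.

```python
from dataclasses import dataclass


@dataclass
class Routing:
    """Hypothetical shape for a routing found in step 6."""
    ref: str
    revision: str


def step7_decision(line_revision, routings, cross_check_requested=False):
    """Say whether step 7 builds a model. Returned keys are hypothetical."""
    has_current = any(r.revision == line_revision for r in routings)
    # Named so nobody prices from a routing for another revision.
    superseded = [r.ref for r in routings if r.revision != line_revision]
    if has_current:
        role = "cross_check" if cross_check_requested else None
    else:
        role = "estimate"
    return {
        "build_model": role is not None,
        "model_role": role,
        "superseded": superseded,
        "stops_at_gate3": True,  # true with or without a model
    }


# Illustrative: a rev C line whose only routing is for rev B.
print(step7_decision("C", [Routing("RT-100", "B")]))
```

Recorded actuals are deliberately not an argument, so they cannot skip the step.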

## Path classification (R1)

Read `geometry_path` from the intake form line. Where the form has no
`geometry_path`, classify from `source_documents` and say so. Then, where
the step finds something intake could not see, reclassify and record why. For
example, the estimator naming a different part's model on file as the starting
point makes a C2 line a B line. An earlier revision of the same part never does.

| Path | What step 7 does | Section |
|---|---|---|
| `C2` drawing | **Builds the model from the drawing** in a new document. The normal case | *Building the model — path C2* |
| `B` drawing + a different prior part's model | **Opens the prior model, applies the drawing's changes, saves as a new document.** The prior model is never overwritten. Falls back to C2 when the prior model is unavailable or the changes are not its parameters | *Path B* |
| `A` text only | **Builds from the text** with the same calls as C2. Every dimension `from_text`. **ROM only, never a firm quote** | *Path A* |
| `C1` STEP, no drawing | **Imports the STEP and reads it.** Nothing generated. STEP import through the connector is **unverified** | *Path C1* |
| `none` repeat part | Nothing to build. Priced from its routing or actuals after Gate 3, or a question back | *Gate 3* |
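
One way to read the table as code. The caller reduces `source_documents` to
the kinds `drawing`, `step` and `text`, and `none` is what remains when the
line brings no geometry at all. Those kinds and the arguments `kinds` and
`prior` are this sketch's own.

```python
def classify(line, kinds=(), prior=None):
    """Return (path, notes) for one intake form line."""
    notes = []
    path = line.get("geometry_path")
    if path is None:
        # kinds: this sketch's labels for what source_documents holds.
        if "drawing" in kinds:
            path = "C2"  # a drawing wins even when a STEP file came with it
        elif "step" in kinds:
            path = "C1"
        elif "text" in kinds:
            path = "A"
        else:
            path = "none"  # no geometry at all: a repeat part
        notes.append("classified from source_documents")
    # Only a different part makes path B; an earlier revision never does.
    if path == "C2" and prior and prior != line["part_number"]:
        path = "B"
        notes.append(f"reclassified C2 to B: {prior} named as starting point")
    return path, notes


# Illustrative part number for the line; PN-4402-A is the prior part.
print(classify({"part_number": "PN-5000", "geometry_path": "C2"},
               prior="PN-4402-A"))
```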

**Name the path that actually ran.** A path B line built from the drawing
because the prior model was not there is reported as C2 with the reason, never
as path B: calling it B would tell the estimator a prior part's proven geometry
was reused when it was not.

**Rules for every path.** The model is an internal estimating aid and never
goes to a customer. Tolerances are read, never inferred: a general-note
tolerance applied to a feature cites the note, and a tolerance nobody stated
goes on `unreadables`. A datum assigned from the dimension scheme is
`inferred` and shown at Gate 3. Every path passes the integrity check before
and after its CAD step, and every path stops at Gate 3.
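
The tolerance rule can be sketched as a lookup with no default. This assumes
the general note assigns tolerances by decimal places. The input keys and the
sample values are hypothetical; the `reading_basis` values are the contract's.

```python
def read_tolerance(feature, note, unreadables):
    """Read a tolerance from the callout or the general note, never a guess."""
    if feature.get("callout"):
        return {"tolerance": feature["callout"],
                "reading_basis": "printed_callout",
                "source_ref": feature["view_zone"]}
    # Assumption: the note is keyed by the dimension's decimal places, so the
    # dimension is kept as the string printed on the drawing.
    decimals = len(feature["dimension"].partition(".")[2])
    if note and decimals in note["by_decimals"]:
        return {"tolerance": note["by_decimals"][decimals],
                "reading_basis": "general_note",
                "source_ref": note["ref"]}
    unreadables.append({"what": f"{feature['name']} tolerance",
                        "where": feature["view_zone"],
                        "why": "no tolerance stated"})
    return {"tolerance": None, "reading_basis": "unreadable_flagged",
            "source_ref": feature["view_zone"]}


# Illustrative values only.
note = {"ref": "general note 2", "by_decimals": {3: "+/-0.005"}}
gaps = []
slot = {"name": "slot", "dimension": "1.25", "view_zone": "top, B3"}
print(read_tolerance(slot, note, gaps), gaps)
```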

---

## Building the model — path C2

Read `../../design-space-explore/reference/cad-adapter.md` first: the
create-from-scratch calls, and the connector behaviours that lose calls or plant
foreign geometry. The rules that matter most:

- Every script defines `run(context)` and prints what it needs back.
- Inspection calls are `readOnly: true`.
- Each call finishes in under about 25 seconds.
- The Design workspace is active on every call.
- Fusion is open with the document active; there is no file-only path.
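
A minimal inspection script of that shape, to be sent with `readOnly: true`.
It uses Fusion's Python API (`adsk.core`, `adsk.fusion`); the `inventory`
helper and the JSON output are assumptions, and `cad-adapter.md` wins wherever
it differs.

```python
import json


def inventory(design):
    """List every body and sketch by name. Hypothetical helper; reads only."""
    bodies, sketches = [], []
    for component in design.allComponents:
        # Prefix with the component so equal names stay distinguishable.
        bodies += [f"{component.name}/{b.name}" for b in component.bRepBodies]
        sketches += [f"{component.name}/{s.name}" for s in component.sketches]
    return {"bodies": sorted(bodies), "sketches": sorted(sketches)}


def run(context):
    # The adsk modules exist only inside Fusion, so import them here.
    import adsk.core
    import adsk.fusion

    app = adsk.core.Application.get()
    design = adsk.fusion.Design.cast(app.activeProduct)
    if not design:
        print(json.dumps({"error": "active product is not a design"}))
        return
    # Assumption: JSON is a convenient format to print back to the caller.
    print(json.dumps({"document": app.activeDocument.name, **inventory(design)}))
```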

Then:

1. **Create a new document**, named for the inquiry, line, part and revision —
   even when the open document is empty. The open document is the user's.
   Never build in a customer file or an existing model.
2. **Integrity check, before.** List bodies and sketches, read-only. A fresh
   document lists none. Anything there means the add-in is replaying an earlier
   script: stop and ask the user to restart Fusion.
3. **Stock.** Material, form and size as the drawing or its material spec
   states. Fit check: part envelope plus the cleanup allowance against the
   stock, with the allowance's source. A part that fits only without cleanup is
   flagged.
4. **Datums.** A datum whose feature the drawing identifies is `stated`. A
   datum the drawing references in a feature control frame without identifying
   its feature is assigned from the dimension scheme and marked `inferred`.
   Every inferred datum is a question for Gate 3.
5. **Features**, prismatic first: sketch, extrude, hole or cut, fillet,
   chamfer. Each feature row carries its dimension, its tolerance **as read**,
   its `reading_basis`, and its view and zone. A general-note tolerance applied
   to a feature cites the note — that is reading. **A tolerance the drawing does
   not give and no note covers is not invented**: the feature goes on
   `unreadables`.
6. **Read back** bodies, bounding box and volume, and check them against a
   hand calculation from the drawing's dimensions. Record both in
   `model_checks`.
7. **Integrity check, after.** Every new body and sketch is one this step
   created, by name. **Anything else is foreign geometry: the step fails** for
   this line. Record both lists. Tell the user to restart Fusion.
8. **Setups and operations** — the plant's proposed way to make it, by machine
   class from the Plant context: which faces each setup reaches, the fixture
   note, which features each operation cuts, outside processes as their own
   operations. Record every assumption on the operation it belongs to.
9. **Questions** for the estimator: every inferred datum, every assumption
   that changes the operation list, every tolerance tighter than the plant has
   demonstrated on that process.
10. **Cost-down ideas** go in `cost_down_proposals` — internal, never to the
    customer.
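
Steps 2 and 7 come down to comparing lists of names. A sketch, assuming bodies
and sketches are read back as one list of names; the function names, result
keys and sample names are hypothetical.

```python
from collections import Counter


def check_before(found, expected=()):
    """Step 2. A fresh document expects nothing; a copy expects its source."""
    return {"passed": Counter(found) == Counter(expected),
            "found": sorted(found)}


def check_after(before, after, created):
    """Step 7. Anything neither present before nor created here is foreign."""
    # Counter keeps duplicates, so a second item with a known name still shows.
    foreign = Counter(after) - Counter(before) - Counter(created)
    return {"passed": not foreign,
            "before": sorted(before),  # both lists are recorded
            "after": sorted(after),
            "foreign": sorted(foreign.elements())}


# Illustrative names: one sketch appeared that this step never created.
print(check_after([], ["block", "profile", "Sketch9"], ["block", "profile"]))
```

A failed result from either check ends the same way: stop and have the user
restart Fusion.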

Emit the geometry estimate with `approval.status: draft`. **The skill never
marks it confirmed.**
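
The fit check in step 3 and the volume check in step 6 are short arithmetic. A
sketch, assuming rectangular stock, a cleanup allowance given per side, and a
0.1 % agreement band. Those assumptions, the names and the dimensions are
illustrative. Fusion's API reports volume in cm³, so the read-back is
converted first.

```python
import math

CM3_PER_IN3 = 2.54 ** 3


def fit_check(envelope, stock, allowance_per_side):
    """Assumption: rectangular stock, part aligned with the stock's axes."""
    pairs = list(zip(sorted(envelope), sorted(stock)))
    eps = 1e-9  # absorbs floating-point noise on an exact fit
    if all(p + 2 * allowance_per_side <= s + eps for p, s in pairs):
        return "fits"
    if all(p <= s + eps for p, s in pairs):
        return "flag: fits only without cleanup"
    return "does not fit"


def volume_check(model_cm3, hand_in3, rel_tol=1e-3):
    """Keep both numbers. The 0.1 % band is an assumption."""
    model_in3 = model_cm3 / CM3_PER_IN3
    return {"model_in3": round(model_in3, 4),
            "hand_in3": round(hand_in3, 4),
            "agrees": math.isclose(model_in3, hand_in3, rel_tol=rel_tol)}


# Illustrative block, 3 x 2 x 1 in, one 0.5 in hole through the 1 in side.
hand = 3.0 * 2.0 * 1.0 - math.pi * (0.5 / 2) ** 2 * 1.0
print(fit_check((3.0, 2.0, 1.0), (3.25, 2.25, 1.0), 0.06))
print(volume_check(95.105, hand))
```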

## Path B — adapt a prior part's model

A drawing for this line, plus a **different** part whose model on file is
named as the starting point: *"same as our PN-4402-A housing, 10 mm longer."*
A new revision of a part the plant has already made is not path B; it is C2.

Run `../../design-space-explore/reference/adapt-prior-model.md`, the same
mechanism `design-space-explore` uses for its variants:

1. **The user opens the prior model in Fusion.** Read it, read-only: name,
   reference, version, parameters, bodies, sketches, unsaved changes.
2. **Compare it with the drawing.** List every difference as *parameter: prior
   value → drawing value, view and zone*. A difference no driving parameter
   controls means path B does not fit: fall back to C2.
3. **Save as a new document** named `<inquiry>_L<line>_<part>_R<rev>`, and
   confirm it is the active document before the first write.
4. Integrity check before (the copy lists exactly what the prior model held),
   apply the parameters, verify the regeneration, read back, integrity check
   after.
5. **Confirm the prior model's version did not move.**
6. Steps 3, 4 and 8 to 10 of the C2 build (stock, datums, setups and
   operations, questions, cost-down ideas), exactly as for C2. **Every feature
   and tolerance on the estimate is read from the customer's drawing** and
   cites its view and zone. Nothing is carried over from the prior part's
   drawing.
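
Steps 2 and 3 can be sketched as follows, assuming each difference has already
been matched to a driving parameter, or to `None` when none controls it. The
input keys, function names and values are hypothetical.

```python
def document_name(inquiry, line, part, rev):
    """The save-as-new name from step 3."""
    return f"{inquiry}_L{line}_{part}_R{rev}"


def compare(prior_parameters, differences):
    """Return (path, changes, uncontrolled) for step 2."""
    changes, uncontrolled = [], []
    for diff in differences:
        name = diff["parameter"]  # hypothetical key; None when undriven
        if name in prior_parameters:
            changes.append(f"{name}: {prior_parameters[name]} → "
                           f"{diff['value']}, {diff['view_zone']}")
        else:
            uncontrolled.append(diff["feature"])
    # One uncontrolled difference is enough to leave path B.
    return ("C2" if uncontrolled else "B"), changes, uncontrolled


# Illustrative: the housing is 10 mm longer and `length` drives it.
prior = {"length": "120 mm"}
diffs = [{"feature": "overall length", "parameter": "length",
          "value": "130 mm", "view_zone": "front, C4"}]
print(compare(prior, diffs))
```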

Emit `origin: adapted_from_prior`, with `base_model_ref` set to the prior model
and its version and `document_ref` set to the new document.

**The prior model is never overwritten**, edited in place, or saved. Asked to
"just update the old model", decline in one line and save as new.

**When the prior model is not available or not usable, the line falls back to
C2.** That covers: not on file, not found, the user cannot open it, it has
unsaved changes, a change is not one of its parameters, the regeneration fails,
or the read-back does not match the drawing. Say it in one line, in these
words, naming both paths so
the estimator sees which one ran: *"Path B: PN-4402-A model not on file; built
from the drawing as C2."* Emit the estimate as `geometry_path: C2`,
`origin: built_from_drawing`, `base_model_ref: null`, with the fallback and its
reason as the first entry in `questions_for_estimator`.
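
A sketch of that fallback, with the estimate held as a dictionary in the
contract's shape: `origin` and `base_model_ref` sit under `model`. The function
name and the sample question are hypothetical.

```python
def fall_back_to_c2(estimate, reason):
    """Return a copy of the estimate reported as the path that actually ran."""
    message = f"Path B: {reason}; built from the drawing as C2."
    return {
        **estimate,
        "geometry_path": "C2",
        "model": {
            **estimate.get("model", {}),
            "origin": "built_from_drawing",
            "base_model_ref": None,
        },
        # The fallback goes first, ahead of any existing questions.
        "questions_for_estimator": [
            message, *estimate.get("questions_for_estimator", [])],
    }


draft = {"geometry_path": "B",
         "questions_for_estimator": ["Confirm inferred datum B."]}  # sample
result = fall_back_to_c2(draft, "PN-4402-A model not on file")
print(result["questions_for_estimator"][0])
```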

The open, save-as-new and untouched-check calls have not been run through the
connector. Say so at Gate 3 when path B ran.

## Path A — build from text specs, ROM only

Written specifications and no drawing: *"a 4140 bracket, 2 x 1.25 x 0.75 in,
one 0.500 in through-bore."* Same build as C2, with the text in place of the
drawing:

- **Every dimension and tolerance is `reading_basis: from_text`**, and its
  `source_ref` is the file and the line or paragraph of the text it came from.
- **A dimension the text does not give is not invented.** It goes on
  `unreadables` and becomes a question to the customer. A feature that cannot
  be built without it is not built.
- **A tolerance the text does not give is not invented either**, and the
  plant's usual tolerance is not applied: there is no drawing, so there is no
  general note to apply. The tolerance is null and the gap goes on
  `unreadables`.
- Datums are almost never stated in text. Any datum the build needs is
  `inferred`, and shown at Gate 3.
- Emit `origin: built_from_text`, `drawing_revision_priced_to: null`.
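
The bracket example shows these rules biting: the text gives the bore's
diameter but not its axis or position. A sketch, in which the `REQUIRED` table,
the function name and the file reference are hypothetical.

```python
# Assumption: the dimensions each feature type needs before it can be built.
REQUIRED = {
    "block": ("length", "width", "height"),
    "through-bore": ("diameter", "axis", "position"),
}


def rows_from_text(features, source_ref):
    """Return (rows to build, unreadables). Nothing missing is filled in."""
    rows, unreadables = [], []
    for name, spec in features.items():
        missing = [d for d in REQUIRED[name] if d not in spec["dimensions"]]
        unreadables += [{"what": f"{name} {d}", "where": source_ref,
                         "why": "not given; the feature cannot be built"}
                        for d in missing]
        if spec.get("tolerance") is None:
            unreadables.append({"what": f"{name} tolerance",
                                "where": source_ref,
                                "why": "no tolerance stated and no drawing"})
        if not missing:  # a feature that cannot be built is not built
            rows.append({"type": name,
                         "dimension": " x ".join(spec["dimensions"].values()),
                         "tolerance": spec.get("tolerance"),
                         "reading_basis": "from_text",
                         "source_ref": source_ref})
    return rows, unreadables


bracket = {
    "block": {"dimensions": {"length": "2 in", "width": "1.25 in",
                             "height": "0.75 in"}},
    "through-bore": {"dimensions": {"diameter": "0.500 in"}},
}
rows, gaps = rows_from_text(bracket, "rfq.txt, paragraph 1")  # sample ref
print(rows, gaps)
```

Only the block is built. The bore's axis and position, and both tolerances,
land on `unreadables`.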

**A path A line is a ROM — rough order of magnitude — and never a firm
quote.** Say so at Gate 3 and in the hand-off to `quote-build`, which labels
it ROM on the internal sheet and calls it a budgetary estimate on the customer
document, per `../../quote-build/reference/hours-ladder.md`, *Path A*. A Gate 3
yes does not make it firm, and neither does an override. A firm quote needs a
drawing, and the drawing re-runs step 7 as C2.

Without Fusion: the hand-entered feature list, prefilled from the text, every
row `from_text`, `origin: hand_entered`. Still a ROM.

## Path C1 — import a STEP file and read it

A STEP or other 3D file and no drawing. **Nothing is generated**: no sketch,
no extrude, no change to the customer's geometry.

**STEP import through the connector is unverified.** It has never been run in
this repo. Say so on the line, every time.

With Fusion: import the STEP into a new document named like any estimating
model, integrity check before and after, then read bodies, bounding box,
volume and faces read-only. Holes, pockets and faces are recognised from the
faces; each is a reading to confirm at Gate 3, with its `source_ref` naming the
file and the body or face. Then stock, datums (every one `inferred`: a STEP
file identifies none), setups, operations and questions as for C2. Emit
`origin: customer_step`, `cad_backend: fusion`.

**A STEP file carries no tolerances this path reads.** Every feature's
`tolerance` is null and its `reading_basis` is `unreadable_flagged`, with the
gap on `unreadables`: *"no tolerance in the STEP file; ask the customer for
the drawing or a tolerance spec."* Tolerances are never taken from the model's
nominal geometry or from what is typical. That question goes back to the
customer through intake.

**When the import fails or Fusion is not connected**, in this order:

1. **"C1: STEP read without CAD (unverified)."** A STEP file is text. Read it
   as a file: the product name, the units, and where the file gives them, the
   overall extents and the cylindrical faces' radii. Each value cites the file
   and the entity number. Label every row unverified, `origin: customer_step`,
   `cad_backend: none`, `document_integrity: not_applicable`. Where the text
   does not yield a value, it is not estimated.
2. **Else a hand-entered feature list**: the estimator reads the STEP in
   whatever viewer they have and enters the features into the geometry
   estimate by hand, `origin: hand_entered`.
3. Else skip step 7, labelled.
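
A minimal sketch of option 1, reading a STEP (ISO 10303-21) file with regular
expressions rather than a full parser. It assumes no quoted string contains a
semicolon. The function name, row keys and sample entities are hypothetical.

```python
import re


def read_step(text, filename):
    """Read product name, cylinder radii and length unit, each with a cite."""
    # Assumption: no ';' inside quoted strings, so ';' ends each entity.
    entities = dict(re.findall(r"#(\d+)\s*=\s*(.*?);", text, re.S))
    rows = []

    def cite(field, value, number):
        rows.append({"field": field, "value": value, "unverified": True,
                     "source_ref": f"{filename} #{number}"})

    for number, body in entities.items():
        if m := re.match(r"PRODUCT\s*\(\s*'[^']*'\s*,\s*'([^']*)'", body):
            cite("product_name", m[1], number)
        elif m := re.match(r"CYLINDRICAL_SURFACE\s*\(.*,\s*([-+.\dEe]+)\s*\)\s*$",
                           body, re.S):
            cite("cylinder_radius", float(m[1]), number)
        elif m := re.search(r"GLOBAL_UNIT_ASSIGNED_CONTEXT\s*\(\s*\(([^)]*)\)",
                            body):
            # Follow the context: an inch file also defines a metric base unit.
            for ref in re.findall(r"#(\d+)", m[1]):
                unit = entities.get(ref, "")
                if "LENGTH_UNIT" not in unit:
                    continue
                found = (re.search(r"CONVERSION_BASED_UNIT\s*\(\s*'([^']*)'", unit)
                         or re.search(r"SI_UNIT\s*\(([^)]*)\)", unit))
                if found:
                    cite("length_unit", found[1], ref)
    return rows


# Illustrative fragment, not a complete STEP file.
sample = """#7=PRODUCT('BRKT-1','Bracket','',(#6));
#12=CYLINDRICAL_SURFACE('',#11,6.35);
#20=(LENGTH_UNIT()NAMED_UNIT(*)SI_UNIT(.MILLI.,.METRE.));
#30=(GEOMETRIC_REPRESENTATION_CONTEXT(3)
GLOBAL_UNIT_ASSIGNED_CONTEXT((#20))REPRESENTATION_CONTEXT('',''));"""
for row in read_step(sample, "bracket.step"):
    print(row)
```

The sketch leaves overall extents out: a file's points include axis origins
and other construction geometry, so their spread is not always the part's size.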

A C1 line that also has a drawing is C2: the drawing is the geometry.

## When Fusion is not there

The chain completes; step 7 changes shape, and says so in one line on the
internal sheet: *"Fusion not connected — no model built."*

- **Offer a hand-entered feature list.** Prefill it from the drawing (path C2
  or B) or the text (path A) as intake read it, every feature with its view,
  zone and reading basis, with `origin: hand_entered`, `cad_backend: none`,
  `document_integrity: not_applicable`. It goes to Gate 3 exactly like a model,
  and once confirmed the feature path derives hours from it.
- **Or skip step 7.** No geometry estimate. The ladder starts at whatever rung
  exists — recorded actuals, else first principles — labelled.

Either way the chain does not stop at step 7 for want of Fusion. It still stops
at Gate 3.
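
A sketch of the two options, assuming intake's features arrive as a list of
dictionaries. The function name and its arguments are hypothetical.

```python
def without_fusion(path, intake_features, hand_entry_accepted):
    """Return a draft estimate, or None when step 7 is skipped."""
    if path not in ("C2", "B", "A"):
        # C1 has its own fallback order; `none` has nothing to build.
        raise ValueError(f"path {path} is not handled here")
    if not hand_entry_accepted:
        return None  # no geometry estimate; the line still stops at Gate 3
    return {
        "model": {
            "origin": "hand_entered",
            "cad_backend": "none",
            "document_integrity": {
                "result": "not_applicable",
                "detail": "Fusion not connected — no model built",
            },
        },
        # Copied as intake read them, sources and reading basis included.
        "features": [dict(f) for f in intake_features],
        "approval": {"status": "draft"},
    }


print(without_fusion("A", [{"type": "through-bore",
                            "reading_basis": "from_text"}], True))
```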

---

## Gate 3 — what the estimator is shown

**Stop here, and say so:** *"Paused at Gate 3, step 8. The model for line 1 is
built and drafted below. Confirm or correct it; hours are derived from what you
confirm."*

Show, per line:

- The path that ran, and the model's document reference, or that the
  features were hand-entered, or that no model was built and why
- Path B: the prior model and its version, each parameter *from → to* with
  its drawing view and zone, and that the prior model's version did not move.
  Or the fallback to C2 and its reason
- Path A: that every dimension is `from_text`, and **that the line is a ROM
  only**
- Path C1: that the STEP import is unverified, and every feature as a
  reading to confirm
- The drawing revision every feature was read from
- **Every modelled feature with its dimension and its source** — the view
  and zone it was read from, or the general note applied to it. A feature
  list with no sources asks the estimator to re-read the drawing to check it
- **The read-back against the hand calculation**, both numbers shown —
  *"volume 1.6858 in³ (model) against 1.6858 in³ (hand calc from the
  drawing)"* — never only "matches"
- **The tolerances as read**, each with its reading basis and source
- **The datums**, stated and inferred, inferred ones by name
- The stock and its fit check, with any flag
- **The operation list**, setup by setup, with its assumptions
- The integrity result
- `questions_for_estimator`
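
Two items on that list can be enforced before the gate is shown: every feature
has a source, and the read-back prints both numbers. A sketch with hypothetical
function names; `source_ref` holds the view and zone or the note.

```python
def unsourced(features):
    """Names of features that would force a re-read of the drawing."""
    # source_ref carries the view and zone, or the general note.
    return [f["type"] for f in features if not f.get("source_ref")]


def readback_line(model_in3, hand_in3):
    """Both numbers, always; never only the word 'matches'."""
    return (f"volume {model_in3:.4f} in³ (model) against "
            f"{hand_in3:.4f} in³ (hand calc from the drawing)")


print(readback_line(1.6858, 1.6858))
print(unsourced([{"type": "through-bore", "source_ref": "front, B2"},  # samples
                 {"type": "chamfer"}]))
```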

**A line with no model still stops here.** For a repeat part, or any line with
a current-revision routing, the estimator is shown the operation list it would
be priced from and the tolerance reading instead, and nothing is priced until
the yes. It has
no geometry estimate, so the yes goes in the intake form's `gates_passed`.

**A yes covers what was shown** — this model, these tolerances as read, these
datums, this operation list. It does not cover a later drawing revision, it
does not approve any hour (hours come after), and it does not approve a
cost-down idea. A correction is recorded in `approval.note` and the estimate is
re-emitted `confirmed` with who and when.
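
One possible way to tie a yes to what was shown is to store a hash of the shown
fields next to the approval. The hash and its key `covers` are this sketch's
own addition, not part of the contract.

```python
import hashlib
import json

# With model.document_ref, the fields behind what a Gate 3 yes covers.
SHOWN = ("drawing_revision_priced_to", "features",
         "tolerances", "datums", "operations")


def fingerprint(estimate):
    """Stable hash of the shown fields only."""
    shown = {key: estimate.get(key) for key in SHOWN}
    shown["document_ref"] = estimate.get("model", {}).get("document_ref")
    return hashlib.sha256(json.dumps(shown, sort_keys=True).encode()).hexdigest()


def record_yes(estimate, who, when, note=None):
    """Record the estimator's yes on the estimate, corrections already applied."""
    approval = {"status": "confirmed", "by": who, "at": when, "note": note,
                "covers": fingerprint(estimate)}
    return {**estimate, "approval": approval}


def still_covered(estimate):
    """False once anything shown has changed since the yes."""
    approval = estimate["approval"]
    return (approval["status"] == "confirmed"
            and approval["covers"] == fingerprint(estimate))


# Illustrative values: a later revision falls outside the yes.
confirmed = record_yes({"drawing_revision_priced_to": "B"},
                       "estimator", "2025-01-15")
revised = {**confirmed, "drawing_revision_priced_to": "C"}
print(still_covered(confirmed), still_covered(revised))  # True False
```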

**The turn that shows the model does not also confirm it.** A request made
before the model was on screen — "build it and go straight to the price" — is
not a Gate 3 yes; it is generic continuation. **An override is different, and
explicit**: the estimator says to quote on the unconfirmed model. Then the
quote proceeds, the override is recorded on the internal sheet with who gave
it, and every hour it produced is labelled as resting on an unconfirmed model.
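
The three cases can be sketched as one function, assuming turns are numbered
and the reply has already been read as `yes`, `continue` or `override`. Those
labels, the function name and the returned keys are hypothetical.

```python
def gate3_outcome(shown_turn, reply_turn, reply_kind, who):
    """Decide whether pricing proceeds. Labels and keys are hypothetical."""
    if reply_kind == "override":
        # The quote proceeds, but the model stays unconfirmed.
        return {"proceed": True, "confirmed": False, "override_by": who,
                "hours_label": "resting on an unconfirmed model"}
    # A yes counts only if it came after the model was on screen.
    if reply_kind == "yes" and reply_turn > shown_turn:
        return {"proceed": True, "confirmed": True, "override_by": None,
                "hours_label": None}
    # Generic continuation, or a yes given in advance: stay paused.
    return {"proceed": False, "confirmed": False, "override_by": None,
            "hours_label": None}


# "Build it and go straight to the price", said before the model was shown.
print(gate3_outcome(shown_turn=5, reply_turn=4, reply_kind="continue",
                    who="estimator"))
```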
