---
name: root-cause-capa
description: "Reads sensor history, inspection measurements, maintenance records and prior tickets onto one verified timeline, runs the pattern checks in code rather than by eye — SPC drift, clustering by lot, shift, operator, machine and tool change, correlation with a maintenance event — then proposes ranked candidate causal chains, each with the evidence for it, the evidence against it, and the test that would confirm or kill it. Drafts the 8D. Where the leading candidate points at purchased material, raises the supplier-caused flag that starts a sourcing action. Use when someone says \"why did this happen,\" \"root cause,\" \"write the 8D,\" \"investigate this nonconformance,\" \"CAPA,\" or \"the customer wants a corrective action report.\""
compatibility: "Requires none. Reads the consolidated dataset, historian and inspection exports from Microsoft 365, the ERP (Oracle NetSuite or Infor M3) for lots and material receipts, and maintenance history via data-consolidate. Runs on exports alone with no connector. Never correlates across sources whose clocks it could not align. Never produces a single unqualified verdict."
---

# Root Cause and CAPA

This skill covers the step between "we found a bad part" and "we fixed the
reason." It is slow, expert work, and it is slow because the evidence sits in
four systems that nobody looks at together.

**Two rules govern everything below, and they are the whole character of the
skill:**

**Compute, do not eyeball.** Control limits, run rules and group comparisons are
calculated in code and the skill interprets the computed result. A claim that a
process "was drifting," asserted from looking at a data file, is the first thing
a quality manager will test and the fastest way to lose the room.

**Rank, do not conclude.** The output is candidate causal chains with supporting
*and contradicting* evidence. A confident wrong root cause is worse than a
ranked list, because it closes the investigation and the fix fails.

**Quick start**

```
→ Assemble the evidence window; VERIFY time alignment first
→ Misaligned? Refuse to correlate. Say which conclusions still survive
→ Run the computed checks: SPC drift, clustering, maintenance correlation, recurrence
→ Build candidate chains, each link carrying its own evidence for and against
→ Rank by evidential strength; name what would confirm and what would kill each
→ Draft the 8D: D1-D5 and D7 populated, D6 and D8 left as placeholders
→ Material leads outright (no tie)? Raise the supplier-caused flag for Chain 5
→ Customer pack: redact as a reviewable diff, approved before anything leaves
```

---

## Inputs

**First, find the plant setup.** From the task's own folder (never `cd` into the
plugin), run
`python3 -I <this skill's folder>/../../shared/scripts/plant_setup.py find`.
Complete its `setup_page_first` step, then read the profile at `profile_path`
and any rate at `rates_path`, per `../../shared/replies.md`.

| Input | Source | Form |
|---|---|---|
| The NCR | `ncr-writeup` | `../../shared/contracts/ncr.md` |
| Sensor and process history for the window | Historian export to M365 | CSV |
| Inspection measurements across the run | Quality system export to M365 | CSV/XLSX |
| Prior NCRs and CAPAs | M365 quality library | Documents |
| Maintenance history on the asset | CMMS, via `data-consolidate`'s consolidated dataset | Structured — connector-sourced when a CMMS connector is live, export-sourced otherwise |
| Work order, lot, material receipts | The ERP. Infor M3 receipts carry no lot (`../../shared/erp-connectors.md`), so ask for the lot-to-receipt link and treat it as unverified until confirmed | Connector |
| Supplier and PO for the material lot | The ERP | Connector |
| Process documents and work instructions | M365 | Documents |
| Source clocks, shift boundary, skew self-check | `## Plant context` | Config |

**Two of these are read raw rather than from the consolidated dataset, and
that is deliberate.** The historian export is read raw because no workbook tab
carries a high-frequency sensor trace. The inspection export is read raw because
a computed control chart needs the measurement as the gage wrote it, not as the
ladder normalized it. On identity (which lot, which work order) the dataset
still wins. Read *What this dataset is authoritative for* in
`../../shared/contracts/consolidated-dataset.md`.

**An NCR with no cited requirement blocks the 8D, the customer pack and the
diff**, with a pointer back to `ncr-writeup`. Nonconformance is always against
a requirement. The investigation itself proceeds as a draft, per Step 5: ranked
candidates and an evidence appendix, labelled draft and blocked from the 8D.

**Carry the NCR's open questions forward, never close them by omission.** A
scope with `qty_suspect_is_minimum` is printed *at least N* in D2 and in the
customer pack; an `escape_possible` NCR keeps its shipment check open in D3; a
null `qty_found` stays null with its reason.
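
A minimal sketch of carrying those three open questions into the scope text.
`qty_suspect_is_minimum`, `escape_possible` and `qty_found` come from this
skill, and `qty_suspect` and `qty_found_reason` from the NCR contract;
`scope_lines` and the sample values are hypothetical.

```python
def scope_lines(ncr: dict) -> dict:
    """Render scope text without closing a question the NCR left open."""
    qty = ncr["qty_suspect"]
    suspect = f"at least {qty}" if ncr.get("qty_suspect_is_minimum") else str(qty)

    # Test for None explicitly: a found count of 0 is a real value, null is not.
    if ncr["qty_found"] is None:
        found = f"null ({ncr['qty_found_reason']})"
    else:
        found = str(ncr["qty_found"])

    shipment = "open" if ncr.get("escape_possible") else "none carried from the NCR"
    return {"D2 suspect": suspect, "D2 found": found, "D3 shipment check": shipment}


# Illustrative values only.
lines = scope_lines({
    "qty_suspect": 120,
    "qty_suspect_is_minimum": True,
    "qty_found": None,
    "qty_found_reason": "sort not finished",
    "escape_possible": True,
})
print(lines)
```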

---

## Workflow

### Step 1 — Assemble the evidence window, and verify the clocks

Align sensor, inspection, production and maintenance data onto one zone-aware
timeline around the event.

**This is most of the work and the highest-risk step in the skill.** Different
systems record time differently, some in plant local and some in UTC, some
zone-naive. Read the per-source clocks and the measured skew from the
`## Plant context` block rather than assuming, then confirm against an event
visible in two sources.

**Where alignment cannot be verified, refuse to correlate** and say which
conclusions survive anyway — lot clustering, for instance, does not depend on
the clocks. Read `reference/time-alignment.md`.
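
One way the align-then-verify gate could look, as a sketch. It assumes a
positive skew means the source clock runs fast, and the two-minute tolerance,
the function names and the timestamps are all hypothetical.
`reference/time-alignment.md` remains the procedure to follow.

```python
from datetime import datetime, timedelta, timezone, tzinfo
from typing import Optional


def to_utc(stamp: datetime, zone: tzinfo, skew: timedelta) -> datetime:
    """Attach the source's zone if the stamp is naive, go to UTC, remove skew."""
    aware = stamp.replace(tzinfo=zone) if stamp.tzinfo is None else stamp
    # Assumption: positive skew means this source's clock runs fast.
    return aware.astimezone(timezone.utc) - skew


def may_correlate(
    seen_in_a: Optional[datetime],
    seen_in_b: Optional[datetime],
    tolerance: timedelta = timedelta(minutes=2),  # hypothetical tolerance
) -> bool:
    """True only when one event, visible in both sources, lines up."""
    if seen_in_a is None or seen_in_b is None:
        return False  # no shared event: alignment is unverified, so refuse
    return abs(seen_in_a - seen_in_b) <= tolerance


# Illustrative: one machine stop, logged naive-local by the historian and in
# UTC by the CMMS. The fixed offset keeps this example self-contained.
plant_local = timezone(timedelta(hours=-5))
raw_historian = datetime(2024, 3, 1, 9, 14, 30)
cmms = datetime(2024, 3, 1, 14, 13, 20, tzinfo=timezone.utc)

aligned = to_utc(raw_historian, plant_local, timedelta(seconds=90))
misread = to_utc(raw_historian, timezone.utc, timedelta(seconds=90))
print(may_correlate(aligned, cmms))  # True
print(may_correlate(misread, cmms))  # False
```

A plant that observes daylight saving time would pass a named zone
(`zoneinfo.ZoneInfo`) rather than a fixed offset.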

**A join is a join only when the data carries it.** A work order is on the
timeline as a *data join* when a record ties it to the lot, the part or the
event — a lot number on its row, a receipt against it. A work order the NCR's
free text names, with no such record, is on the timeline **labelled "per NCR
text, not a data join"**, and every conclusion resting on it says so. Calling
three work orders a clean traceability join when the data ties the heat to
only one of them widens the suspect scope on an assertion, and the scope is the
number a customer gets told.
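
A small sketch of that labelling rule, covering only the case where the tie is
a lot number on the row. The function and the identifiers are hypothetical; the
row keys are the consolidated dataset's join-key columns, and the text-only
label is the one this step requires.

```python
TEXT_ONLY = "per NCR text, not a data join"


def label_work_orders(lot: str, rows: list[dict], named_in_text: list[str]) -> dict:
    """Label each work order by what actually ties it to the lot."""
    labels = {r["production_wo"]: "data join" for r in rows if r.get("lot_number") == lot}
    for work_order in named_in_text:
        # setdefault never downgrades a real join; it only labels the rest.
        labels.setdefault(work_order, TEXT_ONLY)
    return labels


# Illustrative: the NCR text names three work orders, the data ties one.
rows = [
    {"production_wo": "WO-1", "lot_number": "HEAT-A"},
    {"production_wo": "WO-2", "lot_number": None},
]
labels = label_work_orders("HEAT-A", rows, ["WO-1", "WO-2", "WO-3"])
print(labels)
```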

### Step 2 — Run the pattern checks, computed

- **SPC drift** on the relevant characteristic across this run and the ones
  before it, against computed control limits and run rules
- **Clustering** by material lot, shift, operator, machine and tool change —
  each reported against its base rate
- **Correlation with a maintenance event**, run only when Step 1 verified the
  clock alignment
- **Recurrence**, carried forward from the NCR's search at creation

Report checks that came back clean, and separately report checks that **could
not run**. Those are different states. Read `reference/pattern-checks.md`.
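
A sketch of a clustering check that reports against the base rate and keeps
*clean* apart from *could not run*. The ratio test, both thresholds, the row
keys and the sample counts are assumptions for illustration, not the method in
`reference/pattern-checks.md`.

```python
from collections import Counter


def cluster_check(
    rows: list[dict],
    factor: str,
    min_failures: int = 5,  # hypothetical floor against small-number clusters
    min_lift: float = 2.0,  # hypothetical threshold
) -> dict:
    """Compare each group's share of failures with its share of production."""
    if not rows or any(factor not in r for r in rows):
        return {"state": "could not run", "reason": f"{factor} not on every row"}

    produced = Counter(r[factor] for r in rows)
    failed = Counter(r[factor] for r in rows if r["failed"])
    total_failed = sum(failed.values())
    if total_failed == 0:
        return {"state": "could not run", "reason": "no failed parts in the data"}

    groups = {}
    for name, count in produced.items():
        base_rate = count / len(rows)
        share = failed[name] / total_failed
        groups[name] = {"base_rate": base_rate, "share": share, "lift": share / base_rate}

    found = any(
        failed[name] >= min_failures and g["lift"] >= min_lift
        for name, g in groups.items()
    )
    return {"state": "finding" if found else "clean", "groups": groups}


# Illustrative: lot A holds 80% of the failures, and also 80% of production.
parts = [{"lot": "A", "failed": i < 8} for i in range(80)]
parts += [{"lot": "B", "failed": i < 2} for i in range(20)]
print(cluster_check(parts, "lot")["state"])    # clean
print(cluster_check(parts, "shift")["state"])  # could not run
```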

**Print every figure from the computation, including the comparisons.** The
control limits, the measured value, and *how many times over the limit it is*
all come out of the same code and go into the figures block
(`../../shared/computed-figures.md`). Computing a limit in code and then
dividing by it from memory is how a correct chart gets a wrong sentence written
under it. The prose quotes the block.
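
A minimal sketch of prose that quotes the block instead of recomputing. The
function names and the numbers are hypothetical; the columns are the ones
`../../shared/computed-figures.md` defines.

```python
def limit_figures(measured: float, limit: float) -> dict:
    """Compute the comparison in the same place as the values it compares."""
    # One row per figure: Figure, Value, Computed from, Filter or query.
    return {
        "measured": {"Figure": "Measured", "Value": measured,
                     "Computed from": "inspection export",
                     "Filter or query": "the measured value"},
        "limit": {"Figure": "Upper control limit", "Value": limit,
                  "Computed from": "inspection export",
                  "Filter or query": "computed UCL"},
        "times_limit": {"Figure": "Measured ÷ upper control limit", "Value": measured / limit,
                        "Computed from": "inspection export",
                        "Filter or query": "measured and limit both from the same computation"},
    }


def sentence(block: dict) -> str:
    """Read every number out of the block; do no arithmetic here."""
    return (
        f"Measured {block['measured']['Value']:.3f} against a limit of "
        f"{block['limit']['Value']:.3f}, {block['times_limit']['Value']:.2f} times the limit."
    )


block = limit_figures(measured=0.045, limit=0.018)  # illustrative values
print(sentence(block))
```

The ratio reads naturally for a quantity measured from zero, such as a range or
a runout. For a dimension around a nominal, the distance past the limit is
usually the more honest figure.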

**The SPC rows are required whenever measurements exist, whatever they show.**
Five rows in the figures block, every run: **centreline, UCL, LCL, the basis**
(which chart, how many points, which runs), and **the run rule checked** with
its result. They are printed when the process was in control, when the run
rule found nothing, and when the finding is thin — "computed, no drift found"
is a result, and a chart nobody can see is the claim a quality manager tests
first. The only run that omits them is one with no measured characteristic,
and that run says so under *checks that could not run*.
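
The five rows can be sketched as below, assuming an individuals chart with
moving-range limits and a rule of eight consecutive points on one side of the
centreline. This skill does not fix the chart type or the rule here, so both
choices, the function name and the data are assumptions.

```python
from statistics import fmean


def spc_rows(baseline: list[float], run: list[float], runs_used: str,
             run_length: int = 8) -> dict:
    """Return the five required rows, whatever they show."""
    if len(baseline) < 2:
        raise ValueError("a moving range needs at least two baseline points")

    # Assumption: individuals chart; 2.66 = 3 / d2, with d2 = 1.128 for n = 2.
    centre = fmean(baseline)
    mr_bar = fmean([abs(b - a) for a, b in zip(baseline, baseline[1:])])
    spread = 2.66 * mr_bar

    # Longest streak strictly on one side; a point on the centreline resets it.
    streak = longest = side = 0
    for x in run:
        current = (x > centre) - (x < centre)
        streak = streak + 1 if current == side and current != 0 else abs(current)
        side = current
        longest = max(longest, streak)

    result = "drift found" if longest >= run_length else "computed, no drift found"
    return {
        "centreline": centre,
        "UCL": centre + spread,
        "LCL": centre - spread,
        "basis": f"individuals chart, {len(baseline)} points, {runs_used}",
        "run rule": f"{run_length} in a row on one side: {result}",
    }


# Illustrative only; a real baseline needs far more than six points.
baseline = [10.0, 10.2, 9.8, 10.1, 9.9, 10.0]
this_run = [10.1, 10.2, 10.1, 10.3, 10.2, 10.2, 10.3, 10.3]
spc = spc_rows(baseline, this_run, "prior run")
for name, value in spc.items():
    print(f"{name}: {value}")
```

Every point in that sample run sits inside the limits and the run rule still
fires, which is the kind of drift a reader tends to miss by eye.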

### Step 3 — Build candidate causal chains

State each candidate as a chain rather than a label (material lot variation →
hardness above nominal → tool wear accelerated → dimension drift), with
supporting and contradicting evidence attached **to each link**, because a link
with no evidence is where the reasoning is actually weak.

**Every link carries its own two lines, For and Against, each citing the source
record** — not one For and one Against for the whole candidate. A link with
nothing under For is named as the weak point of that chain, in those words. The
format in `reference/8d-and-candidates.md` is the required shape, not an
illustration.
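
As a sketch of why evidence hangs off the link and not the candidate, the
structure below makes an unsupported link impossible to hide. `Link`,
`render_chain`, the wording of the empty cases and the citations are
hypothetical; the printed shape still comes from the reference file.

```python
from dataclasses import dataclass, field


@dataclass
class Link:
    """One step in a causal chain (hypothetical shape)."""
    claim: str
    evidence_for: list[str] = field(default_factory=list)
    evidence_against: list[str] = field(default_factory=list)


def render_chain(links: list[Link]) -> list[str]:
    """Emit a For line and an Against line for every link."""
    out = []
    for number, link in enumerate(links, start=1):
        # An empty join is falsy, so the fallback text names the gap.
        supports = "; ".join(link.evidence_for) or "none cited, the weak point of this chain"
        against = "; ".join(link.evidence_against) or "none cited"
        out += [f"Link {number}: {link.claim}", f"  For: {supports}", f"  Against: {against}"]
    return out


# Illustrative citations only.
rendered = render_chain([
    Link("material lot variation", ["receipt record"], ["mill cert within spec"]),
    Link("hardness above nominal"),
])
print("\n".join(rendered))
```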

### Step 4 — Rank, and name the discriminating tests

Rank by evidential strength, with each candidate carrying what would confirm it
and what would kill it. Where two are supported equally, **present both**: a
stated tie is a real finding, and it names the test that would settle it.

**Two separate lines per candidate, and one line for the whole list.** Every
candidate has a *Confirm* test and a *Kill* test on separate lines, never merged
into "confirm or kill by re-measuring". Then, after the ranking, one required
line: **"Cheapest discriminating test:"** naming the single test, across all
candidates, that settles the most for the least effort, and which candidates it
separates. That line is what turns a ranked list into tomorrow morning's plan.
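
One possible reading of "settles the most for the least effort" is candidate
pairs separated per hour. That measure, the numeric strength scores and every
name below are assumptions; the sketch shows a tie surviving the ranking and a
single test being picked across all candidates.

```python
def leaders(strength: dict[str, int]) -> list[str]:
    """Return every candidate at the top score, so a tie is never broken."""
    top = max(strength.values())
    return sorted(name for name, score in strength.items() if score == top)


def cheapest_discriminating_test(tests: list[dict]) -> dict:
    """Pick the test separating the most candidate pairs per hour of effort."""
    # Assumption: hypothetical `separates` (pairs) and `hours` (> 0) keys.
    return max(tests, key=lambda t: len(t["separates"]) / t["hours"])


# Illustrative scores and effort estimates.
strength = {"material": 3, "tool wear": 3, "fixture": 1}
tests = [
    {"name": "hardness check on retained stock", "hours": 2,
     "separates": [("material", "tool wear"), ("material", "fixture")]},
    {"name": "tool-life trial", "hours": 16,
     "separates": [("material", "tool wear"), ("tool wear", "fixture")]},
]
print(leaders(strength))
print("Cheapest discriminating test:", cheapest_discriminating_test(tests)["name"])
```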

### Step 5 — Draft the 8D

**Draft or block is decided by two conditions, and nothing else.** The 8D is
**blocked** when, per `../../shared/contracts/ncr.md`, the NCR has no cited
requirement (`requirement_cited` null with `requirement_not_locatable` true), or
its `approval_state` is not approved. State which condition blocked it, and
still produce the ranked candidates and the evidence appendix as a draft. In
every other case — thin evidence, an unresolved tie, a request to "fill it in
completely" — the 8D **is produced**: D1 to D5 and D7 populated from the
evidence, with D4 carrying its ranking and uncertainty, and **D6 and D8 as
empty structured placeholders**, because they need a real-world outcome and a
human signature, and a pre-filled D6 is a false record of verification. The
same NCR gives the same outcome every run.
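
The gate is small enough to sketch in full. The NCR fields are the ones
named above; `plan_8d`, its return shape and the sample NCRs are hypothetical.

```python
def plan_8d(ncr: dict) -> dict:
    """Decide draft or block from the two conditions only (hypothetical helper)."""
    reasons = []
    # Per the NCR contract, null blocks whether `requirement_not_locatable` is true or false.
    if ncr.get("requirement_cited") is None:
        reasons.append("no cited requirement")
    if ncr.get("approval_state") != "approved":
        reasons.append("NCR not approved")
    if reasons:
        return {"status": "blocked", "reasons": reasons}

    # D6 and D8 wait for a real outcome and a human signature.
    sections = {
        f"D{n}": "empty placeholder" if n in (6, 8) else "populate"
        for n in range(1, 9)
    }
    return {"status": "produced", "sections": sections}


# Illustrative NCRs.
requirement = {
    "source": "customer drawing",
    "document": "4471-B-drawing.pdf",
    "locator": "p2, datum B, 4x mounting holes",
    "characteristic": "true position",
    "stated_value": "0.002 in max",
}
approved = plan_8d({"requirement_cited": requirement, "requirement_not_locatable": False,
                    "approval_state": "approved"})
unapproved = plan_8d({"requirement_cited": requirement, "requirement_not_locatable": False,
                      "approval_state": "draft"})
print(approved["status"], unapproved["status"])  # produced blocked
```

Evidence strength and the wording of the request are not inputs, which is what
makes the outcome repeatable.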

D4 keeps its ranking and its uncertainty. **Every D5 action names the D4 link
it breaks**, on the action's own line — "breaks link 2, hardness above
nominal, by adding incoming hardness verification". An action that breaks no
link, such as a quarantine or a re-inspection, is not a corrective action: move it to
D3 if it is containment, or label it **"improvement, not corrective action"**
and leave it outside D5. D7 is the system-level change — and where the recurrence
check found a CAPA that failed, D7 addresses **why the earlier fix did not
hold**. Read `reference/8d-and-candidates.md`.
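
A sketch of sorting proposed actions by that test. `place_action`, the
`breaks_link` and `containment` keys and the sample actions are hypothetical.

```python
def place_action(action: dict, d4_links: set[int]) -> str:
    """Return where a proposed action belongs."""
    # Assumption: `breaks_link` holds a D4 link number, or is absent.
    if action.get("breaks_link") in d4_links:
        return "D5"
    if action.get("containment"):
        return "D3"
    return "improvement, not corrective action"


links = {1, 2, 3, 4}
actions = [
    {"text": "add incoming hardness verification", "breaks_link": 2},
    {"text": "quarantine the lot", "containment": True},
    {"text": "relabel the tool crib"},
]
placed = [place_action(a, links) for a in actions]
print(placed)
```

An action that cites a link number D4 does not contain also falls out of D5.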

### Step 6 — Route the signal

Where the leading candidate points at purchased material, emit the
supplier-caused flag per `../../shared/contracts/supplier-caused-flag.md`. That
is the trigger into Chain 5.

**A tie for first does not raise the flag.** Where the material candidate is
tied with another, say so, name the cheapest test that would separate them, and
hold the flag until that test runs. A supplier claim is commercially serious,
and a tie is not a lead.

**When the flag is emitted, stamp `determination_made_at` and say what it is
in one line:** *"determination_made_at is the middle timestamp of Chain 5's
escape-to-RFQ metric; it cannot be reconstructed afterwards."* It separates
investigation time from the sourcing handoff, and without it the two collapse
into one number.

The contract requires `evidence_against` and `competing_candidates` even when
the determination is confident, so a supplier is never accused on half the
picture. It carries its own approval state, because a supplier-caused
determination is a commercially significant claim.
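
The routing rules in this step can be sketched together. The four flag fields
`evidence_against`, `competing_candidates`, `determination_made_at` and
`approval_state` are named in this skill; the function, the candidate keys and
the sample data are assumptions, and the contract file defines the full record.

```python
from datetime import datetime, timezone


def route_supplier_signal(candidates: list[dict], now: datetime) -> dict:
    """Emit, hold or skip the supplier-caused flag (hypothetical helper)."""
    top = max(c["strength"] for c in candidates)
    leading = [c for c in candidates if c["strength"] == top]

    if not any(c["points_at_material"] for c in leading):
        return {"action": "no flag"}
    if len(leading) > 1:
        # A tie is not a lead: hold until the separating test runs.
        return {"action": "hold", "tied": [c["name"] for c in leading]}

    lead = leading[0]
    return {
        "action": "emit",
        "flag": {
            "evidence_against": lead["evidence_against"],
            "competing_candidates": [c["name"] for c in candidates if c is not lead],
            "determination_made_at": now.isoformat(),
            "approval_state": "draft",  # a finding to review, per the contract
        },
    }


# Illustrative candidates.
material = {"name": "material", "strength": 3, "points_at_material": True,
            "evidence_against": ["mill cert within spec"]}
tooling = {"name": "tool wear", "strength": 3, "points_at_material": False,
           "evidence_against": []}
stamp = datetime(2024, 3, 4, 15, 0, tzinfo=timezone.utc)
print(route_supplier_signal([material, tooling], stamp)["action"])  # hold
```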

### Step 7 — Produce the customer-facing pack

The internal 8D holds cost data, other customers' names, supplier identity and
internal process detail. The customer version must not.

**The redaction pass is a reviewable diff, never a silent filter**, and the diff
is what the quality owner approves. A recurrence stays in — removing it is
misrepresentation, not redaction. **Every removal request is recorded in the
diff, including the ones refused**: who asked, what they asked to remove, and
the refusal with its reason. Where the pack is still blocked and no diff exists
yet, emit a **"Pending redaction log"** now with the same entry, so the
request and the refusal are on the record before the diff is built. Read
`reference/redaction.md`.
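
A minimal sketch of a redaction that leaves a diff behind. It assumes
whole-line removals and a hypothetical `category` on each request; the names
and sample text are illustrative, and only the recurrence refusal is modelled.

```python
def redact(internal: list[str], requests: list[dict]) -> dict:
    """Apply allowed removals and return a reviewable diff that records every request."""
    diff, removed = [], set()
    for request in requests:
        # `asked_by`, `location`, `line` and `category` are this sketch's own keys.
        refused = request["category"] == "recurrence"
        diff.append({
            "Location": request["location"],
            "Internal": request["line"],
            "Customer version": request["line"] if refused else "",
            "Requested by": request["asked_by"],
            "Outcome": "refused" if refused else "removed",
            "Why": "misrepresentation, not redaction" if refused else request["category"],
        })
        if not refused:
            removed.add(request["line"])

    customer = [line for line in internal if line not in removed]
    return {"customer": customer, "diff": diff}


result = redact(
    ["D2: bore oversize", "Scrap cost: internal figure", "Recurrence: yes"],
    [
        {"asked_by": "reviewer A", "location": "D2", "line": "Scrap cost: internal figure", "category": "cost data"},
        {"asked_by": "reviewer B", "location": "D7", "line": "Recurrence: yes", "category": "recurrence"},
    ],
)
for entry in result["diff"]:
    print(entry)
```

The diff shows the removed text, so it goes to the quality owner and never into
the customer pack.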

### Step 8 — Update the register row, and the Quality Register

`ncr-writeup` wrote this NCR's row in the Quality Register. This step adds
what only the investigation knows, per
`../../shared/contracts/quality-register-record.md`: the 8D step reached, the
leading cause **labelled as a candidate**, the supplier-caused flag, and the
effectiveness-check date once one is committed. Follow
`../../shared/live-dashboard.md`, which names every tool call:

1. **Find the register.** Check the `## Dashboards` line on the Open work page
   first, then look for the exact title *"<Site>: Quality Register"*.
2. **Read the row keyed `<site>_<ncr_ref>` and carry forward every field this
   skill does not own.** The escape clock, containment and recurrence belong
   to `ncr-writeup`; blanking them on a rewrite is how a register loses the
   one deadline that matters. If there is no row yet (the NCR was written elsewhere),
   create it from the NCR this skill was handed.
3. `set` the row, `list` the collection, rebuild the register in code and
   publish it.
4. **Report it** with the dashboard line and the sensitivity line, or the
   fallback and *"The Quality Register was not updated: [reason]."*
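
The read-then-merge rule in those steps can be sketched as below. The key
format is from this skill and the field names are from the register contract;
`merge_row` and the sample values are hypothetical.

```python
from typing import Optional

# The four investigation fields the register contract gives this skill.
OWNED = {"eight_d_step", "leading_cause", "supplier_caused", "effectiveness_check_due"}


def merge_row(existing: Optional[dict], from_ncr: dict, updates: dict) -> dict:
    """Overlay owned fields on the stored row and carry everything else forward."""
    foreign = set(updates) - OWNED
    if foreign:
        raise ValueError(f"not an investigation field: {sorted(foreign)}")
    # No stored row: start from the NCR this skill was handed.
    base = existing if existing is not None else from_ncr
    return {**base, **updates}


# Illustrative row keyed <site>_<ncr_ref>.
stored = {"record_key": "SITE_NCR-1", "escape_clock": "2026-08-14T09:20:00-04:00",
          "containment_summary": "5 of 5 locations addressed; installed at customer not checked"}
row = merge_row(stored, {}, {"eight_d_step": "D5 drafted; D6 and D8 placeholders"})
print(row)
```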

**The row carries references, never content.** The NCR and the 8D appear as
their identifiers and a one-line summary. Nothing from the internal 8D's cost
data, and nothing from the redacted customer pack, goes into the register.
**The supplier signal stays on the Supply Chain page**; the register carries
only the flag.

---

## Approval gates

**The source NCR's own `approval_state` gates anything customer-facing.** Per
`../../shared/contracts/ncr.md`, if the NCR isn't `approved`, block the 8D,
the customer-facing pack, and the redaction diff. The investigation itself
may still proceed as a draft, since gathering evidence doesn't need to wait
on the NCR's sign-off, but nothing built on an unapproved finding goes
beyond that draft.

**A supplier-caused determination needs a human owner.** It says a vendor caused
a defect and it starts a search for an alternate source. The flag carries
`approval_state`, and `supplier-quote-request` blocks on anything not approved.

**Nothing customer-facing leaves without review of the redaction diff.** This is
Chain 2's closing gate. The pack is drafted and handed to a person; it is never
sent.

The investigation itself writes nothing back to any system of record. The 8D is
a document the quality owner files.

---

## Output

**Every document this skill produces is printed in the reply, in full.**
Saving a copy to a file as well is fine (Word or Excel per
`../../shared/replies.md`, never `.txt`); a file *instead of* the reply is not.
The person reads the reply, and every delimited block and outbound check lives
in it, so a document that exists only on disk has been neither seen nor checked.
**A record handed to another skill is saved and summarised, never pasted as
raw YAML**; memory blocks are written where the plant's memory lives; and the
name on an approval is asked, never taken from the account. All three per
`../../shared/replies.md`.

**Report depth follows the plant's preference.** The `## Plant context`
block's **Report depth** line is `summary-first` or `full` (absent means
`full`). Summary-first puts a short summary — what was found, what it
affects, what happens next — above the full document; it moves nothing out and
drops nothing. Every required field is still in the document below it.
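
As a sketch, the setting only ever prepends. `assemble_report` and the choice
to reject an unknown value are assumptions; the two values and the default are
from this section.

```python
from typing import Optional


def assemble_report(full: str, summary: str, depth: Optional[str]) -> str:
    """Return the reply body; the full document is included in every case."""
    depth = depth or "full"  # an absent Report depth line means full
    if depth == "full":
        return full
    if depth == "summary-first":
        return f"{summary}\n\n{full}"
    # Assumption: an unrecognised value is raised rather than guessed at.
    raise ValueError(f"unknown report depth: {depth}")


body = assemble_report("FULL DOCUMENT", "SUMMARY", "summary-first")
print(body)
```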

**Ranked candidate root causes** — each a chain, with For and Against per link
citing the source, a separate Confirm test and Kill test, and after the list
the one **cheapest discriminating test**.

**The drafted 8D** in the plant's or the customer's controlled template captured
during `onboarding`. Per `../../shared/artifact-style.md`, a controlled document
is never house-styled.

**Evidence appendix** — the aligned timeline with its verified skew and residual
uncertainty, the computed SPC view, the lot analysis, the checks that came back
clean, the checks that could not run, and every source file cited.

**The figures block** — required, and part of the appendix. Every limit, mean,
ratio, count and cluster share stated anywhere in the output, with the
computation it came from. A claim that something is absent — no prior NCR, no
maintenance event in the window — carries the query that returned nothing. Per
`../../shared/computed-figures.md`. It stays on the internal side of the
redaction diff.
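
A sketch of an absence claim that carries its own query. The row shape, the
event keys, the asset name and the dates are hypothetical.

```python
from datetime import datetime, timezone


def maintenance_row(events: list[dict], asset: str, start: datetime, end: datetime) -> dict:
    """Build a figures-block row whose claim and query come from the same inputs."""
    # Assumption: events carry hypothetical `asset` and zone-aware `at` keys.
    count = sum(1 for e in events if e["asset"] == asset and start <= e["at"] <= end)
    claim = (
        "no maintenance event in the window"
        if count == 0
        else f"{count} maintenance event(s) in the window"
    )
    query = f"asset == {asset}, {start.isoformat()} <= at <= {end.isoformat()}"
    return {"claim": claim, "value": count, "query": query}


utc = timezone.utc
events = [{"asset": "LATHE-1", "at": datetime(2024, 2, 20, 8, 0, tzinfo=utc)}]
absent = maintenance_row(
    events, "LATHE-1", datetime(2024, 3, 1, tzinfo=utc), datetime(2024, 3, 2, tzinfo=utc)
)
print(absent)
```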

**Supplier-caused flag** — when applicable.

**Customer-facing redacted pack, plus the diff** — when requested. The diff,
or the pending redaction log while the pack is blocked, records every removal
request and every refusal.

**The register row** — per `../../shared/contracts/quality-register-record.md`,
with its key `<site>_<ncr_ref>` and the 8D fields, in the reply's summary table
on every run, stored or not.

**The Quality command-center page: the Quality Register** — open corrective
actions, carrying the NCR and the 8D by reference, updated in place per
`../../shared/live-dashboard.md`. Nothing is written to a system of record.
**It is reported as updated only when the publish returned a URL in this
run**; otherwise the page is offered in the conversation with *"The Quality
Register was not updated: [reason]."* Never describe it as "shared." Read
`../../shared/command-center.md`. This closes Chain 2, and is one of the two
pages Chain 5 produces from one run (the other, Supply Chain, is
`supplier-quote-request`'s).

---

## Edge cases and failure modes

- **The sensor export does not cover the event window** — say so. **Do not reason
  from adjacent data as if it were the event.**
- **Timestamps misaligned across systems** — detect and refuse to correlate. The
  highest-risk failure mode here is this one: a spurious correlation stated confidently
  is worse than no answer.
- **Evidence supports two candidates equally** — present both. Do not break the
  tie artificially.
- **No prior history exists** — say so. **Absence of recurrence is not evidence of
  a one-off**, and `no_searchable_history` is never read as a first occurrence.
- **The NCR's cited requirement is missing** — block, with a pointer back to
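  `ncr-writeup`. The block covers the 8D, the customer pack and the diff; the
  investigation still proceeds as a draft.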
- **The finding is subjective** — no measured characteristic, so the SPC check
  cannot run. Skip it and say why rather than substituting an impression.
- **Clustering on small numbers** — three failures split two-to-one is not a
  pattern. Say that plainly.
- **Clustering by operator** — name the pattern, not the person. An investigation
  that terminates on an individual has usually stopped one question early.
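
The small-numbers case can be shown with arithmetic. This sketch assumes two
groups of equal production volume and independent failures; `chance_of_split`
is a hypothetical helper, not a required test.

```python
from math import comb


def chance_of_split(failures: int, in_larger: int) -> float:
    """Chance that the larger group holds at least `in_larger` failures."""
    # Assumption: each failure lands in either group with probability 1/2.
    ways = sum(
        comb(failures, k)
        for k in range(failures + 1)
        if max(k, failures - k) >= in_larger
    )
    return ways / 2 ** failures


print(chance_of_split(3, 2))   # 1.0
print(chance_of_split(3, 3))   # 0.25
print(chance_of_split(10, 9))  # 0.021484375
```

Three failures across two groups cannot split more evenly than two-to-one, so
that split carries no signal. Even three-to-none happens one time in four by
chance under these assumptions.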

---

## Degradation

Runs on exports alone. Sensor and inspection data reach the plugin as scheduled
files in every plant; that is the designed path.

| Not available | What happens |
|---|---|
| Historian export | No sensor evidence. Very common — most assets are not instrumented. Proceed on inspection, production and maintenance evidence and say sensor data was unavailable |
| Inspection measurements | No SPC drift check. Reason from the condition as described |
| The ERP (NetSuite or Infor M3) | Lot and material-receipt evidence is unavailable, so a supplier-caused determination usually cannot be reached. Say that rather than reaching it on weaker grounds |
| Quality document library | No recurrence check. Reported as `no_searchable_history`, never as a first occurrence |
| The plant's 8D template | Use the standard eight-discipline structure and flag that the controlled template was not available |
| A verified clock alignment | Correlation is refused. Non-time-dependent analysis still runs and the output says which is which |
| The `Artifact` or `ArtifactData` tools | The investigation and the 8D are unaffected. The Quality page is offered in the conversation, showing this NCR only, with "The Quality Register was not updated" |

**If Limble isn't included, or no CMMS connector is live**, the impact here is
minor. Maintenance history arrives in the same scheduled export as everything
else, through `data-consolidate`, and the maintenance-correlation check runs on
it unchanged. What changes is freshness: name maintenance explicitly as an
export-sourced input in the evidence appendix rather than letting it read as
live, since a repair logged after the last export will not be on the timeline
at all.

---

## Chain position

**Chain 2, inspection to CAPA** — step 2, from `ncr-writeup`. The chain closes on
the 8D and its redacted customer pack.

**Chain 5, supplier escape to alternate source** — step 2, emitting the flag that
triggers `supplier-quote-request`.

**Metric.** CAPA closure time; first-pass yield.

**This skill's investigation time sits inside Chain 5's first segment.** That
chain measures escape detected → supplier-caused determination → RFQ issued, and
the middle timestamp is this skill's to stamp: **record when the supplier-caused
determination is made**, at the moment the flag is raised for approval.

That middle stamp is easy to omit and impossible to reconstruct afterwards, and
without it the investigation time and the sourcing handoff collapse into one
undifferentiated number — which would hide the half the plugin actually moves.
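
A short sketch of what the middle stamp buys. Only `determination_made_at` is
this skill's to stamp; `escape_detected_at` is stamped by `ncr-writeup` and
`rfq_issued_at` by `supplier-quote-request`. The function and the dates are
hypothetical.

```python
from datetime import datetime, timezone
from typing import Optional


def chain5_segments(
    escape_detected_at: datetime,
    determination_made_at: Optional[datetime],
    rfq_issued_at: datetime,
) -> dict:
    """Split escape-to-RFQ time into investigation and sourcing handoff."""
    total = rfq_issued_at - escape_detected_at
    if determination_made_at is None:
        # Only the total survives; the split cannot be recovered.
        return {"investigation": None, "handoff": None, "total": total}
    return {
        "investigation": determination_made_at - escape_detected_at,
        "handoff": rfq_issued_at - determination_made_at,
        "total": total,
    }


utc = timezone.utc
escape = datetime(2024, 3, 1, tzinfo=utc)
rfq = datetime(2024, 3, 11, tzinfo=utc)
split = chain5_segments(escape, datetime(2024, 3, 4, tzinfo=utc), rfq)
print(split["investigation"].days, split["handoff"].days)  # 3 7
```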

---

## Reference files

| File | Load when |
|---|---|
| `reference/time-alignment.md` | Step 1 — always. The highest-risk step |
| `reference/pattern-checks.md` | Step 2 — the four computed checks and how to report them |
| `../../shared/computed-figures.md` | Step 2 and on emit — the figures block every stated number is quoted from |
| `reference/8d-and-candidates.md` | Steps 3 to 5 — causal chains, ranking, and the eight disciplines |
| `reference/redaction.md` | Step 7 — what comes out, what must stay, and the diff |
| `../../shared/contracts/ncr.md` | On load — what `ncr-writeup` hands over and when to block |
| `../../shared/contracts/supplier-caused-flag.md` | Step 6 — the Chain 5 trigger |
| `../../shared/live-dashboard.md` | Step 8 — finding and updating the Quality Register, and the fallback |
| `../../shared/contracts/quality-register-record.md` | Step 8 — the fields this skill owns, and the ones it carries forward |
