# Candidate causal chains, and the 8D

---

## Part 1 — Ranked candidates, never a verdict

**A confident wrong root cause is worse than a ranked list, because it closes
the investigation.** Everyone stops looking, a corrective action gets
implemented against the wrong mechanism, it fails, and the next occurrence is a
recurrence after a closed CAPA, the most serious finding in the vocabulary.

So the output is always **ranked candidates with supporting and contradicting
evidence**, never one unqualified answer.

### State each candidate as a chain

Not a label. A chain of steps, each one carrying its own evidence:

> **Candidate 1 — material hardness above nominal**
> `LOT-77219 hardness 232 HB against 187–217 HB required` → `tool wear
> accelerated across the run` → `true position drifted out at OP30`
>
> **For:** material cert on the lot reports 232 HB (cert-77219.pdf p2). All 14
> out-of-tolerance parts trace to LOT-77219, none to LOT-77188 run on the same
> cell that week.
> **Against:** spindle load rose across the run on both lots, which a
> material-only cause does not explain.
> **What would confirm it:** hardness-test three retained parts from each lot.
> **What would kill it:** LOT-77188 parts showing the same drift on re-measure.

Chains matter because they are testable at each link, and because a link with no
evidence behind it is where the reasoning is actually weak. A one-word cause
hides that; a chain exposes it.
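
A minimal sketch of that idea, using Candidate 1. The `Link` and `Candidate`
classes and their field names are hypothetical, and which piece of evidence
attaches to which link is an assumption made for illustration.

```python
from dataclasses import dataclass, field


@dataclass
class Link:
    """One step in a causal chain (hypothetical structure)."""
    claim: str
    evidence: list[str] = field(default_factory=list)


@dataclass
class Candidate:
    """A candidate cause stated as a chain (hypothetical structure)."""
    name: str
    chain: list[Link]
    against: list[str]

    def unsupported_links(self) -> list[str]:
        # A link with no evidence is where the reasoning is weakest.
        return [link.claim for link in self.chain if not link.evidence]


# Assumption: this mapping of evidence to links is illustrative only.
candidate_1 = Candidate(
    name="material hardness",
    chain=[
        Link("LOT-77219 hardness 232 HB against 187-217 HB required",
             ["cert-77219.pdf p2 reports 232 HB"]),
        Link("tool wear accelerated across the run"),
        Link("true position drifted out at OP30",
             ["all 14 out-of-tolerance parts trace to LOT-77219"]),
    ],
    against=["spindle load rose across the run on both lots"],
)

print(candidate_1.unsupported_links())
# ['tool wear accelerated across the run']
```

Under this mapping the middle link has nothing behind it yet, which a label
like "material" would never have shown.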

### Rank by evidential strength, and say what would settle it

Every candidate carries **the test that would confirm it and the test that would
kill it.** That is what turns a ranked list into a plan: the quality engineer
picks the cheapest discriminating test rather than working the list top-down.
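
One way to sketch "cheapest discriminating test", assuming a test discriminates
when the open candidates predict different outcomes for it. The `ProposedTest`
class, the rival candidate `cell condition`, the first and third tests, and all
costs are hypothetical.

```python
from dataclasses import dataclass
from typing import Optional


@dataclass
class ProposedTest:
    """A test and the outcome each candidate predicts (hypothetical)."""
    name: str
    cost_hours: float
    predictions: dict[str, str]


def cheapest_discriminating(
    tests: list[ProposedTest], open_candidates: list[str]
) -> Optional[ProposedTest]:
    # Keep only tests on which the open candidates disagree.
    useful = [
        t for t in tests
        if len({t.predictions[c] for c in open_candidates}) > 1
    ]
    # None means no proposed test can separate the candidates.
    return min(useful, key=lambda t: t.cost_hours, default=None)


# Hypothetical costs and predictions.
tests = [
    ProposedTest("re-inspect the 14 rejects", 1,
                 {"material hardness": "out", "cell condition": "out"}),
    ProposedTest("re-measure LOT-77188 parts", 4,
                 {"material hardness": "no drift", "cell condition": "drift"}),
    ProposedTest("run LOT-77219 stock on another cell", 16,
                 {"material hardness": "drift", "cell condition": "no drift"}),
]

pick = cheapest_discriminating(tests, ["material hardness", "cell condition"])
print(pick.name)  # re-measure LOT-77188 parts
```

The one-hour test loses despite being cheapest, because both candidates predict
the same result and running it would settle nothing.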

**Where two candidates are supported equally, present both.** Do not break the
tie artificially to produce a cleaner-looking answer. A stated tie is a real
finding: it says the evidence on hand cannot separate them, and it names the
test that would.
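
A minimal sketch of a ranking that keeps ties, assuming evidential strength has
already been judged on a coarse ordinal scale. The scale, the scores, the
`rank_with_ties` helper, and the candidates other than material hardness are
hypothetical.

```python
from itertools import groupby


def rank_with_ties(strength: dict[str, int]) -> list[list[str]]:
    """Return tiers of candidates, strongest first (hypothetical helper)."""
    # Names are sorted within a tier only to keep the output stable;
    # order inside a tier carries no meaning.
    ordered = sorted(strength.items(), key=lambda kv: (-kv[1], kv[0]))
    return [
        [name for name, _ in tier]
        for _, tier in groupby(ordered, key=lambda kv: kv[1])
    ]


# Hypothetical ordinal scores: higher means better supported.
tiers = rank_with_ties(
    {"material hardness": 2, "cell condition": 2, "gage error": 1}
)
print(tiers)
# [['cell condition', 'material hardness'], ['gage error']]
```

Returning tiers rather than a flat list leaves no slot for an artificial
winner: a first tier with two names is the stated tie.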

### Symptom versus root cause

Keep pushing until the answer is something a system-level change could prevent.

| Symptom | Root cause underneath it |
|---|---|
| The operator misread the print | Two revisions were in circulation and the shop copy was uncontrolled |
| The tool was worn | The tool-change interval was set for a different material |
| The gage read wrong | Calibration lapsed and nothing flagged it |

The left column tells you who to talk to. The right column tells you what to
change so it cannot happen again, which is what D7 needs.
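
The stopping rule can be sketched as a walk down successive answers, assuming
each answer is paired with the system-level change that would prevent it, or
with `None` if no such change can be named. The `first_root_cause` helper is
hypothetical.

```python
from typing import Optional


def first_root_cause(
    answers: list[tuple[str, Optional[str]]]
) -> Optional[tuple[str, str]]:
    """Return the first answer a system-level change could prevent.

    Hypothetical helper. None means every answer so far is still a
    symptom, so keep pushing.
    """
    for answer, system_change in answers:
        if system_change:
            return answer, system_change
    return None


answers = [
    ("The gage read wrong", None),
    ("Calibration lapsed and nothing flagged it",
     "a calibration alarm that actually fires"),
]

print(first_root_cause(answers[:1]))  # None
print(first_root_cause(answers)[0])   # Calibration lapsed and nothing flagged it
```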

---

## Part 2 — The 8D

Eight disciplines. Many customers, especially in automotive and aerospace,
contractually require this format, which is precisely why it is a good drafting
target: **it is a fixed shape.**

| Step | Discipline | Drafted from |
|---|---|---|
| D1 | Team | Names from the NCR (who found it, who owns quality), as a proposed team the owner edits |
| D2 | Problem description | The NCR: quantified what, where, when, how many, against which requirement |
| D3 | Interim containment | The NCR's containment plan, by location, with what has already been done |
| D4 | Root cause | The leading candidate **with its ranking and contradicting evidence intact** |
| D5 | Chosen corrective actions | Actions that address D4 specifically, each traceable to the link in the chain it breaks |
| D6 | Implement and verify | **Structured placeholder.** Needs a real-world outcome |
| D7 | Prevent recurrence | The system-level change so the class of problem cannot return |
| D8 | Close and recognize | **Structured placeholder.** Needs human sign-off |
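
The table's sourcing rules can be sketched as a fixed-shape draft. Every key
and field name here is hypothetical; the real fields come from the plant's or
the customer's template.

```python
def draft_8d(ncr: dict, leading: dict, actions: list, prevention: str) -> dict:
    """Assemble an 8D draft (hypothetical keys and field names)."""
    return {
        # D1 to D3 are drafted from the NCR.
        "D1": {"proposed_team": [ncr["found_by"], ncr["quality_owner"]]},
        "D2": {"problem": ncr["problem"]},
        "D3": {"containment_by_location": ncr["containment"]},
        # D4 carries the whole candidate, rank and contradictions included.
        "D4": dict(leading),
        "D5": {"actions": list(actions)},
        # D6 and D8 have fields but no values, whatever the inputs are.
        "D6": {"implemented_on": None, "verification_result": None},
        "D7": {"system_change": prevention},
        "D8": {"signed_by": None, "signed_on": None},
    }


# Angle-bracket values are stand-ins, not real NCR data.
draft = draft_8d(
    ncr={
        "found_by": "<finder>",
        "quality_owner": "<quality owner>",
        "problem": "14 parts out of true position at OP30",
        "containment": {"<location>": "<action already taken>"},
    },
    leading={
        "name": "material hardness",
        "rank": 1,
        "against": ["spindle load rose across the run on both lots"],
    },
    actions=[{"action": "<action>", "breaks_link": "<link in the D4 chain>"}],
    prevention="incoming hardness verification on that material",
)
print(list(draft))  # ['D1', 'D2', 'D3', 'D4', 'D5', 'D6', 'D7', 'D8']
```

No argument feeds D6 or D8, so the drafting step has no path for filling them.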

### D6 and D8 stay empty on purpose

They require things that have not happened yet: proof that the action worked,
and a person signing their name. **Leave them as structured placeholders with
the fields laid out**, never pre-filled and never holding plausible text a reviewer
might skim past and accept.

An 8D with a drafted D6 is a false record of verification, and in an audit it is
much worse than an incomplete one.
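
A minimal sketch of a check on that rule, assuming the draft is a dictionary of
sections in which an unfilled field holds `None`. The `prefilled_fields` helper,
the field names, and the sample text are hypothetical.

```python
PLACEHOLDER_SECTIONS = ("D6", "D8")


def prefilled_fields(draft: dict) -> list[str]:
    """List D6/D8 fields that already hold a value (hypothetical helper)."""
    return [
        f"{section}.{name}"
        for section in PLACEHOLDER_SECTIONS
        for name, value in draft[section].items()
        # Any value counts, however plausible it reads.
        if value is not None
    ]


# Hypothetical draft with a verification result written in advance.
bad_draft = {
    "D6": {"implemented_on": None, "verification_result": "no further rejects"},
    "D8": {"signed_by": None, "signed_on": None},
}
print(prefilled_fields(bad_draft))  # ['D6.verification_result']
```

A non-empty result means the draft claims something that has not happened, and
it should not go to a reviewer in that state.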

### D4 keeps its uncertainty

The temptation is to flatten the ranked candidates into a single confident D4
because that is what the form seems to ask for. Resist it.

Where the leading candidate is not clearly ahead, D4 says so and names the test
that would settle it. A customer reading an honest D4 with a stated confidence
and a verification plan is being told the truth about where the investigation
stands. That is what the discipline is for.
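
One possible sketch of a D4 that keeps its uncertainty, assuming ordinal
strength scores and a `margin` that stands in for the engineer's judgment of
"clearly ahead". The `draft_d4` helper, the scores, the margin, and the rival
candidates are hypothetical.

```python
def draft_d4(
    ranked: list[tuple[str, int]],
    against: list[str],
    settling_test: str,
    margin: int = 2,  # assumption: minimum gap that counts as clearly ahead
) -> str:
    """Render D4 from (name, strength) pairs sorted strongest first."""
    name, strength = ranked[0]
    lines = [f"Leading candidate (rank 1 of {len(ranked)}): {name}"]
    # Contradicting evidence is always carried through.
    lines += [f"Against: {item}" for item in against]
    rivals = [rival for rival, s in ranked[1:] if strength - s < margin]
    if rivals:
        lines.append("Not clearly ahead of: " + ", ".join(rivals))
        lines.append(f"Test that would settle it: {settling_test}")
    return "\n".join(lines)


# Hypothetical scores and rival candidates.
d4 = draft_d4(
    ranked=[("material hardness", 3), ("cell condition", 2), ("gage error", 0)],
    against=["spindle load rose across the run on both lots"],
    settling_test="re-measure LOT-77188 parts for the same drift",
)
print(d4)
# Leading candidate (rank 1 of 3): material hardness
# Against: spindle load rose across the run on both lots
# Not clearly ahead of: cell condition
# Test that would settle it: re-measure LOT-77188 parts for the same drift
```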

### D5 traces to D4, link by link

Each corrective action names **which link in the causal chain it breaks.** An
action that does not attach to a link is an improvement, not a corrective
action. It is worth doing, but it belongs somewhere else, and mixing the two is
how a CAPA closes without fixing anything.
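
A minimal sketch of that sort, assuming each proposed action names the link it
breaks or `None`. The `split_actions` helper and both example actions are
hypothetical; the chain is a shortened form of Candidate 1.

```python
from typing import Optional


def split_actions(
    chain: list[str], proposed: dict[str, Optional[str]]
) -> tuple[list[str], list[str]]:
    """Return (corrective actions, improvements). Hypothetical helper."""
    corrective, improvements = [], []
    for action, link in proposed.items():
        # Only an action tied to a link in the D4 chain belongs in D5.
        (corrective if link in chain else improvements).append(action)
    return corrective, improvements


chain = [
    "hardness above 217 HB",
    "tool wear accelerated across the run",
    "true position drifted out at OP30",
]

# Hypothetical actions, each mapped to the link it claims to break.
proposed = {
    "replace LOT-77219 with in-spec material": "hardness above 217 HB",
    "relabel the tool crib": None,
}

corrective, improvements = split_actions(chain, proposed)
print(corrective)    # ['replace LOT-77219 with in-spec material']
print(improvements)  # ['relabel the tool crib']
```

An action that names a link absent from the D4 chain also lands in
`improvements`, so D5 cannot drift onto a mechanism D4 never stated.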

### D7 is where recurrence gets prevented

D5 fixes this problem. D7 stops the class of problem. It is the change that
means the mechanism cannot reach a part again: incoming hardness verification on
that material, a controlled-print process, a calibration alarm that actually
fires.

Where the recurrence check found a prior CAPA that failed, **D7 must address why
the earlier fix did not hold**, not simply restate it. Proposing the same action
that already failed once is the single most predictable way for this document to
be rejected.
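
Both conditions can be sketched as a pre-submission check. The `d7_problems`
helper and the prior action are hypothetical, and the comparison is plain
normalized text matching, so it catches a restated action but not a reworded
one.

```python
def d7_problems(
    proposed: list[str], failed_prior: list[str], why_prior_failed: str
) -> list[str]:
    """List reasons a D7 draft is not ready (hypothetical helper)."""

    def normalize(text: str) -> str:
        # Ignore case and spacing differences only.
        return " ".join(text.lower().split())

    problems = []
    if failed_prior and not why_prior_failed.strip():
        problems.append("does not say why the earlier fix did not hold")
    failed = {normalize(action) for action in failed_prior}
    problems += [
        f"repeats a failed action: {action}"
        for action in proposed
        if normalize(action) in failed
    ]
    return problems


# Hypothetical prior CAPA action that did not hold.
problems = d7_problems(
    proposed=["shorten tool-change interval", "incoming hardness verification"],
    failed_prior=["Shorten tool-change interval"],
    why_prior_failed="",
)
for problem in problems:
    print(problem)
# does not say why the earlier fix did not hold
# repeats a failed action: shorten tool-change interval
```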

---

## The template

The 8D goes to a customer against a contractual format. Use the plant's or the
customer's own template captured during `onboarding`, and per
`../../../shared/artifact-style.md`, **never restyle a controlled document into
the house look.** Styling it would make it wrong, not nicer.
