# The pattern checks: computed, never eyeballed

**Every check on this page is calculated in code, and the skill interprets the
computed result.**

This is not a stylistic preference. A statement that a process "was drifting,"
asserted from having looked at a data file, is exactly the claim a quality
manager will test first, and it is the fastest available way to lose their
trust. They have a control chart. If yours disagrees with theirs and you cannot
show the arithmetic, you are finished in that room.

So: compute the control limits, compute the group comparisons, run the run
rules, and then say in plain language what came out.

---

## 1. SPC drift on the relevant characteristic

Plot the measured characteristic across the run and the runs preceding it,
against computed control limits.
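
A minimal sketch of computing the limits, assuming an individuals chart whose
sigma is estimated from the average moving range of the preceding runs. The
function name and the measurements are hypothetical; an X-bar chart would use
subgroup ranges and different constants.

```python
from statistics import fmean

D2_N2 = 1.128  # d2 constant for a moving range of two consecutive points


def individuals_limits(baseline):
    """Return (centreline, sigma, lcl, ucl) for an individuals chart."""
    if len(baseline) < 2:
        raise ValueError("need at least two measurements")
    centre = fmean(baseline)
    # Sigma comes from point-to-point variation, so a slow drift inflates it
    # far less than it would inflate the overall standard deviation.
    moving_ranges = [abs(b - a) for a, b in zip(baseline, baseline[1:])]
    sigma = fmean(moving_ranges) / D2_N2
    return centre, sigma, centre - 3 * sigma, centre + 3 * sigma


prior_runs = [10.0, 10.2, 9.8, 10.1, 9.9, 10.0]  # hypothetical measurements
centre, sigma, lcl, ucl = individuals_limits(prior_runs)
print(f"CL {centre:.3f}, LCL {lcl:.3f}, UCL {ucl:.3f}")
# CL 10.000, LCL 9.362, UCL 10.638
```

Taking the baseline from the preceding runs keeps the suspect run from widening
the limits it is judged against.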

**The point of SPC is to catch the process that is fully in spec and clearly
heading out.** A run where every part passed but the last forty measurements sat
above the centreline and kept trending is a different finding from a single bad
part, and no individual inspection would ever flag it.

Apply the standard run rules rather than only checking for out-of-limit points:
a run of consecutive points on one side of the centre, a sustained trend, points
beyond two sigma. Say which rule triggered.
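
One way to sketch the rules in code. The window lengths (eight on one side, six
trending, two of three beyond two sigma) are common conventions assumed here,
not values this page fixes; use the plant's own rule set where it has one. The
function name and data are hypothetical.

```python
def run_rules(points, centre, sigma, side_len=8, trend_len=6):
    """Return the name of every rule that fired (window lengths are assumed)."""

    def windows(seq, size):
        return (seq[i:i + size] for i in range(len(seq) - size + 1))

    def one_sign(window):
        return all(v > 0 for v in window) or all(v < 0 for v in window)

    z = [(p - centre) / sigma for p in points]  # distance from centre in sigma
    steps = [b - a for a, b in zip(points, points[1:])]
    fired = []
    if any(abs(v) > 3 for v in z):
        fired.append("point beyond 3 sigma")
    if any(one_sign(w) for w in windows(z, side_len)):
        fired.append(f"{side_len} points on one side of centre")
    # A trend of n points is n - 1 consecutive steps in the same direction.
    if any(one_sign(w) for w in windows(steps, trend_len - 1)):
        fired.append(f"{trend_len}-point trend")
    if any(sum(v > 2 for v in w) >= 2 or sum(v < -2 for v in w) >= 2
           for w in windows(z, 3)):
        fired.append("2 of 3 beyond 2 sigma")
    return fired


# Hypothetical run: every point is inside the limits, yet two rules fire.
run = [10.02, 10.05, 10.09, 10.12, 10.16, 10.21, 10.25, 10.30]
print(run_rules(run, centre=10.0, sigma=0.2))
# ['8 points on one side of centre', '6-point trend']
```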

**Print the chart's numbers, every time.** Centreline, UCL, LCL, the basis
(individuals or X-bar, n points, which runs), and the run rule with its result
are five required rows in the figures block. They are printed even when nothing
drifted: "UCL 0.00207, no point beyond, no run rule fired" is the evidence that
the check ran. A response that says "drift was checked" and shows no limit has
not shown its work.
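
A small sketch of emitting the five rows unconditionally. Only the UCL of
0.00207 comes from the example quoted here; the other values, the run IDs, the
row layout and the function name are hypothetical.

```python
def spc_figure_rows(centre, ucl, lcl, chart, n_points, runs, rules, fired):
    """Build the five required rows; an empty `fired` list still yields five."""
    result = "; ".join(fired) if fired else "no run rule fired"
    return [
        ("Centreline", f"{centre:.5f}"),
        ("UCL", f"{ucl:.5f}"),
        ("LCL", f"{lcl:.5f}"),
        ("Basis", f"{chart}, n={n_points}, runs {', '.join(runs)}"),
        ("Run rule", f"{rules}: {result}"),
    ]


# Hypothetical values apart from the UCL.
rows = spc_figure_rows(0.00150, 0.00207, 0.00093, "individuals", 60,
                       ["R1", "R2", "R3"], "side, trend, 2 sigma", fired=[])
for label, value in rows:
    print(f"{label}: {value}")
```

There is no branch that omits a row, so a clean chart prints the same evidence
as a drifting one.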

**Control limits are not specification limits.** Confusing the two is the most
common error in this area, and it goes both ways: a process can be inside spec
and out of control, or in control and producing scrap. Report against both and
label which is which.
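
A minimal sketch of reporting against both sets of limits, with hypothetical
names and numbers. It counts only points beyond each limit; run-rule results
would be reported alongside it.

```python
def against_both(points, lcl, ucl, lsl, usl):
    """Count breaches of control limits and of spec limits, labelled apart."""
    return {
        "beyond control limits": sum(p < lcl or p > ucl for p in points),
        "outside specification": sum(p < lsl or p > usl for p in points),
    }


# Hypothetical: inside spec, out of control.
print(against_both([10.1, 10.7, 10.0], lcl=9.4, ucl=10.6, lsl=9.0, usl=11.0))
# {'beyond control limits': 1, 'outside specification': 0}

# Hypothetical: within control limits, producing scrap.
print(against_both([9.6, 10.4, 10.0], lcl=9.4, ucl=10.6, lsl=9.8, usl=10.2))
# {'beyond control limits': 0, 'outside specification': 2}
```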

This check needs measured values. Where the NCR carries `is_subjective: true` or
has no measurements, **skip this check and say why** rather than substituting a
qualitative impression for it.
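
A sketch of that gate, assuming the NCR is available as a dict. The
`is_subjective` field is from this page and the `measurements` field is from the
NCR contract; the function name is hypothetical.

```python
def spc_skip_reason(ncr):
    """Return the reason SPC is skipped, or None when it can run."""
    if ncr.get("is_subjective"):
        return "SPC skipped: the NCR is flagged is_subjective"
    if not ncr.get("measurements"):  # missing or empty
        return "SPC skipped: the NCR carries no measurements"
    return None


print(spc_skip_reason({"is_subjective": False, "measurements": []}))
# SPC skipped: the NCR carries no measurements
```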

---

## 2. Clustering

Do the failures group by something? Compute the comparison; do not eyeball a
table.

| Group by | What it would point at |
|---|---|
| Material lot | The supplier. This is the signal that routes into Chain 5 |
| Shift | Training, staffing, a handover, or an environmental swing overnight |
| Operator | Training or a work-instruction gap. Handle with care; see the operator note below |
| Machine or cell | Equipment condition, tooling, or a setup |
| Position relative to a tool change | Tool wear, which usually also shows as a trend rather than a cluster |

**State the base rate alongside the cluster.** Eleven of fourteen failures on
night shift means nothing if night shift ran eighty percent of the parts. An
ignored base rate is the single most common way a clustering claim turns out to
be nothing, and computing it takes one extra division.
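
A minimal sketch using the night-shift figures. The 800/200 part counts are a
hypothetical way to reach the eighty percent share, and the function name is
hypothetical too; the same comparison applies to any grouping in the table.

```python
def cluster_vs_base_rate(failures, parts_run):
    """For each group, put its share of failures next to its share of parts."""
    total_failures = sum(failures.values())
    total_parts = sum(parts_run.values())
    return {
        group: {
            "failure_share": failures.get(group, 0) / total_failures,
            "base_rate": parts / total_parts,
        }
        for group, parts in parts_run.items()
    }


table = cluster_vs_base_rate(
    failures={"night": 11, "day": 3},
    parts_run={"night": 800, "day": 200},  # hypothetical part counts
)
for group, row in table.items():
    print(f"{group}: {row['failure_share']:.1%} of failures, "
          f"{row['base_rate']:.1%} of parts")
# night: 78.6% of failures, 80.0% of parts
# day: 21.4% of failures, 20.0% of parts
```

Night shift's share of the failures is slightly below its share of the parts,
so there is no cluster to report.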

**Report small numbers as small numbers.** Three failures split two-to-one
across shifts is not a pattern, and saying so plainly is more useful than
dressing it up.
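
One way to put a number on "not a pattern" is an exact binomial tail, a
technique chosen here for illustration rather than prescribed by this page. The
sketch assumes independent failures and, for the example, two shifts that ran
equal volume; the function name is hypothetical.

```python
from math import comb


def chance_of_at_least(k, n, base_rate):
    """P(k or more of n failures land in a group) if only volume decides."""
    return sum(
        comb(n, i) * base_rate**i * (1 - base_rate) ** (n - i)
        for i in range(k, n + 1)
    )


# Assumed even split of parts between the two shifts.
print(chance_of_at_least(2, 3, 0.5))  # 0.5
```

A named shift collects at least two of three failures half the time by chance
alone, and with only two shifts one of them always does.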

**On operator clustering specifically:** name the pattern, not the person's
competence. "The operator misread the print" is a symptom. "Two revisions of the
print were in circulation and the shop copy was not controlled" is a root cause,
and it is the same evidence read properly. An investigation that terminates on a
named individual has almost always stopped one question early.

---

## 3. Correlation with a maintenance event

Was the machine serviced, adjusted or repaired shortly before the failures
began? A repair is a change, and a change is a candidate cause, not least
because the repair may have been done wrong.

This check depends on aligned timestamps, so it runs only once the alignment in
`time-alignment.md` verifies. Where alignment fails, this check does not run
and the output says so.
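
A minimal sketch of the check and its gate. The 48-hour reading of "shortly
before" is an assumption, `aligned` stands in for the result of the alignment
verification, and the function name, events and dates are hypothetical.

```python
from datetime import datetime, timedelta


def maintenance_before_onset(events, first_failure, aligned,
                             window=timedelta(hours=48)):  # assumed window
    """Return events inside the window, or None when the check cannot run."""
    if not aligned:
        return None  # distinct from [], which means "ran and found nothing"
    return [
        name for name, when in events
        if timedelta(0) <= first_failure - when <= window
    ]


events = [  # hypothetical maintenance log
    ("coolant changed", datetime(2024, 2, 20, 9, 0)),
    ("spindle bearing replaced", datetime(2024, 3, 4, 22, 0)),
]
onset = datetime(2024, 3, 5, 6, 30)
print(maintenance_before_onset(events, onset, aligned=True))
# ['spindle bearing replaced']
print(maintenance_before_onset(events, onset, aligned=False))
# None
```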

---

## 4. Recurrence

The NCR already carries a recurrence finding from its history search at
creation. Read it forward rather than re-deriving it, and weight it heavily.

`recurrence_prior_capa_failed` is the highest-signal input available here. It
says a previous investigation reached a conclusion, somebody implemented a fix,
and the problem came back anyway. Either the earlier root cause was wrong, or
the corrective action never really happened. Both are worth stating,
and the earlier 8D is worth reading before proposing a new one.

Where recurrence is `no_searchable_history`, that is **not** a first occurrence
and must never be written as one.
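
A sketch of reading the finding forward from the NCR's `recurrence` enum
field. The two values are from this page; the wording and the function name are
hypothetical, and any other value is passed through unchanged.

```python
def recurrence_statement(finding):
    """Turn the NCR's recurrence finding into report text (wording assumed)."""
    if finding == "recurrence_prior_capa_failed":
        return ("Recurred after a prior CAPA: the earlier root cause was wrong "
                "or the corrective action never happened. Read the earlier 8D.")
    if finding == "no_searchable_history":
        # Never write this value as a first occurrence.
        return "History could not be searched; not a first occurrence."
    return f"Recurrence finding carried from the NCR: {finding}"


print(recurrence_statement("no_searchable_history"))
# History could not be searched; not a first occurrence.
```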

---

## Reporting what did not trigger

A check that ran and found nothing is evidence, and it belongs in the appendix.

"Failures did not cluster by shift or by operator" is what makes the lot
clustering meaningful. Report the checks that came back clean alongside the ones
that did not, and report separately any check that **could not run**. Triggered,
clean and could-not-run are three different states, and collapsing them
misleads.
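
A minimal sketch of keeping the three states apart. The enum, the function name
and the sample results are all hypothetical.

```python
from enum import Enum


class Outcome(Enum):
    TRIGGERED = "triggered"
    CLEAN = "ran, found nothing"
    NOT_RUN = "could not run"


def appendix(results):
    """Group (check, outcome, detail) tuples into one section per state."""
    sections = {outcome: [] for outcome in Outcome}  # empty states still appear
    for check, outcome, detail in results:
        sections[outcome].append(f"{check}: {detail}")
    return sections


report = appendix([  # hypothetical results
    ("lot clustering", Outcome.TRIGGERED, "failures group by material lot"),
    ("shift clustering", Outcome.CLEAN, "failure share matches base rate"),
    ("maintenance", Outcome.NOT_RUN, "time alignment failed"),
])
for outcome, lines in report.items():
    print(f"{outcome.value}: {lines}")
```

A boolean "found / not found" field cannot hold this distinction, because it
files a check that never ran under the same value as a clean one.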
