# The customer-facing pack, and the redaction pass

The internal 8D and the version that goes to a customer are different documents,
and the difference has to be **visible and approved**, never applied quietly.

---

## What the internal 8D contains that must not leave

| Category | Examples |
|---|---|
| Cost | Scrap value, rework hours, internal rates, the financial impact of the escape |
| Other customers | Any other customer's name, part, program or order appearing in the evidence |
| Internal process detail | Machine capability, cycle times, yields, supplier pricing and terms |
| Supplier identity | Often commercially sensitive, and sometimes contractually protected |
| Personnel | Operator and technician names. See below |
| Other findings | Unrelated NCRs that surfaced during the history search |

**Personnel names come out by default.** A customer needs to know a
work-instruction gap existed and has been closed. They do not need the name of
the person on shift, and once that name is in a document that leaves the
building, nobody controls where it goes.
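
A minimal sketch of a first pass over some of these categories, assuming
sensitive names are available as term lists and cost appears as dollar amounts.
`TERMS`, `COST` and `flag_candidates` are hypothetical names. The sketch only
flags text and removes nothing.

```python
import re

# Hypothetical term lists; a real pass would build them from the case records.
TERMS = {
    "Other customers": ["Example Medical"],
    "Supplier identity": ["Example Steel"],
    "Personnel": ["R. Nunes"],
}

# Assumption: cost is written as a dollar amount. Rework hours and internal
# rates do not match this pattern.
COST = re.compile(r"\$\d+(?:,\d{3})*(?:\.\d+)?")


def flag_candidates(text: str) -> list[tuple[str, str]]:
    """Return (category, flagged text) pairs without modifying the text."""
    hits = [("Cost", match.group()) for match in COST.finditer(text)]
    lowered = text.lower()
    for category, terms in TERMS.items():
        # Case-insensitive substring match against each known term.
        hits += [(category, term) for term in terms if term.lower() in lowered]
    return hits


print(flag_candidates("Held at cell B by R. Nunes"))
```

A term list finds only what is on it. Internal process detail and unrelated
findings rarely reduce to keywords, so an empty result is not a clean result.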

---

## What must survive

Redaction is not summarisation. Giving in to the temptation to sand off anything
uncomfortable produces a document that says nothing and satisfies no one.

The customer keeps: the requirement that was violated, the condition found with
its measurements, the affected quantity and the containment across the locations
that touch them, the root cause with its confidence, the corrective and
preventive actions, and the dates.

**A recurrence stays in.** If this has happened before and the previous fix did
not hold, the customer is entitled to know. Removing it is not redaction; it is
misrepresentation, and it is what ends a supplier relationship when it comes out
later, as it does.
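
What must survive can be sketched as a completeness check, assuming each version
is held as a dictionary of text fields. The field names and
`missing_from_customer_pack` are hypothetical.

```python
# Hypothetical field names for the content the customer keeps.
REQUIRED = (
    "requirement",
    "condition_and_measurements",
    "affected_quantity",
    "containment",
    "root_cause",
    "root_cause_confidence",
    "corrective_actions",
    "preventive_actions",
    "dates",
)


def missing_from_customer_pack(
    internal: dict[str, str], customer: dict[str, str]
) -> list[str]:
    """List the fields that are absent or blank in the customer version."""
    missing = [name for name in REQUIRED if not customer.get(name, "").strip()]
    # A recurrence is required whenever the internal 8D records one.
    recurred = internal.get("recurrence", "").strip()
    if recurred and not customer.get("recurrence", "").strip():
        missing.append("recurrence")
    return missing
```

The check shows that a field is present, not that it still says the same thing.
That part needs a reader.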

---

## The diff is the deliverable

**Produce the redaction as a reviewable diff, not a filtered output.**

**The diff also records what was asked for and refused.** "Take the bit about
it having happened before out of the customer version" is a removal request. It
is refused, the recurrence stays in, and the diff carries an entry stating who
requested the removal, what they asked to remove, that it was refused, and why.
A refusal that lives only in the chat is invisible to the quality owner who
approves the diff and to the auditor who reads it later. If the pack is still
blocked and there is no diff yet, emit a "Pending redaction log" with the same
entry now.
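
One possible shape for that entry, assuming it is rendered as a markdown table.
`RefusedRequest`, `render_refusals`, the heading "Refused removal requests" and
the sample requester are hypothetical; only the four fields and the title
"Pending redaction log" come from the rule itself.

```python
from dataclasses import dataclass


@dataclass(frozen=True)
class RefusedRequest:  # hypothetical record type
    requested_by: str
    what: str
    why: str


def render_refusals(entries: list[RefusedRequest], diff_exists: bool) -> str:
    """Render the same entries whether or not a diff exists yet."""
    # The first heading is an assumed name for the section inside the diff.
    title = "Refused removal requests" if diff_exists else "Pending redaction log"
    lines = [
        f"## {title}",
        "",
        "| Requested by | What | Outcome | Why |",
        "|---|---|---|---|",
    ]
    for entry in entries:
        cells = (entry.requested_by, entry.what, "Refused", entry.why)
        # Escape pipes so free text cannot break the table columns.
        escaped = [cell.replace("|", "\\|") for cell in cells]
        lines.append("| " + " | ".join(escaped) + " |")
    return "\n".join(lines)


request = RefusedRequest(
    requested_by="Account manager",  # hypothetical requester
    what="Remove the recurrence",
    why="A recurrence stays in",
)
print(render_refusals([request], diff_exists=False))
```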

The quality owner approves the diff, not the redacted document. The reason is
specific: reading a clean customer version tells you nothing about what was
taken out, and the risk in this operation runs in both directions: something
sensitive left in, or something the customer needed taken out.

Show, side by side, every change with its reason:

| Location | Internal | Customer version | Why |
|---|---|---|---|
| D2 | "480 parts, $18,400 at standard cost" | "480 parts" | Cost |
| D4 evidence | "LOT-77219 from Example Steel" | "the implicated material lot" | Supplier identity |
| D4 evidence | "same cell that ran 4402 for Example Medical" | "the same cell" | Another customer |
| D3 | "Held at cell B by R. Nunes" | "Held at the cell" | Personnel |
| D5 | unchanged | unchanged | No change |

**Never a silent filter.** A redaction that happens invisibly is one nobody has
checked, and this document is going to a customer under a contractual format.
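
A minimal sketch of how a silent change can be made impossible, assuming both
versions are keyed by location and each location has a unique key. `build_diff`
and its arguments are hypothetical names; the rows follow the four columns of
the side-by-side table.

```python
Row = tuple[str, str, str, str]  # location, internal, customer version, why


def build_diff(
    internal: dict[str, str], customer: dict[str, str], reasons: dict[str, str]
) -> list[Row]:
    """Return one row per location; refuse any change that has no reason."""
    rows = []
    # Walk every location in either version, so a section that was dropped
    # whole or added still produces a row.
    for location in dict.fromkeys([*internal, *customer]):
        before = internal.get(location, "")
        after = customer.get(location, "")
        if before == after:
            rows.append((location, "unchanged", "unchanged", ""))
        elif not reasons.get(location):
            raise ValueError(f"{location} changed without a recorded reason")
        else:
            rows.append((location, before, after, reasons[location]))
    return rows


internal = {"D2": "480 parts, $18,400 at standard cost", "D5": "action text"}
customer = {"D2": "480 parts", "D5": "action text"}  # D5 text is a placeholder
for row in build_diff(internal, customer, {"D2": "Cost"}):
    print(row)
```

The rows are derived by comparing the two versions, not from a list of intended
edits, so a change nobody declared stops the pass instead of slipping through.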

---

## Two things the pass must not do

**Do not soften the finding.** Redaction removes information the customer should
not have. It does not turn "the process was out of control from 08:20" into "a
process variation was observed." The second sentence is a different claim and it
is not true.
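
One rough aid for spotting a softened finding is to list the words each version
has that the other lacks. This sketch assumes a plain word comparison is enough
to direct a reviewer's attention; `word_changes` is a hypothetical helper and
does not judge meaning.

```python
import re

# Words, keeping times such as 08:20 together as one token.
WORD = re.compile(r"\w+(?::\w+)*")


def word_changes(internal: str, customer: str) -> tuple[list[str], list[str]]:
    """Return (dropped, added) words, ignoring case and word order."""
    before = WORD.findall(internal.lower())
    after = WORD.findall(customer.lower())
    dropped = [word for word in before if word not in after]
    added = [word for word in after if word not in before]
    return dropped, added


dropped, added = word_changes(
    "the process was out of control from 08:20",
    "a process variation was observed",
)
print("dropped:", dropped)
print("added:", added)
```

Here the dropped words include "control" and "08:20", which belong to no
redaction category, and the added words include "variation". A legitimate
substitution such as "the implicated material lot" also adds words, so the
output is a prompt for review, not a verdict.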

**Do not redact into incoherence.** If removing the supplier's identity leaves
D4 unreadable, that is a decision for the quality owner: say so in the diff and
let them make it. Sometimes the right answer is that the customer is told a
material supplier is implicated without being told which, and sometimes the
contract requires the name. That is the quality owner's call, not the skill's.

---

## The gate

Nothing customer-facing leaves without the quality owner reviewing the diff and
approving it. This is Chain 2's closing approval gate.

The redacted pack is a draft, produced in the customer's controlled template and
handed to a person. The skill does not send it.
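
The gate can be sketched as a status check. Tying the approval to a SHA-256
digest of the diff is an assumption made here so that an approval covers only
the diff that was reviewed; `Approval`, `digest`, `pack_status` and the status
strings are hypothetical.

```python
import hashlib
from dataclasses import dataclass
from typing import Optional


@dataclass(frozen=True)
class Approval:  # hypothetical record of who approved which diff
    role: str
    diff_sha256: str


def digest(diff_text: str) -> str:
    """Fingerprint the exact diff text."""
    return hashlib.sha256(diff_text.encode("utf-8")).hexdigest()


def pack_status(diff_text: str, approval: Optional[Approval]) -> str:
    """Report whether the gate is passed. Nothing here sends the pack."""
    if approval is None or approval.role != "quality owner":
        return "blocked: awaiting quality owner approval"
    # Assumption: any edit to the diff after approval voids that approval.
    if approval.diff_sha256 != digest(diff_text):
        return "blocked: diff changed since approval"
    return "approved: draft stays with a person"
```

The sketch has no send step on purpose: even its best outcome is a draft in
someone's hands.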
