# Time alignment — the highest-risk failure mode in the skill

Getting the timeline right is most of the work in a root cause investigation,
and getting it wrong produces a **spurious correlation stated confidently**,
which is worse than producing nothing.

This is the highest-risk correctness issue in the whole plugin, alongside
shift boundaries. Treat it that way.

---

## Why it goes wrong

Four systems recording the same event will disagree about when it happened:

| Source | How it usually records time |
|---|---|
| The historian | Often UTC, often zone-naive, sampled at high frequency |
| The MES | Usually local plant time, attributed to a shift rather than a clock |
| The ERP | Local, but posted at transaction time rather than event time |
| The maintenance system | Whenever the technician got round to entering it, which may be hours later or the next morning |

None of them is wrong. They are answering different questions. But when they
are laid on one timeline without reconciliation, a bearing that failed at 14:10
can appear next to a tolerance excursion at 18:10 (for example, when one source
logs UTC and the other logs local time four hours behind it), and the four-hour
gap disappears into a confident sentence about causation.
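
A minimal sketch of how that gap can vanish, assuming a hypothetical plant in
`America/New_York` (UTC-4 in July), a historian exporting naive UTC, and an MES
exporting naive local time. The date and zone are illustrative only.

```python
from datetime import datetime, timezone
from zoneinfo import ZoneInfo

# Assumption: hypothetical plant zone, four hours behind UTC in July.
PLANT_TZ = ZoneInfo("America/New_York")

# Both exports are zone-naive, and both happen to read 18:10.
historian_raw = datetime(2025, 7, 15, 18, 10)  # bearing failure, logged in UTC
mes_raw = datetime(2025, 7, 15, 18, 10)  # excursion, logged in local time

# Compared as exported, the two events look simultaneous.
naive_gap = mes_raw - historian_raw

# Attach the zone each source actually used, then compare again.
bearing_failure = historian_raw.replace(tzinfo=timezone.utc)
excursion = mes_raw.replace(tzinfo=PLANT_TZ)
true_gap = excursion - bearing_failure

print(naive_gap)  # 0:00:00
print(true_gap)  # 4:00:00
print(bearing_failure.astimezone(PLANT_TZ).strftime("%H:%M"))  # 14:10
```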

**A one-hour daylight-saving offset is the classic version of this**, and it is
invisible for exactly half the year.
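
A rough illustration, assuming a hypothetical plant in `America/New_York` and
an export that was configured with a fixed UTC-5 offset instead of a named
zone. `offset_error` is a made-up helper name.

```python
from datetime import datetime, timedelta, timezone
from zoneinfo import ZoneInfo

# Assumptions: hypothetical plant zone and hypothetical fixed-offset config.
PLANT_TZ = ZoneInfo("America/New_York")
FIXED_OFFSET = timezone(timedelta(hours=-5))


def offset_error(naive_local: datetime) -> timedelta:
    """How far the fixed-offset reading lands from the true instant."""
    correct = naive_local.replace(tzinfo=PLANT_TZ).astimezone(timezone.utc)
    assumed = naive_local.replace(tzinfo=FIXED_OFFSET).astimezone(timezone.utc)
    return assumed - correct


print(offset_error(datetime(2025, 1, 15, 14, 10)))  # 0:00:00
print(offset_error(datetime(2025, 7, 15, 14, 10)))  # 1:00:00
```

A spot check run in January passes, and the same export is an hour off in July.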

---

## What `onboarding` already established

Read these from the `## Plant context` block rather than asking again:

- **Per-source timezone**, and whether that source's timestamps are zone-aware
  or naive
- **The production-day boundary** and the cross-midnight attribution rule
- **The observed clock skew** from the offset self-check — `onboarding`
  cross-correlates a single event recorded in two systems and reports the
  measured difference

That last one matters most. A declared configuration is what somebody
believes; the self-check result is what the clocks actually did.
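
A minimal sketch of what such a measurement amounts to. It uses a plain
timestamp difference on one shared event, which may be simpler than what
`onboarding` actually does; `measured_skew` and the timestamps are
hypothetical.

```python
from datetime import datetime, timedelta, timezone


def measured_skew(reference: datetime, other: datetime) -> timedelta:
    """Hypothetical helper: how far `other` runs ahead of `reference`."""
    if reference.utcoffset() is None or other.utcoffset() is None:
        raise ValueError("resolve each source's timezone before measuring skew")
    # Compare in UTC so a daylight-saving change cannot distort the result.
    return other.astimezone(timezone.utc) - reference.astimezone(timezone.utc)


# Assumption: one production stop, as each system recorded it.
mes_stop = datetime(2025, 6, 2, 12, 0, tzinfo=timezone.utc)
historian_stop = datetime(2025, 6, 2, 12, 47, tzinfo=timezone.utc)

declared = timedelta(0)  # the configuration says the clocks agree
observed = measured_skew(mes_stop, historian_stop)
print(declared, observed)  # 0:00:00 0:47:00
```

The sign matters: a positive value here means the historian runs ahead of the
MES, so the skew would be subtracted from historian timestamps.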

---

## Verify, then correlate

**Verify alignment before running any pattern check**, and report the result as
part of the evidence appendix rather than as an assumption:

1. Convert every source onto one zone-aware timeline. Name the zone in the
   output.
2. Apply the known per-source offset from the self-check.
3. Find at least one event visible in two sources and confirm they now agree.
   A production stop appearing in both the MES export and the historian is the
   usual anchor.
4. State the residual uncertainty. "Aligned to within about two minutes" is a
   useful statement. "Aligned" on its own is not.
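
The four steps can be sketched as follows, assuming UTC as the shared timeline
and the MES as the reference clock. `Source`, `to_timeline`, `verify`, the
plant zone, the timestamps, and the five-minute tolerance are all hypothetical.

```python
from dataclasses import dataclass
from datetime import datetime, timedelta, timezone, tzinfo
from zoneinfo import ZoneInfo


@dataclass(frozen=True)
class Source:
    """Hypothetical shape for what the plant context records per source."""
    name: str
    zone: tzinfo  # zone to assume when a timestamp is naive
    skew: timedelta  # how far this clock runs ahead of the reference


def to_timeline(ts: datetime, source: Source) -> datetime:
    # Step 1: make the timestamp zone-aware and convert it to UTC.
    if ts.utcoffset() is None:
        ts = ts.replace(tzinfo=source.zone)
    # Step 2: remove the known per-source offset.
    return ts.astimezone(timezone.utc) - source.skew


def verify(anchors, a: Source, b: Source, tolerance: timedelta):
    """Return (verified, residual) for pairs of timestamps of shared events."""
    if not anchors:
        return False, None  # no shared event means alignment is unverified
    # Step 3: the worst disagreement across anchor events is the residual.
    residual = max(
        abs(to_timeline(ts_a, a) - to_timeline(ts_b, b)) for ts_a, ts_b in anchors
    )
    return residual <= tolerance, residual


# Assumptions: illustrative zone, skew, anchor event, and tolerance.
mes = Source("MES", ZoneInfo("America/New_York"), timedelta(0))
historian = Source("historian", timezone.utc, timedelta(minutes=47))
anchors = [(datetime(2025, 7, 15, 9, 0), datetime(2025, 7, 15, 13, 49))]

verified, residual = verify(anchors, mes, historian, timedelta(minutes=5))
if verified:
    # Step 4: name the zone and state the residual uncertainty.
    minutes = residual.total_seconds() / 60
    print(f"Aligned on UTC to within about {minutes:.0f} minutes")
```

Taking the worst disagreement rather than the average keeps the stated
uncertainty conservative when several anchor events are available.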

---

## Misalignment blocks correlation

**When alignment cannot be verified, refuse to correlate.** Do not fall back to
approximate matching, and do not offer the correlation anyway with a hedge
attached.

Report what is known, which is often still a great deal:

> *"I can't correlate the spindle-load trace to the inspection results. The
> historian export carries naive timestamps and this plant's context block
> records a 47-minute skew between the historian and the MES that has not been
> re-checked since the export path changed in July. A 47-minute error is larger
> than the window I'd be reasoning inside, so any correlation I drew would be
> unsafe.*
>
> *What I can still tell you: the lot clustering holds regardless of timing —
> all 14 failures trace to LOT-77219 and none to LOT-77188. That analysis does
> not depend on the clocks."*

That answer is more useful than a correlation, because it says which conclusions
survive and which do not.
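
One way to express that split is sketched here: findings that do not depend on
the clocks always run, and time correlation sits behind a gate. `investigate`,
its fields, and the 30-minute window are hypothetical; the lot number and count
come from the example answer.

```python
from collections import Counter
from datetime import timedelta
from typing import Optional


def investigate(failure_lots, residual: Optional[timedelta], window: timedelta):
    """Hypothetical helper. `residual` is None when alignment is unverified."""
    # Counting failures per lot uses no timestamps, so it always runs.
    findings = {"lot_clustering": dict(Counter(failure_lots))}

    if residual is None:
        findings["time_correlation"] = "refused: alignment not verified"
    elif residual >= window:
        findings["time_correlation"] = "refused: clock error exceeds the window"
    else:
        findings["time_correlation"] = "permitted"
    return findings


# Assumption: a 30-minute reasoning window, chosen for illustration.
report = investigate(
    ["LOT-77219"] * 14, timedelta(minutes=47), timedelta(minutes=30)
)
print(report["lot_clustering"])  # {'LOT-77219': 14}
print(report["time_correlation"])  # refused: clock error exceeds the window
```

A residual just under the window would pass this gate while leaving little
margin, so a real check would likely demand a much smaller residual.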

---

## Shift boundaries are part of this

A cross-midnight shift belongs to one production day, and which one is a
per-plant rule captured during `onboarding`.

Get it wrong and clustering by shift is silently distorted: night-shift events
land on the wrong day, and the pattern check reports a difference between shifts
that is really a difference in bookkeeping. **State the boundary rule in the
evidence appendix**, so the quality manager can check it against what they know.
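
A minimal sketch of how much the rule changes, assuming a hypothetical 22:00 to
06:00 night shift and two possible rules: attribute the shift to the date it
starts or to the date it ends. The rule names and `production_day` are made up;
the real values come from the plant context block.

```python
from datetime import date, datetime, time, timedelta

# Assumption: hypothetical night shift, in local plant wall-clock time.
NIGHT_START = time(22, 0)
NIGHT_END = time(6, 0)


def production_day(local_ts: datetime, rule: str) -> date:
    """Hypothetical helper. `local_ts` must already be in local plant time."""
    day, clock = local_ts.date(), local_ts.time()
    if rule == "start":
        # Early-morning events belong to the date the night shift began.
        return day - timedelta(days=1) if clock < NIGHT_END else day
    if rule == "end":
        # Late-evening events belong to the date the night shift finishes.
        return day + timedelta(days=1) if clock >= NIGHT_START else day
    raise ValueError(f"unknown attribution rule: {rule}")


# Two events from the same night shift, either side of midnight.
events = [datetime(2025, 3, 3, 23, 30), datetime(2025, 3, 4, 2, 15)]

for rule in ("start", "end"):
    print(rule, [production_day(ts, rule).isoformat() for ts in events])
# start ['2025-03-03', '2025-03-03']
# end ['2025-03-04', '2025-03-04']
```

Either rule keeps the shift together, but on different days. Grouping by
calendar date alone would split it in two.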

---

## An observed skew is itself a finding

If the alignment check turns up a drift nobody knew about, that is worth
reporting to their IT independently of this investigation. A historian running
several minutes off has been quietly corrupting every correlation anyone has
drawn from it, including the ones drawn by hand in spreadsheets.
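
A small sketch of turning that into something reportable, assuming the earlier
self-check result and its date are available. `skew_finding`, the two-minute
threshold, and the sample values are hypothetical.

```python
from datetime import date, timedelta
from typing import Optional


def skew_finding(
    recorded: timedelta,
    recorded_on: date,
    observed: timedelta,
    observed_on: date,
    threshold: timedelta = timedelta(minutes=2),  # assumption, not a standard
) -> Optional[str]:
    """Hypothetical helper: describe a skew change larger than the threshold."""
    change = observed - recorded
    if abs(change) <= threshold:
        return None
    days = (observed_on - recorded_on).days
    return f"Skew moved by {change.total_seconds():+.0f} s over {days} days"


# Assumption: illustrative measurements one month apart.
finding = skew_finding(
    timedelta(seconds=30), date(2025, 6, 1),
    timedelta(seconds=330), date(2025, 7, 1),
)
print(finding)  # Skew moved by +300 s over 30 days
```

Two measurements cannot distinguish gradual drift from a one-off step such as a
changed export path, so the sketch reports the change and does not infer a rate.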
