---
name: supplier-escape-to-alternate-source
description: "Runs the cross-area chain from a nonconformance traced to purchased material through to an alternate-source RFQ: writes the NCR and its containment, establishes root cause against the supplier rather than the process, records the corrective action, then builds the sourcing package with a response format that makes the returned bids comparable. Use when someone says \"run the supplier escape chain,\" \"a supplier caused this, find us an alternate,\" \"supplier escape to alternate source,\" or asks to source around a supplier who caused a defect."
compatibility: "Requires none. Chains ncr-writeup, root-cause-capa and supplier-quote-request. Reads Microsoft 365 and the ERP (Oracle NetSuite or Infor M3) where connected; runs on pasted findings, uploaded drawings and file exports with no connector. A supplier-caused determination needs a human owner before it acts, and nothing reaches a supplier without release."
---

# Supplier-Caused Escape to Alternate Source

Chain 5. `ncr-writeup` → `root-cause-capa` → `supplier-quote-request`.

**The plugin's cross-area proof point.** Today a quality finding almost never
starts a sourcing action automatically, because quality and purchasing live in
different systems and different departments. That handoff is the whole point of
this chain.

If a part has exactly one qualified supplier and that supplier has a quality
problem, production stops. Sourcing an alternate is insurance, and the value is
in starting early: qualifying an alternate takes weeks to months, and nothing
in this chain shortens that.

**Quick start**

```
→ A nonconformance traced to purchased material starts it
→ Root cause established against the SUPPLIER, not the process
→ Gate 1: a supplier-caused determination is a commercial claim. It needs an owner
→ Corrective action recorded
→ Build the alternate-source RFQ. Response format forces comparable bids
→ Gate 2: nothing outbound without release
→ THREE timestamps, not two. The middle one cannot be reconstructed later
```

---

## Inputs

| Input | Source | Form |
|---|---|---|
| The nonconformance | Inspector notes, an inspection export, a customer complaint | Conversation, M365, pasted |
| Drawing and specification | M365 document library | PDF |
| Everything else | Whatever the three member skills read | See each skill |

---

## The four steps

**1. A nonconformance traced to purchased material starts it.** `ncr-writeup`
writes the NCR against the requirement it violates, scopes the suspect
quantity, and places every part across the five containment locations. Where
containment finds parts at or past a customer, the escape notification is
drafted automatically against its contractual clock.

**2. Root cause is established against the supplier rather than the process**,
through `root-cause-capa`. Lot clustering is the signal that points here: do
the failures group by material lot rather than by shift, operator or machine?

**Gate 1** — a supplier-caused determination is a commercially significant
claim. It says a named vendor caused a defect and it starts a search for an
alternate source. It needs a human owner.

**3. Corrective action is recorded** as the 8D, with D7 (prevent recurrence)
addressing the system-level change.

**4. Build the RFQ package for an alternate source** through
`supplier-quote-request`: the drawing and specification at the verified current
revision, the demand picture, the quality clauses, the commercial terms, and a
**response schedule that forces comparable bids**.

**Gate 2** — nothing goes outbound until a person releases it.
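
The lot-clustering question in step 2 can be sketched as a rough screen:
compute the failure rate per group for each factor, then see which factor
separates the groups most. This is a minimal sketch, not the method
`root-cause-capa` uses. The record keys, function names, sample rows and the
max-minus-min spread measure are all assumptions, and the spread is not a
statistical test.

```python
from collections import defaultdict

# Assumption: hypothetical record keys, not a real inspection export schema.
FACTORS = ("material_lot", "shift", "operator", "machine")


def failure_rate_spread(records, factor):
    """Highest group failure rate minus the lowest, grouped by one factor."""
    totals = defaultdict(int)
    failures = defaultdict(int)
    for record in records:
        totals[record[factor]] += 1
        failures[record[factor]] += int(record["failed"])
    rates = [failures[group] / totals[group] for group in totals]
    return max(rates) - min(rates)


def rank_factors(records):
    """Factors ordered by spread, widest first."""
    spreads = {f: failure_rate_spread(records, f) for f in FACTORS}
    return sorted(spreads.items(), key=lambda item: item[1], reverse=True)


# Made-up rows for illustration: lot, shift, operator, machine, failed.
rows = [
    ("A", 1, "x", "M1", False),
    ("A", 2, "y", "M2", False),
    ("A", 1, "y", "M2", False),
    ("A", 2, "x", "M1", False),
    ("B", 1, "x", "M2", True),
    ("B", 2, "y", "M1", True),
    ("B", 1, "y", "M1", True),
    ("B", 2, "x", "M2", False),
]
records = [dict(zip(FACTORS + ("failed",), row)) for row in rows]
ranking = rank_factors(records)
print(ranking[0])  # ('material_lot', 0.75)
```

A wide spread on lot is evidence, not a determination. If one lot ran on only
one machine, the two factors score the same and a screen like this cannot
separate them.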

**The chain ends at release; the sourcing event does not.** After release,
`supplier-quote-request` carries the event on: one email draft per supplier
for the buyer to send, response tracking and follow-up chases, the returned
bids read into one shape and compared, and a recommendation. The buyer decides,
and the skill records who decided and when. None of that is a third gate of
this chain.
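
Reading bids into one shape could look like the sketch below, which compares
one quantity break. It is illustrative only: the `compare_bids` helper and the
sample figures are made up. The field names come from
`../../shared/contracts/supplier-bid.md`.

```python
from decimal import Decimal

# Fields from the supplier bid record: per bid, and per quantity break.
REQUIRED = ("currency", "tooling_price")
REQUIRED_PER_BREAK = ("unit_price", "lead_time_first_article", "lead_time_production")


def compare_bids(bids, quantity, currency):
    """Split bids into comparable rows (cheapest first) and bids left unranked."""
    comparable, unranked = [], {}
    for supplier, bid in bids.items():
        brk = next(b for b in bid["breaks"] if b["quantity"] == quantity)
        missing = [field for field in REQUIRED if bid.get(field) is None]
        missing += [field for field in REQUIRED_PER_BREAK if brk.get(field) is None]
        if missing:
            unranked[supplier] = "missing: " + ", ".join(missing)
        elif bid["currency"] != currency:
            unranked[supplier] = "quoted in a different currency"
        else:
            # First-order total: extended price plus one-time tooling.
            extended = brk["unit_price"] * quantity
            first_order_total = extended + bid["tooling_price"]
            comparable.append((supplier, first_order_total, brk["lead_time_production"]))
    comparable.sort(key=lambda row: row[1])
    return comparable, unranked


# Made-up bids for illustration.
bids = {
    "vendor_a": {"currency": "USD", "tooling_price": Decimal("5000"),
                 "breaks": [{"quantity": 10000, "uom": "each", "unit_price": Decimal("2.00"),
                             "lead_time_first_article": "15 working days from receipt of order",
                             "lead_time_production": "30 working days from receipt of order"}]},
    "vendor_b": {"currency": "USD", "tooling_price": Decimal("0"),
                 "tooling_note": "No tooling required.",
                 "breaks": [{"quantity": 10000, "uom": "each", "unit_price": Decimal("2.30"),
                             "lead_time_first_article": "20 working days from receipt of order",
                             "lead_time_production": "45 working days from receipt of order"}]},
    "vendor_c": {"currency": "USD", "tooling_price": None,
                 "breaks": [{"quantity": 10000, "uom": "each", "unit_price": Decimal("1.90"),
                             "lead_time_first_article": "10 working days from receipt of order",
                             "lead_time_production": "20 working days from receipt of order"}]},
}
comparable, unranked = compare_bids(bids, quantity=10000, currency="USD")
```

An incomplete bid is listed with its missing fields instead of entering the
ranking, so the lowest unit price cannot win by leaving out its tooling. The
ordering informs the recommendation; it does not make the award.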

---

## Approval gates

| Gate | Where | What it protects |
|---|---|---|
| 1 | After step 2 | The supplier-caused determination has a named human owner before it acts |
| 2 | Before the step 4 package is sent | Nothing reaches a supplier unreleased |

The supplier-caused flag carries its own `approval_state`, and
`supplier-quote-request` **checks the gate** rather than assuming the flag's
existence implies approval. An unapproved flag is reported as a finding that
needs an owner; it is not acted on.
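
A minimal sketch of a Gate 1 check that fails closed. `approval_state`
comes from this page; the value `"approved"` and the `approved_by` field come
from `../../shared/contracts/supplier-caused-flag.md`, where the full shape
lives. The function name is the example's own.

```python
def check_gate_1(flag):
    """Proceed only on an explicit approval that names a human owner."""
    approved = flag.get("approval_state") == "approved"
    owner = (flag.get("approved_by") or "").strip()
    if approved and owner:
        return {"proceed": True, "finding": None}
    # A missing, unknown or ownerless state all block and become a finding.
    return {
        "proceed": False,
        "finding": "Supplier-caused determination needs an owner",
    }


# The flag exists but says nothing about approval, so it does not proceed.
print(check_gate_1({})["proceed"])  # False
```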

---

## Three timestamps, not two

The chain's headline metric is **time from escape to alternate-source RFQ
issued**, and it cannot be owned by one skill: root cause analysis sits in the
middle of that window and can take days or weeks. So it is measured in two
segments, which needs three stamps.

| Stamp | Written by | On |
|---|---|---|
| `escape_detected_at` | `ncr-writeup`, when containment first places parts at or past a customer | `ncr.md` |
| `determination_made_at` | `root-cause-capa`, when the flag is raised | `supplier-caused-flag.md` |
| `rfq_issued_at` | `supplier-quote-request`, when the package goes out | Its own sourcing record |

**The middle one is the one that gets dropped, and the only one that cannot be
reconstructed afterwards.** The chain's output says so beside the stamp, every
run: *"determination_made_at — the middle of the three; this cannot be
reconstructed afterwards."* A later reader who sees the stamp without that line
will assume it could be backfilled. Without the middle stamp, the two segments
collapse into a single number, and the second segment (the dead time this chain
actually eliminates) disappears behind an investigation that legitimately takes
weeks.

Keeping the metric segmented is what makes the improvement visible. Cutting the
handoff from two weeks to two days shows up even while the investigation still
takes a week. One blended figure would hide which half moved.
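
The arithmetic is small enough to sketch. The three stamp names and the note
come from this page; ISO 8601 strings with a UTC offset, the function name, the
segment labels and the sample dates are assumptions.

```python
from datetime import datetime

STAMPS = ("escape_detected_at", "determination_made_at", "rfq_issued_at")
MIDDLE_NOTE = (
    "determination_made_at \u2014 the middle of the three; "
    "this cannot be reconstructed afterwards."
)


def segments(stamps):
    """Return both segments in days; refuse to infer a missing stamp."""
    missing = [name for name in STAMPS if not stamps.get(name)]
    if missing:
        raise ValueError("missing stamp: " + ", ".join(missing))
    # Assumption: ISO 8601 strings that carry a UTC offset.
    escape, determination, rfq = (
        datetime.fromisoformat(stamps[name]) for name in STAMPS
    )
    if not escape <= determination <= rfq:
        raise ValueError("stamps are out of order")
    return {
        "investigation_days": (determination - escape).total_seconds() / 86400,
        "handoff_days": (rfq - determination).total_seconds() / 86400,
        "note": MIDDLE_NOTE,
    }


# Made-up dates: a one-week investigation and a two-day handoff.
result = segments({
    "escape_detected_at": "2025-03-03T09:00:00+00:00",
    "determination_made_at": "2025-03-10T09:00:00+00:00",
    "rfq_issued_at": "2025-03-12T09:00:00+00:00",
})
print(result["investigation_days"], result["handoff_days"])  # 7.0 2.0
```

Raising on a missing stamp is deliberate in this sketch: a guessed midpoint
would move days from one segment to the other with nothing to show it happened.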

---

## Output

**Every document this skill produces is printed in the reply, in full.**
Saving a copy to a file as well is fine (Word or Excel per
`../../shared/replies.md`, never `.txt`); a file *instead of* the reply is not.
The person reads the reply, and every delimited block and outbound check lives
in it, so a document that exists only on disk has been neither seen nor checked.
**A record handed to another skill is saved and summarised, never pasted as
raw YAML**; memory blocks are written where the plant's memory lives; and the
name on an approval is asked for, never taken from the account. All three rules
follow `../../shared/replies.md`.

Two pages from one run, with different audiences:

**Quality** takes the corrective action record: the NCR, the containment plan
and the 8D. **Supply Chain** takes the supplier signal and the sourcing package:
the RFQ, the missing-items list, and the candidate suppliers with any
single-source risk flagged. They are separate artifacts, not one page with two
sections. Read `../../shared/command-center.md`.

**The Quality side is the Quality Register.** The NCR and 8D steps of this chain
are `ncr-writeup` and `root-cause-capa`, and each writes its row and updates the
site's register dashboard per `../../shared/live-dashboard.md` — including the
supplier-caused flag. This chain adds no third write. The Supply Chain page
stays a page offered in the conversation, never part of the register.

The run also produces the escape notification draft, where parts reached a
customer, and one cover email per supplier.

---

## Edge cases and failure modes

- **The drawing revision in the library disagrees with the ERP**: **hard
  stop** at step 4. Sending the wrong revision is the classic expensive error
  this stop exists to prevent.
- **ITAR or export-controlled data**: blocking gate before the package is
  assembled, not before it is sent.
- **Only one qualified supplier exists**: call it out loudly. That is the
  finding, and it is usually more urgent than the package it appeared in.
- **The supplier-caused flag arrives unapproved**: block. Report it as needing
  an owner.
- **Evidence points at the supplier but the leading candidate cause is
  something else**: the flag carries `is_leading_candidate` and
  `competing_candidates` for exactly this. Proceed as an exploratory search and
  label it as one.
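
The cases above can be sketched as one check run before step 4 assembles
anything. `approval_state`, `is_leading_candidate` and `competing_candidates`
come from this page, and the value `"approved"` comes from
`../../shared/contracts/supplier-caused-flag.md`; every key on `part`, the function
name and the sample values are the example's own.

```python
def preflight(flag, part):
    """Sort the edge cases into blocks, findings and a search label."""
    blocks, findings = [], []

    # All keys on `part` are this example's own.
    if part["export_controlled"]:
        blocks.append("export-controlled data: stop before assembly")
    if part["library_revision"] != part["erp_revision"]:
        blocks.append("drawing revision disagrees with the ERP")
    if flag.get("approval_state") != "approved":
        blocks.append("flag is unapproved and needs an owner")

    # Single source does not block, but it is always reported.
    if len(part["qualified_suppliers"]) == 1:
        findings.append("only one qualified supplier exists")

    # A missing is_leading_candidate is treated as "not leading".
    exploratory = not flag.get("is_leading_candidate", False)
    if exploratory:
        others = ", ".join(flag.get("competing_candidates", [])) or "none listed"
        findings.append("competing candidates: " + others)

    return {
        "may_assemble": not blocks,
        "exploratory": exploratory,
        "blocks": blocks,
        "findings": findings,
    }


# Made-up inputs: an approved flag and mismatched revisions.
outcome = preflight(
    {"approval_state": "approved", "is_leading_candidate": False,
     "competing_candidates": ["tool wear"]},
    {"export_controlled": False,
     "library_revision": "C", "erp_revision": "D",
     "qualified_suppliers": ["vendor_a"]},
)
```

Collecting every block instead of returning on the first one means the
single-source finding still reaches the reader when the package is stopped.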

---

## Degradation

| Not available | What happens |
|---|---|
| The standard quality clause set | List the clauses found on the current part record and flag the set as **unverified** |
| No drawing exists (a commodity or catalog item) | Switch to a specification-based request rather than blocking |
| The ERP (NetSuite or Infor M3) | Demand picture and vendor list come from documents or are asked for, and the package says which |
| The quality document library | Recurrence reports "no searchable history available" rather than silence |

**Check the freshness of the usage and demand exports before quoting a volume
to a supplier.** A stale export can understate demand, and a supplier pricing
against the wrong annual volume returns a bid nobody can use. State the date
window each figure came from.
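
One way to keep a volume attached to its window is sketched below. The
function name, the 30-day freshness threshold, straight-line annualisation and
the sample figures are assumptions; a plant with seasonal demand would need a
different rule.

```python
from datetime import date


def annual_volume(quantity, window_start, window_end, today, max_age_days=30):
    """Annualise usage and return it with its window and a staleness check."""
    # Both ends of the window are counted.
    window_days = (window_end - window_start).days + 1
    age_days = (today - window_end).days
    return {
        # Assumption: usage scales linearly to 365 days.
        "annual_volume": round(quantity * 365 / window_days),
        "window": f"{window_start.isoformat()} to {window_end.isoformat()}",
        "age_days": age_days,
        # Assumption: 30 days is a placeholder threshold.
        "stale": age_days > max_age_days,
    }


# Made-up export: 2,400 parts over a 73-day window, read 79 days later.
figure = annual_volume(
    2400, date(2025, 1, 1), date(2025, 3, 14), today=date(2025, 6, 1)
)
print(figure["annual_volume"], figure["stale"])  # 12000 True
```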

---

## Chain position

**This is Chain 5 itself.** Members: `ncr-writeup`, `root-cause-capa`,
`supplier-quote-request`.

**Metrics.** Escape response time is owned by `ncr-writeup`. Time from escape
to alternate-source RFQ issued is owned in two segments: detection and
investigation by `ncr-writeup` and `root-cause-capa`, and the sourcing handoff
by `supplier-quote-request`.

**What this chain does not move: requalification lead time.** Qualifying an
alternate takes as long as sample parts, first article inspection and PPAP
take. What it compresses is the dead time before anyone starts.

---

## Reference files

| File | Load when |
|---|---|
| `../ncr-writeup/SKILL.md` | Step 1, and the escape clock |
| `../root-cause-capa/SKILL.md` | Steps 2 and 3 |
| `../supplier-quote-request/SKILL.md` | Step 4, and both hard stops |
| `../../shared/contracts/supplier-caused-flag.md` | The only cross-area handoff in the plugin |
| `../../shared/command-center.md` | The two pages, and why neither is a write |
