# The response specification: making bids comparable by construction

**The highest-leverage line in the whole package**, and the one most often left
out.

---

## The problem it solves

Three suppliers reply to the same request in three shapes:

| Supplier | What they sent |
|---|---|
| A | $4.10 per piece, tooling included, 6 weeks |
| B | $3,180 per lot of 1,000, tooling quoted separately at $8,500, "8–10 weeks ARO" |
| C | $3.85/pc at 1,000 and $3.40 at 5,000, tooling amortised over the first order, freight collect |

Nobody can compare those as sent. The buyer spends an afternoon normalising all
three onto one basis and guesses at whatever was not stated, so the resulting
comparison is partly the buyer's own reconstruction rather than what the
suppliers actually offered.
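
A minimal sketch of that normalisation, using the prices from the table, shows
how much rides on the guesses. The assumptions are the buyer's, not the
suppliers': a first order of 1,000 pieces, A's price applying at that quantity,
A and B treated as delivered, and a hypothetical per-piece freight figure for C.
The function name is illustrative.

```python
from decimal import Decimal

QTY = 1000  # assumption: compare on a first order of 1,000 pieces


def rank_first_order(c_freight_per_piece: Decimal) -> list[tuple[str, Decimal]]:
    """Rank the three bids by per-piece cost of the first order, cheapest first."""
    costs = {
        # Guess: A's price holds at QTY and includes freight (A stated neither).
        "A": Decimal("4.10"),
        # B's lot price per piece, plus its separate tooling spread over QTY.
        # Guess: freight is included (B did not say).
        "B": Decimal("3180") / 1000 + Decimal("8500") / QTY,
        # C ships freight collect, so the buyer has to guess the freight cost.
        "C": Decimal("3.85") + c_freight_per_piece,
    }
    return sorted(costs.items(), key=lambda item: item[1])


for guess in (Decimal("0.10"), Decimal("0.40")):  # hypothetical freight guesses
    print(guess, [name for name, _ in rank_first_order(guess)])
# 0.10 ['C', 'A', 'B']
# 0.40 ['A', 'C', 'B']
```

Under these assumptions the winner flips once the freight guess passes $0.25 a
piece, a number no supplier provided.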

**Specifying the response format up front is what makes the later comparison
honest**, rather than a normalisation exercise performed after the fact by
somebody with an opinion about who should win.

---

## What to mandate

### The bid structure

- **Unit price at each stated quantity, separately.** Not an average, not a
  blended rate. One line per quantity break asked for.
- **Tooling and NRE priced separately**, never folded into the piece price.
  Spread across the order, $8,500 of tooling adds $8.50 a piece at 1,000 and
  $0.85 at 10,000, so a supplier who buries it looks expensive at the low break
  and cheap at the high one, and the buyer cannot see why.
- **Tooling ownership stated.** Who owns it at the end matters as much as the
  price, and it decides whether a second source is even possible later.
- **Lead time, split into first article and production**, and counted from a
  named event (receipt of order, receipt of tooling approval) rather than a
  bare "8 weeks."
- **Minimum order quantity**, which frequently turns out to exceed the quantity
  quoted.
- **Currency**, explicitly.
- **Price validity period.**
- **Any exclusions or assumptions**, listed rather than implied. This is where
  the surprises live.
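
One way to picture this structure is a record in which every item above is a
required field. This is a sketch: the class and field names are hypothetical,
and apart from the $8,500 tooling taken from supplier B, the example values are
made up for illustration.

```python
from dataclasses import dataclass
from decimal import Decimal


@dataclass(frozen=True)
class LeadTime:  # hypothetical name
    weeks: int
    counted_from: str  # the named event, e.g. "receipt of order"


@dataclass(frozen=True)
class Bid:  # hypothetical name and fields; no defaults, so none can be skipped
    unit_prices: dict[int, Decimal]  # one entry per quantity break, no tooling
    tooling_nre: Decimal
    tooling_owner: str
    first_article: LeadTime
    production: LeadTime
    moq: int
    currency: str
    validity_days: int
    exclusions: tuple[str, ...]

    def unit_cost_with_tooling(self, qty: int) -> Decimal:
        """Piece price at a quoted break plus tooling spread over that quantity."""
        return self.unit_prices[qty] + self.tooling_nre / qty


bid = Bid(
    # Assumption: the same piece price at both breaks, to isolate the tooling.
    unit_prices={1000: Decimal("3.18"), 10000: Decimal("3.18")},
    tooling_nre=Decimal("8500"),
    tooling_owner="buyer",
    first_article=LeadTime(8, "receipt of order"),
    production=LeadTime(4, "receipt of tooling approval"),
    moq=1000,
    currency="USD",
    validity_days=90,
    exclusions=(),
)
print(bid.unit_cost_with_tooling(1000))   # 11.68
print(bid.unit_cost_with_tooling(10000))  # 4.03
```

Because tooling is its own field, the buyer can spread it over any quoted
quantity and still see that the piece price never moved.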

### The commercial basis

State the terms every bid must assume rather than letting each supplier choose
their own: **Incoterms or freight basis, packaging, payment terms.** Otherwise
one bid is priced delivered and another ex-works, and the difference stays
invisible until the invoice arrives.
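
Once the basis is written down, checking a bid against it is mechanical. A
minimal sketch follows; `DAP` and `EXW` are standard Incoterms, while the
choice of `DAP`, the packaging and payment values, and all names are
hypothetical placeholders for whatever the request actually states.

```python
# Hypothetical basis; use the terms stated in the request.
REQUIRED_BASIS = {
    "incoterm": "DAP",
    "packaging": "returnable totes",
    "payment_terms": "net 45",
}


def basis_mismatches(bid_basis: dict[str, str]) -> dict[str, tuple]:
    """Map each differing or absent term to (required, offered)."""
    return {
        term: (required, bid_basis.get(term))
        for term, required in REQUIRED_BASIS.items()
        if bid_basis.get(term) != required
    }


offered = {
    "incoterm": "EXW",
    "packaging": "returnable totes",
    "payment_terms": "net 45",
}
print(basis_mismatches(offered))  # {'incoterm': ('DAP', 'EXW')}
```

A term the supplier left out shows up as a mismatch with `None`, so silence is
flagged the same way as a different answer.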

### The response schedule

- A **due date** for the response
- **Who to send it to**, and how
- A **named contact** for technical questions, with a note that any answer given
  to one bidder will be shared with all. That is fair, and it stops one bidder's
  scope from drifting away from the others' unnoticed
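
The share-with-all rule can be sketched as a numbered log that has no way to
address a single bidder. The class name, the numbering, the message format, and
the choice not to record who asked are all assumptions for illustration.

```python
from dataclasses import dataclass, field


@dataclass
class ClarificationLog:  # hypothetical helper
    bidders: list[str]
    entries: list[str] = field(default_factory=list)

    def answer(self, question: str, reply: str) -> dict[str, str]:
        """Record one clarification and return the same text for every bidder."""
        # Assumption: the asker is deliberately not recorded or disclosed.
        entry = f"#{len(self.entries) + 1} Q: {question} A: {reply}"
        self.entries.append(entry)
        return {bidder: entry for bidder in self.bidders}


log = ClarificationLog(["A", "B", "C"])
outbox = log.answer("Is plating in scope?", "Yes.")  # hypothetical exchange
print(outbox["B"])  # #1 Q: Is plating in scope? A: Yes.
```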

---

## Say what happens to a non-conforming bid

A required format that carries no consequence is a suggestion.

State plainly that a bid returned in a different shape will be sent back for
restatement rather than normalised on the buyer's side. Most suppliers comply
immediately, because the request is reasonable and the alternative costs them
time too.

---

## Where the quantities come from

The demand picture is what makes the bid meaningful, and it is worth being
accurate rather than optimistic.

- **Historical usage**, over a stated window, from the ERP
- **Open demand** currently on the books
- **Forecast or estimated annual usage**, clearly labelled as a forecast

**Suppliers price 100 a year very differently from 10,000 a year.** A quantity
requested without volume context gets priced defensively, and the plant pays for
that pessimism on every part.

**Never inflate the forecast to get a better price.** It produces a price the
supplier cannot hold at the real volume, and the renegotiation arrives at the
worst possible moment: usually once the alternate source has already been
qualified and the leverage has moved.

Where usage history is unavailable or the part is new, **say so in the request**
rather than omitting the volume. "New part, no usage history, initial order 500,
annual volume not yet established" is a statement a supplier can price against.
Silence is not, and the supplier will assume the worst.
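
These rules can be sketched as a small formatter that labels a forecast as a
forecast and spells out missing history or volume instead of dropping it. The
function name, its parameters, the wording for known values, and the figures in
the second call are hypothetical.

```python
from typing import Optional


def volume_statement(  # hypothetical helper
    initial_order: int,
    *,
    new_part: bool = False,
    usage: Optional[tuple[int, str]] = None,  # (quantity, stated window)
    open_demand: Optional[int] = None,
    forecast: Optional[int] = None,
) -> str:
    """Build the volume line for the request."""
    parts = ["new part"] if new_part else []
    if usage is None:
        parts.append("no usage history")  # say so rather than omit it
    else:
        qty, window = usage
        parts.append(f"historical usage {qty:,} over {window}")
    if open_demand is not None:
        parts.append(f"open demand {open_demand:,}")
    parts.append(f"initial order {initial_order:,}")
    if forecast is None:
        parts.append("annual volume not yet established")
    else:
        parts.append(f"estimated annual usage {forecast:,} (forecast)")
    text = ", ".join(parts)
    return text[0].upper() + text[1:]


print(volume_statement(500, new_part=True))
# New part, no usage history, initial order 500, annual volume not yet established

# Hypothetical figures for a part with ERP history.
print(volume_statement(1000, usage=(9400, "12 months"), open_demand=1200,
                       forecast=10000))
```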

---

## When the bids come back

Each returned bid is read into the shape defined in
`../../../shared/contracts/supplier-bid.md`, which mirrors the bid structure
above field for field. A field the supplier left out is listed in
`fields_missing`, and the restatement request names it.
Read `bid-comparison.md`.
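
A minimal sketch of how `fields_missing` might be filled and turned into a
restatement request. The field names come from the supplier-bid contract, and
the sketch checks only some of them; the message wording and the sample bid are
hypothetical.

```python
from typing import Any, Optional

# Field names from the supplier-bid contract.
BID_FIELDS = ("currency", "tooling_price", "tooling_ownership", "moq")
BREAK_FIELDS = ("unit_price", "lead_time_first_article", "lead_time_production")


def find_fields_missing(bid: dict[str, Any]) -> list[str]:
    """List fields that are absent or None."""
    # Test for None, not falsiness: zero tooling is a stated answer, not a
    # missing one.
    missing = [name for name in BID_FIELDS if bid.get(name) is None]
    missing += [
        f"breaks[].{name}" for name in BREAK_FIELDS
        if any(brk.get(name) is None for brk in bid["breaks"])
    ]
    return missing


def restatement_request(bid: dict[str, Any]) -> Optional[str]:
    """Return a request naming each gap, or None when nothing is missing."""
    fields_missing = find_fields_missing(bid)
    if not fields_missing:
        return None
    return "Please restate the bid with: " + ", ".join(fields_missing)


bid = {  # hypothetical returned bid
    "breaks": [{
        "quantity": 1000, "uom": "each", "unit_price": 3.85,
        "lead_time_first_article": "6 weeks from receipt of order",
        "lead_time_production": "4 weeks from receipt of tooling approval",
    }],
    "tooling_price": 0, "tooling_note": "No tooling needed",
    "tooling_ownership": None, "currency": "USD",
}
print(restatement_request(bid))
# Please restate the bid with: tooling_ownership, moq
```

The gap goes back to the supplier by name, and nothing is filled in on the
buyer's side.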
