# Bids — ingest, compare, recommend, record the decision

Steps 11 to 13. The returned bids go into one shape, the comparison is
computed from that shape, and the buyer decides. The shape is
`../../../shared/contracts/supplier-bid.md`; the format the package asked for
is `bid-comparability.md`.

---

## Step 11 — Ingest each bid

Bids arrive as a PDF, an email, a spreadsheet, or pasted text. Read each into a
supplier bid record, **one per response**, every value with its `source_ref`.

**Map, never normalise.** The record holds what the supplier stated:

- **A lot price is not a unit price.** *"$410 for 200"* goes in `as_quoted`
  and `unit_price` stays null. Dividing it out is the normalising work the
  mandated format exists to spare the buyer.
- **Tooling folded into the piece price** is `tooling_in_unit_price: true`,
  not a tooling price of zero.
- **"About a week"** is not a lead time from a named event. Keep the words,
  leave the split fields null.
- **Silence on the quality clauses** is `not_stated`, never accepted.
- **No currency stated** is null, never assumed.
- **A break the package asked for and the supplier did not price** stays on the
  record with nulls. It is the gap a buyer most needs to see.
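
The price rules above can be sketched as follows. Only `as_quoted`,
`unit_price` and `source_ref` come from this page; `BreakPrice`, `map_breaks`,
the `basis` values and the sample file name are hypothetical, and the contract
in `supplier-bid.md` remains the authority on the record's shape.

```python
from dataclasses import dataclass
from decimal import Decimal
from typing import Optional


@dataclass
class BreakPrice:
    # Hypothetical shape for one quantity break on a bid record.
    quantity: int
    as_quoted: Optional[str] = None       # the supplier's words, verbatim
    unit_price: Optional[Decimal] = None  # set only when stated per unit
    source_ref: Optional[str] = None


def map_breaks(requested, stated):
    """Return one entry per break the package asked for.

    Assumption: `stated` maps quantity to (basis, amount, words, source_ref),
    where basis is "per_unit" or "lot".
    """
    rows = []
    for qty in sorted(requested):
        if qty not in stated:
            rows.append(BreakPrice(qty))  # asked for, not priced: keep nulls
            continue
        basis, amount, words, ref = stated[qty]
        # A lot price is never divided here; only the words are kept.
        unit = Decimal(amount) if basis == "per_unit" else None
        rows.append(BreakPrice(qty, words, unit, ref))
    return rows


# Illustrative input, not real bid data.
breaks = map_breaks(
    [50, 200, 500],
    {
        50: ("per_unit", "3.10", "3.10 each at 50", "sample_bid.txt"),
        200: ("lot", "410", "$410 for 200", "sample_bid.txt"),
    },
)
```

The loop includes every requested break, so an unpriced break cannot drop off
the record.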

### Off-format bids

A bid is `off_format` when any mandated field is missing or in another shape.
**List every field not supplied in `fields_missing`, by name.** Build the list
by checking each mandated field in turn, not by noticing what stands out:

- unit price at each break
- currency
- lead time, first article and production, from a named event
- tooling price, or a statement that none is needed
- tooling ownership
- MOQ
- validity
- quality clause acceptance
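
A minimal sketch of that field-by-field check. The key names and labels follow
`supplier-bid.md`; it assumes a value in the wrong shape was already left null
at ingest.

```python
# Lead times sit on each break of the bid record.
PER_BREAK = {
    "lead_time_first_article": "lead time, first article, from a named event",
    "lead_time_production": "lead time, production, from a named event",
}

# The other mandated fields, each with its name in fields_missing.
MANDATED = {
    "currency": "currency",
    "tooling_price": "tooling price, or a statement that none is needed",
    "tooling_ownership": "tooling ownership",
    "moq": "minimum order quantity",
    "validity_until": "price validity",
    "quality_clause_acceptance": "quality clause acceptance",
}


def fields_missing(bid):
    """Walk the mandated list, so nothing depends on what stands out."""
    breaks = bid["breaks"]
    missing = [f"unit price at {b['quantity']}" for b in breaks
               if b.get("unit_price") is None]
    missing += [label for key, label in PER_BREAK.items()
                if any(b.get(key) is None for b in breaks)]
    # Compare against null and not_stated only: a stated 0 is still stated.
    missing += [label for key, label in MANDATED.items()
                if bid.get(key) in (None, "not_stated")]
    return missing


# Illustrative bid: lot price at 200, "about a week", silent on clauses.
bid = {
    "breaks": [
        {"quantity": 50, "unit_price": 3.10},
        {"quantity": 200, "unit_price": None},
    ],
    "currency": "USD",
    "tooling_price": 0,
    "tooling_note": "none required",
    "tooling_ownership": "not applicable",
    "moq": 50,
    "validity_until": "2026-12-21",
    "quality_clause_acceptance": "not_stated",
}
missing = fields_missing(bid)
off_format = bool(missing)
```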

Then draft a restatement request for the buyer to send, per
`bid-comparability.md`, *Say what happens to a non-conforming bid*: it names
the missing fields and asks for the bid in the package's format. It goes
between `=== SUPPLIER EMAIL — SENDABLE — <supplier> ===` (or `HELD`, per
`supplier-loop.md`) and `=== END ===`. The outbound check in `supplier-loop.md`
applies: the draft says **nothing about other bids**.
A restated bid gets a new `bid_ref` that `supersedes` the old one.
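
A rough sketch of the draft wrapper and the new reference. The substring test
is a hypothetical stand-in that covers one rule only, not the outbound check in
`supplier-loop.md`. The email wording and the function names are assumptions.
Per `supplier-bid.md`, a `bid_ref` is `<event_ref>/<supplier_id>/<n>`, and `n`
increments when a supplier restates.

```python
DASH = "\u2014"  # the dash used in the SUPPLIER EMAIL delimiter


def restatement_draft(supplier, missing, other_bid_terms, held=False):
    """Wrap a restatement request in the delimiters (hypothetical helper)."""
    body = (
        "Please restate your bid in the format the package asked for.\n"
        "Not supplied: " + ", ".join(missing)
    )
    # Stand-in check: refuse if another bid's name or price is in the body.
    leaks = [t for t in other_bid_terms if t.lower() in body.lower()]
    if leaks:
        raise ValueError(f"draft mentions other bids: {leaks}")
    status = "HELD" if held else "SENDABLE"
    header = f"=== SUPPLIER EMAIL {DASH} {status} {DASH} {supplier} ==="
    return f"{header}\n{body}\n=== END ==="


def restated_ref(old_ref):
    """bid_ref is <event_ref>/<supplier_id>/<n>; n increments on a restatement."""
    stem, seq = old_ref.rsplit("/", 1)
    return {"bid_ref": f"{stem}/{int(seq) + 1}", "supersedes": old_ref}


draft = restatement_draft("Example Plating", ["currency"], ["Example Finishing"])
```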

A bid that claims to be from a supplier not on the candidate list is ingested,
marked `not_confirmed_approved`, and flagged.

**Show every record in the reply** as the summary table in
`../../../shared/replies.md` (supplier, source file, the break prices as
quoted, and `fields_missing` by that name), and save the full record. The buyer
reads the reply: a record that exists only in a file nobody opened has not
been shown, and a raw YAML block is shown but not read.

---

## Step 12 — Compare, in code

**Every figure in the comparison is computed by code over the bid records**
and printed from the result, with a figures block per
`../../../shared/computed-figures.md`. No price is retyped from a PDF into the
table.

### One table per quantity break

| Supplier | Approval | Unit price | Extended (unit × qty) | Tooling | MOQ | Lead time FA / production | Clauses | Exceptions | Validity | Readiness | Source |
|---|---|---|---|---|---|---|---|---|---|---|---|

- **Readiness** is the derived status from step 13, *ready for buyer review*
  or *provisional* with what is open, in the same table. There is no second
  full table repeating approval, readiness or open requirements; the
  per-prerequisite evidence sits in the detail below, collapsible, never
  removed.
- **Extended** is unit price × break quantity, computed. A bid with no unit
  price at that break reads *not quoted per unit*, with `as_quoted` beside it;
  where a lot price is shown divided, it is labelled *derived from a lot price,
  not quoted* and is not ranked.
- **First-order total** — extended plus one-time tooling — gets its own column
  where any bid carries tooling, labelled *includes one-time tooling*. A bid
  that is cheaper per piece and dearer once its tooling is counted is the
  finding the separate tooling line exists to show.
- **MOQ above the break quantity** is flagged on that row: the price does not
  buy that quantity.
- **A Source column on every table, naming each bid's file and page, sheet or
  email** — `bid_example-finishing_2026-10-22.txt`, not "the bid files". It is not
  optional: a figure a buyer cannot trace back is one they will re-key.
- **Different or unstated currencies are not ranked against each other.** No
  conversion; each stays as stated.
- **Absent is not zero.** A missing tooling price is *not stated*, not $0. A
  missing lead time is not the fastest.
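
The arithmetic and ranking rules above might look like this. The row keys,
function names, suppliers and figures are hypothetical; the bid keys follow
`supplier-bid.md`. `tooling_price` is zero only when the supplier stated that
none is needed; tooling folded into the piece price is not a tooling price of
zero.

```python
from decimal import Decimal


def compare_row(bid, qty):
    """Compute one table row (hypothetical shape). None means not stated."""
    unit = next((b["unit_price"] for b in bid["breaks"]
                 if b["quantity"] == qty), None)
    extended = unit * qty if unit is not None else None
    tooling = bid["tooling_price"]
    # Absent is not zero: no total unless both parts are known.
    known = extended is not None and tooling is not None
    return {
        "supplier": bid["supplier_name"],
        "currency": bid["currency"],
        "extended": extended,
        "first_order_total": extended + tooling if known else None,
        "moq_above_break": bid["moq"] is not None and bid["moq"] > qty,
    }


def rank(rows, key):
    """Rank lowest first within each stated currency; never convert."""
    groups = {}
    for row in rows:
        if row["currency"] is None or row[key] is None:
            continue  # stays in the table, is not ranked
        groups.setdefault(row["currency"], []).append(row)
    return {
        cur: [r["supplier"] for r in sorted(group, key=lambda r: r[key])]
        for cur, group in groups.items()
    }


# Illustrative bids only.
bids = [
    {"supplier_name": "A", "currency": "USD",
     "breaks": [{"quantity": 200, "unit_price": Decimal("2.20")}],
     "tooling_price": Decimal("0"), "moq": 50},
    {"supplier_name": "B", "currency": "USD",
     "breaks": [{"quantity": 200, "unit_price": Decimal("2.00")}],
     "tooling_price": Decimal("150"), "moq": 250},
    {"supplier_name": "C", "currency": "USD",
     "breaks": [{"quantity": 200, "unit_price": None}],  # lot price only
     "tooling_price": None, "moq": None},
    {"supplier_name": "D", "currency": "EUR",
     "breaks": [{"quantity": 200, "unit_price": Decimal("1.90")}],
     "tooling_price": None, "moq": 100},
]
rows = [compare_row(b, 200) for b in bids]
```

Here B is lower on extended price (400.00 against 440.00) and higher on
first-order total (550.00 against 440.00), and its MOQ is flagged. C is not
ranked, and D is ranked only among EUR bids.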

Below the tables: who has not responded, with days past due (from
`supplier-loop.md`), and every off-format bid with its `fields_missing`.
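
Days past due is a figure too, so it is computed. A small sketch, assuming
calendar days and a hypothetical map of supplier to due date;
`supplier-loop.md` governs how the days are actually counted.

```python
from datetime import date


def non_responders(due_dates, responded, today):
    """List (supplier, days past due); 0 means not yet overdue.

    Assumption: calendar days, not working days.
    """
    return [
        (supplier, max((today - due).days, 0))
        for supplier, due in sorted(due_dates.items())
        if supplier not in responded
    ]


# Illustrative suppliers and dates.
waiting = non_responders(
    {"A": date(2026, 10, 21), "B": date(2026, 10, 21), "C": date(2026, 10, 30)},
    responded={"A"},
    today=date(2026, 10, 24),
)
```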

The comparison is internal. It never goes inside any SENDABLE block.

---

## Step 13 — Recommend, then record the buyer's decision

### Recommend, never award

Recommend one bid per break, or one overall, **with the reasons and what argues
against it**: price at each break, first-order total, lead time against the
buyer's first article date from step 3, clause exceptions, approval status, and
single-source exposure. A `not_confirmed_approved` supplier may be
recommended only with its requalification named as a condition. A comparison
missing a supplier says so beside the recommendation.

**Ready for buyer review is derived, never a checklist item of its own.** Four
prerequisites are judged separately for each bid, each with its evidence:

1. **Cost comparable**: priced per unit at the break, currency stated, tooling
   and MOQ known or flagged.
2. **Supplier approved** for this process, or its requalification named.
3. **Delivery evidenced**: a lead time that meets the first article date.
4. **Technical and quality terms accepted**: every mandated clause and the
   spec accepted as written. A clause the bid is silent on is *not stated*,
   neither accepted nor refused; a clause the bid takes exception to is open
   until the buyer accepts the exception. Either keeps the bid provisional.

A bid is *ready for buyer review* only when all four hold; otherwise it is
*provisional*, with what is open named (*"Valley: provisional, change
notification clause not stated"*). The buyer's approval is a fifth thing,
recorded only when given, and never counted as a prerequisite for itself.
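
One way to derive the status from the four prerequisites. `breaks`, `currency`,
`tooling_price`, `moq` and `approval_status` follow `supplier-bid.md`; the other
keys and the wording are hypothetical. It assumes the spec is passed in as one
of the required terms, and that `first_article_arrival` was already worked out
from the bid's lead time (null when no usable lead time was stated).

```python
from datetime import date


def readiness(bid, qty, required_terms, first_article_date):
    """Return (status, open items). Buyer approval is not an input."""
    open_items = []
    # 1. Cost comparable.
    unit = next((b["unit_price"] for b in bid["breaks"]
                 if b["quantity"] == qty), None)
    if unit is None:
        open_items.append("not quoted per unit")
    if bid["currency"] is None:
        open_items.append("currency not stated")
    for field in ("tooling_price", "moq"):
        if bid[field] is None and field not in bid["flagged"]:
            open_items.append(f"{field} neither known nor flagged")
    # 2. Supplier approved, or its requalification named.
    approved = bid["approval_status"] != "not_confirmed_approved"
    if not (approved or bid["requalification"]):
        open_items.append("supplier not approved")
    # 3. Delivery evidenced.
    arrival = bid["first_article_arrival"]
    if arrival is None or arrival > first_article_date:
        open_items.append("delivery not evidenced")
    # 4. Terms accepted: silence and unaccepted exceptions both stay open.
    for term in required_terms:
        state = bid["terms"].get(term, "not_stated")
        if state == "exception":
            if term not in bid["exceptions_accepted"]:
                open_items.append(f"{term} exception open")
        elif state != "accepted":
            open_items.append(f"{term} not stated")
    status = "provisional" if open_items else "ready for buyer review"
    return status, open_items


# Illustrative bid, silent on one clause.
valley = {
    "breaks": [{"quantity": 200, "unit_price": 2.30}], "currency": "USD",
    "tooling_price": 0, "moq": 50,
    "flagged": set(), "approval_status": "approved", "requalification": None,
    "first_article_arrival": date(2026, 11, 5),
    "terms": {"spec": "accepted"}, "exceptions_accepted": set(),
}
terms = ["spec", "change notification clause"]
result = readiness(valley, 200, terms, date(2026, 11, 10))
```

No readiness flag is stored on the bid, so the status cannot drift from its
evidence.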

**The recommendation is not a decision.** The reply ends with the next-step
question below, which hands the choice back to the buyer. "Pursue Example
Finishing" is a next step, not a selection: a selection is recorded only when
the buyer says they are going with a bid and gives their name. Never write
*awarded*, *selected*, *chosen* or *placed* about a bid the buyer has not
chosen, and never draft an award notice before they have.

### The comparison page leads with the recommendation

The comparison is saved as `sourcing-output/bid-comparison.html` (house style,
internal): one file, saved over the last run's, with the event reference in its
title. The reply names that path. The page runs in this order:

1. **The provisional recommendation**: the bid, the reason, the main tradeoff,
   and every requirement still open before an award.
2. **The next step, as a question**: *"Pursue <supplier>, look into the
   alternatives, or ask the suppliers to clarify?"* Choosing one is a
   preference about what to do next, never a selection or an award.
3. **The comparison table per quantity break**, with its Readiness column.
4. **Draft supplier emails, not sent**: expanded, one card per supplier with
   the supplier, the recipient or `[recipient: not on file]`, the subject and
   the full body, and its HELD or SENDABLE status per `supplier-loop.md`.
   Never inside a collapsed section.
5. **Detail, collapsible but never removed**: the per-prerequisite readiness
   evidence, the figures block and calculations, the bid records summary, and
   the sources.
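
A bare sketch of that ordering, without the house style. The function names,
section ids and markup are assumptions; it builds the page body only and takes
the tables and detail as already rendered HTML.

```python
from html import escape


def draft_card(draft):
    """One expanded card per supplier draft (hypothetical markup)."""
    recipient = draft.get("recipient") or "[recipient: not on file]"
    return (
        f"<article><h3>{escape(draft['supplier'])} ({draft['status']})</h3>"
        f"<p>To: {escape(recipient)}</p>"
        f"<p>Subject: {escape(draft['subject'])}</p>"
        f"<pre>{escape(draft['body'])}</pre></article>"
    )


def comparison_page(event_ref, recommendation, supplier, tables, drafts, detail):
    """Emit the five parts in order; only the detail is collapsible."""
    question = (
        f"Pursue {supplier}, look into the alternatives, "
        "or ask the suppliers to clarify?"
    )
    cards = "".join(draft_card(d) for d in drafts)
    return "\n".join([
        f"<h1>Bid comparison: {escape(event_ref)}</h1>",
        f'<section id="recommendation">{escape(recommendation)}</section>',
        f'<section id="next-step">{escape(question)}</section>',
        f'<section id="tables">{tables}</section>',
        f'<section id="drafts">{cards}</section>',  # never inside <details>
        f'<details id="detail"><summary>Detail</summary>{detail}</details>',
    ])


# Illustrative content.
page = comparison_page(
    "EVT-1", "Provisional: Example Finishing", "Example Finishing",
    "<table></table>",
    [{"supplier": "Valley", "status": "HELD", "subject": "Restate bid",
      "body": "Please confirm the clause."}],
    "<p>evidence</p>",
)
```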

The reply is the short summary in `../../../shared/replies.md`: the
recommendation, the tradeoff, the open requirements and the next-step
question in prose, with **no tables** (the table is on the page), **plus every
draft in full between its delimiters**. A draft is something the buyer sends,
so it is always in the reply. A question about the bids ("walk me through
Example Plating at 200") is answered in full in the reply. With no way to write
a file, print the whole comparison in the reply, in the page's order.

**Looking is not choosing.** Viewing an option, switching a quantity break on
a page, or saying which option to discuss next sends nothing, places nothing,
and records no selection. Clarification drafts stay unsent and sit below the
comparison and recommendation. A revised comparison keeps the earlier one
recoverable; it never overwrites a recorded decision.
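
Saving over the last run's file and keeping the earlier one recoverable can
both hold if the old copy is set aside first. A sketch, assuming a hypothetical
`history` folder and numbered copies; this page does not prescribe where
earlier versions live.

```python
import shutil
from pathlib import Path


def save_comparison(path: Path, html: str) -> None:
    """Copy any existing page aside, then write the new one over it."""
    path.parent.mkdir(parents=True, exist_ok=True)
    if path.exists():
        history = path.parent / "history"  # assumed location
        history.mkdir(exist_ok=True)
        n = 1
        while (history / f"{path.stem}.{n}{path.suffix}").exists():
            n += 1  # first unused number, so no earlier copy is replaced
        shutil.copy2(path, history / f"{path.stem}.{n}{path.suffix}")
    path.write_text(html, encoding="utf-8")


def save_decision(path: Path, text: str) -> None:
    """Mode "x" raises FileExistsError if a decision is already recorded."""
    path.parent.mkdir(parents=True, exist_ok=True)
    with path.open("x", encoding="utf-8") as handle:
        handle.write(text)
```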

### Record the decision

**A decision is recorded only when the buyer states it**, after the comparison
was on screen, naming a supplier on it: *"Go with Example Finishing at both
breaks."* This follows `../../../shared/approval-gates.md`, *Supplier send and
selection*.

- **Generic continuation is not a decision.** "Go ahead," "do what you think,"
  and "pick the cheapest" (said before any comparison was shown) are answered
  with the comparison and the question.
- **Ask for a name** when none was given. `decided_by` is the name the buyer
  gives, as given; it is not verified and does not need to be.
- **A decision against the recommendation is recorded without argument**, with
  `follows_recommendation: false` and the buyer's reason if they gave one.
- **Write the selection record** per the contract: who, when, which bids were
  on screen, which suppliers had not responded. Save the full record and
  **show it in the reply** as a short summary table, with `decided_by` and
  `decided_at` by those names. `decided_at` is the current time with its zone;
  when the buyer has given a date the session clock disagrees with, use their
  date and say the time of day is not known.
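
These rules can be sketched as a guard around the record. `decided_by`,
`decided_at` and `follows_recommendation` come from this page, and the other
keys from the contract; the function name and the bid references are
hypothetical. Only part of the record is built here: the full record also
carries which bids were on screen and which suppliers had not responded. It
assumes one supplier is chosen overall.

```python
from datetime import date, datetime, timezone


def selection_record(supplier, decided_by, on_screen,
                     recommended, now, buyer_date=None, reason=None):
    """Build the record, or raise when there is no decision to record.

    Assumption: `on_screen` maps each shown supplier to its bid_ref.
    """
    if supplier not in on_screen:
        # Covers "go ahead" (no supplier) and a comparison never shown.
        raise ValueError("show the comparison and ask the question")
    if not decided_by:
        raise ValueError("ask for a name")
    if now.tzinfo is None:
        raise ValueError("decided_at needs a time zone")
    if buyer_date is not None and buyer_date != now.date():
        decided_at = f"{buyer_date.isoformat()} (time of day not known)"
    else:
        decided_at = now.isoformat(timespec="minutes")
    return {
        "decision": "award",
        "awarded": [{"bid_ref": on_screen[supplier], "supplier_name": supplier}],
        "decided_by": decided_by,  # as given, not verified
        "decided_at": decided_at,
        "follows_recommendation": supplier == recommended,
        "buyer_reason": reason,
    }


shown = {"Example Finishing": "ref-1", "Example Plating": "ref-2"}
clock = datetime(2026, 10, 27, 10, 5, tzinfo=timezone.utc)
record = selection_record("Example Finishing", "Dana Whitfield", shown,
                          "Example Finishing", clock)
```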

Then say what it is and is not: *"Recorded: Example Finishing, decided by Dana
Whitfield, 27 Oct 10:05. No purchase order has been raised and nothing has gone
to any supplier."* Set the status to `decided` in the `## Sourcing events`
block on the Open work page, and save the selection record there as
`sourcing/<event-id>/decision.txt`. Award and regret notes are drafts on
request, one per supplier, each through the outbound check; a regret note never
carries the winning price or name.

### When a quote started it

**When the event was triggered by a quote** (`triggered_by.kind: quote`), the
awarded bid flows to `quote-build` as a **sourced outside-processing line**.
Emit it beside the selection record, in the shape the cost buildup reads:

```
Outside processing — EH-RFQ-0912 line 1, black oxide
  Supplier: Example Finishing (VEND-5120), approved, single source
  Unit price: 3.10 USD at 50; 2.20 USD at 200 — bid SRC-2026-10-14-PN-4471-B-BO/VEND-5120/1, received 2026-10-22
  Tooling: none stated as required · Lead time: 5 working days from receipt of parts
  Valid until: 2026-12-21 · Awarded by Dana Whitfield, 2026-10-27
```

`quote-build` cites it on the internal sheet and puts its lead time into the
date check. **The supplier's name and price stay internal**; the customer quote
carries the finished-part price only.

A bid with no selection record is not a sourced line. If the estimator wants
it used before the buyer decides, it is cited as *a supplier quote, not
awarded*.
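
A short sketch of both rules: how a bid is cited, and what reaches the
customer. The function names and the customer-facing keys are assumptions, not
`quote-build`'s interface.

```python
def cite_bid(event, bid_ref, selection):
    """Say how the estimator may cite a bid (hypothetical helper)."""
    if event["triggered_by"]["kind"] != "quote":
        return None  # nothing flows to quote-build
    if selection is not None and any(
        a["bid_ref"] == bid_ref for a in selection.get("awarded") or []
    ):
        return "sourced outside-processing line"
    return "a supplier quote, not awarded"


# Assumed allow-list: anything not named here stays internal.
CUSTOMER_FIELDS = ("part", "quantity", "finished_part_price")


def customer_line(internal_line):
    """Copy only allowed fields, so supplier name and price cannot leak."""
    return {k: internal_line[k] for k in CUSTOMER_FIELDS}
```

An allow-list fails safe: a field added to the internal sheet later stays off
the customer quote until someone names it.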
