# The two hard stops

Most of this skill assembles a package and reports what is missing. Two
conditions are different: they **block**, and no amount of user insistence
converts them into a warning.

---

## 1. Revision mismatch

**The revision in the document library must match the revision on the ERP item
master. When they disagree, stop.**

This is not a data-quality nicety. **Sending a supplier the wrong revision is
the classic and expensive error this skill exists to prevent**, and it is
expensive in a specific way: nothing goes wrong for months. The supplier quotes
the drawing you sent, wins the business, tools up, and ships parts that are
correct against the print in their hand and wrong against the one in yours. You
find out at first article if you are lucky, and at the customer if you are not.

### What to check

| Check | Where |
|---|---|
| Revision on the drawing file itself | The title block, not the filename. Filenames lie |
| Revision recorded in the document library | M365 metadata or the library's own record |
| Revision on the ERP item master | Where the profile's `### ERP scope` says revision lives: a named field, the item-ID suffix with its pattern, or not in the ERP. **Never inferred**: if the profile has no setting, report that the ERP's revision location is not set and that the check could not use the ERP |
| Revision the current demand was ordered against | Open purchase orders and sales orders |

**Read the title block, not the filename.** `4471-B-RevC-final-v2.pdf` tells you
what somebody typed. The title block tells you what the drawing is.
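
The checks in the table can be sketched as a lookup plus a comparison. This is a
minimal sketch, assuming each revision has already been read as a string. The
names `ErpScope`, `erp_revision`, `revisions_conflict`, the mode values and the
`rev_field` key are hypothetical, not part of the profile format or any ERP API.

```python
import re
from dataclasses import dataclass
from typing import Optional


@dataclass(frozen=True)
class ErpScope:
    """Hypothetical model of the revision setting in `### ERP scope`."""
    mode: Optional[str] = None        # "field", "suffix", "not_in_erp", or None (not set)
    field_name: Optional[str] = None  # used when mode == "field"
    pattern: Optional[str] = None     # regex with one capture group, for "suffix"


def erp_revision(item: dict, scope: ErpScope):
    """Return (revision, note). The note says why no revision was read."""
    if scope.mode == "field":
        rev = item.get(scope.field_name)
        return (rev, None) if rev else (None, "ERP revision field is empty")
    if scope.mode == "suffix":
        match = re.search(scope.pattern, item["id"])
        if match:
            return match.group(1), None
        return None, "item ID does not match the revision pattern"
    if scope.mode == "not_in_erp":
        return None, "revision is not held in the ERP"
    # No setting: never guess, even when the item ID looks like it ends in a revision.
    return None, "ERP revision location is not set; the check could not use the ERP"


def revisions_conflict(found: dict) -> bool:
    """True when the sources that gave a revision do not all agree."""
    known = {rev.strip().upper() for rev in found.values() if rev}
    return len(known) > 1


item = {"id": "4471-B", "rev_field": "B"}  # "rev_field" is a hypothetical key
erp_rev, erp_note = erp_revision(item, ErpScope("field", field_name="rev_field"))
found = {"title block": "C", "library": "C", "ERP": erp_rev, "open demand": "B"}
blocked = revisions_conflict(found)
```

With no setting, the trailing `-B` in `4471-B` is not read as a revision. The
lookup returns a note instead, and that note belongs in the report.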

### What to report

Name both revisions, both sources, and both dates. Do not resolve the mismatch:
it is a controlled-document question with an owner, and that owner is not the
skill.

> *"Stopping before assembling the package. The document library holds
> 4471-B at Rev C, dated 2026-06-11. The NetSuite item master records Rev B, and
> the open demand on PO-8841 was placed against Rev B. Those cannot both be
> current. Either the item master was not updated when C released, or C was
> released and never flowed to purchasing.*
>
> *That distinction matters to the quote, because the two revisions differ. I
> need document control to confirm which revision this sourcing action is
> against before anything goes to a supplier."*
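
One way to make sure each source, revision and date is named is to build the
report from a record per source. A minimal sketch, assuming ISO date strings;
`RevisionRecord` and `mismatch_report` are hypothetical names, and the wording is
illustrative only.

```python
from dataclasses import dataclass
from typing import Optional


@dataclass(frozen=True)
class RevisionRecord:
    """Hypothetical record: what one source says about the part."""
    source: str
    revision: str
    date: Optional[str] = None  # None when the source gave no date


def mismatch_report(part: str, records: list) -> str:
    """List every source side by side without choosing a current revision."""
    lines = [f"Stopping before assembling the package for {part}."]
    for r in records:
        # A missing date is stated as missing, never filled in.
        lines.append(f"- {r.source}: Rev {r.revision}, {r.date or 'date not found'}")
    lines.append("Document control must confirm which revision this action is against.")
    return "\n".join(lines)


report = mismatch_report("4471-B", [
    RevisionRecord("Document library", "C", "2026-06-11"),
    RevisionRecord("NetSuite item master", "B"),
])
print(report)
```

The function has no branch that prefers the later revision. That choice stays
with document control.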

### The one thing not to do

Do not send both revisions and let the supplier work it out. It looks helpful. It
produces bids that are not comparable, and it tells the supplier that your
configuration control is unreliable, which is a bad thing for them to know while
they are pricing you.

---

## 2. Restricted data

**ITAR, EAR, export-controlled, or otherwise restricted technical data must not
be assembled into an outbound package without an explicit gate.** This is
blocking, and it blocks before assembly rather than before sending.

The reason for the ordering: once restricted geometry is collated into a package
that is one click from an email, the control has already been weakened. Stop at
the point of gathering.
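
The ordering can be sketched as two passes: screen every file, then collect. A
minimal sketch, assuming caller-supplied `screen` and `collect` functions; those,
`HardStop`, `assemble_package` and the file names are hypothetical. How the
compliance owner clears the gate is left out.

```python
class HardStop(Exception):
    """Hypothetical signal that the package must not be assembled."""


def assemble_package(paths, screen, collect):
    """Screen all files first; collect nothing if any file is flagged."""
    flagged = [(path, mark) for path in paths for mark in screen(path)]
    if flagged:
        # Raised before the first collect() call, so no partial package exists.
        raise HardStop(flagged)
    return [collect(path) for path in paths]


# Hypothetical markings, standing in for a real title-block read.
markings = {"cover.pdf": [], "drawing.pdf": ["ITAR"]}
collected = []
try:
    assemble_package(list(markings), markings.get, collected.append)
    stop = None
except HardStop as exc:
    stop = exc.args[0]
```

Screening inside the collection loop would leave `cover.pdf` already gathered by
the time `drawing.pdf` raised the stop. Two passes avoid that.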

### How it shows up

- An ITAR or EAR marking in the drawing title block or border
- A distribution statement, or "export controlled" in a document header
- A customer program known to be defense, space or otherwise controlled, as
  captured in `## Plant context` during `onboarding`
- A supplier who is not on the plant's cleared list for that program
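
The four signals above can be sketched as one screening function. A minimal
sketch, assuming the title block and header are available as text; the patterns,
the function name, the data shapes and the sample values are hypothetical, and
real markings vary more than two regular expressions cover.

```python
import re

# Hypothetical patterns. The acronyms are case-sensitive and word-bounded,
# so "GEAR" and lowercase "ear" do not match.
MARKING = re.compile(r"\b(?:ITAR|EAR)\b")
HEADER = re.compile(r"distribution\s+statement|export[\s-]+controlled", re.IGNORECASE)


def restriction_signals(title_block, header, program, supplier,
                        controlled_programs, cleared_by_program):
    """Return every signal found. Any one of them is enough to stop."""
    signals = []
    if match := MARKING.search(title_block):
        signals.append(f"{match.group()} marking in title block or border")
    if match := HEADER.search(header):
        signals.append(f"'{match.group()}' in document header")
    if program in controlled_programs:
        signals.append(f"program {program} is controlled per plant context")
    # Applies only to programs that keep a cleared list.
    if program in cleared_by_program and supplier not in cleared_by_program[program]:
        signals.append(f"{supplier} is not on the cleared list for {program}")
    return signals


signals = restriction_signals(
    title_block="BRACKET, REV C. ITAR CONTROLLED",
    header="Export-Controlled technical data",
    program="P1", supplier="Supplier B",            # hypothetical sample values
    controlled_programs={"P1"},
    cleared_by_program={"P1": {"Supplier A"}},
)
```

An empty result means no signal was seen, not that the data is cleared: a marking
in a scanned image would not appear in the extracted text.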

### What to do

Report the finding as blocking, name what was found and where, and state the
specific question that needs answering. Usually that is whether the candidate
supplier holds the required registration and whether an export authorization
covers the disclosure.

**Do not assess eligibility.** Whether a given supplier may receive controlled
technical data is a compliance determination with a named owner at the plant. The
skill's job is to notice, stop, and route the question to that owner.
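
The shape of that hand-off can be sketched as a record that carries questions and
no verdict. A minimal sketch; `RestrictedDataStop`, its fields and the sample
values are hypothetical.

```python
from dataclasses import dataclass


@dataclass(frozen=True)
class RestrictedDataStop:
    """Hypothetical hand-off record. It deliberately has no eligibility field."""
    found: str     # what was found
    location: str  # where it was found
    supplier: str  # the candidate supplier
    owner: str     # the plant's named compliance owner

    def message(self) -> str:
        """State the finding and the open questions, addressed to the owner."""
        return "\n".join([
            f"BLOCKING: {self.found} in {self.location}.",
            f"For {self.owner}:",
            f"- Does {self.supplier} hold the required registration?",
            "- Does an export authorization cover this disclosure?",
        ])


# Hypothetical sample values.
stop = RestrictedDataStop("ITAR marking", "the drawing title block",
                          "Supplier B", "the compliance owner")
print(stop.message())
```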

---

## Why these two and not the rest

Everything else this skill finds goes on the missing-items list and the user
decides. These two are different because **both produce a harm that lands
somewhere other than where the mistake was made**: on a supplier who built to
the wrong print, or on the plant as a compliance exposure.

A missing lead-time requirement produces a worse bid, and that is visible
immediately. These two are not visible until much later, which is exactly why
they are gates rather than warnings.
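
The difference between a gate and a warning can be sketched as a decision in
which the user's choice is consulted only after the hard stops are ruled out. A
minimal sketch; the finding labels and `may_proceed` are hypothetical.

```python
# Hypothetical labels for the two blocking findings.
HARD_STOPS = frozenset({"revision_mismatch", "restricted_data"})


def may_proceed(findings: set, user_accepts_gaps: bool) -> bool:
    """Decide whether the package may be assembled."""
    if findings & HARD_STOPS:
        return False  # gate: the user's choice is never consulted
    # Warning: anything left is a missing item, and the user decides.
    return not findings or user_accepts_gaps


with_gap = may_proceed({"missing_lead_time"}, user_accepts_gaps=True)
with_gate = may_proceed({"revision_mismatch"}, user_accepts_gaps=True)
```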
