# Quality clauses, and the suppliers who can meet them

---

## The clause list

These are the requirements a supplier must meet to be allowed to ship this part.
They are part of the price: a supplier quoting without them is quoting a
different job. They belong in the request, not in the purchase order afterwards.

| Clause | What it obliges the supplier to do |
|---|---|
| Certification | Hold a current registration to the applicable standard: ISO 9001 (general), AS9100 (aerospace), or IATF 16949 (automotive) |
| Material certification | Supply mill certs traceable to the heat or lot |
| First article inspection | Submit a full dimensional report on the first production part before running the balance |
| PPAP submission | Submit the automotive Production Part Approval Process package at a stated submission level. **The level changes the cost materially** |
| Certificate of conformance | Ship with a signed statement of conformance per lot |
| Right of access | Permit audits by us, our customer, and the regulator |
| Change notification | Notify us before changing process, sub-tier supplier, or location |
| Record retention | Hold records for a stated period |
| Lot traceability | Maintain lot identity through their process, which our own lot traceability depends on |
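
One way to make "quoting a different job" checkable is to treat each clause as
a name plus its stated detail, then compare the request against what the bid
acknowledged. A minimal sketch: `Clause`, `unquoted_clauses`, and the sample
values are hypothetical, and it assumes bids echo clauses back in a comparable
form.

```python
from dataclasses import dataclass


@dataclass(frozen=True)
class Clause:
    """One quality clause. The field names are hypothetical."""

    name: str
    detail: str = ""  # e.g. the standard, PPAP level, or retention period


def unquoted_clauses(required, acknowledged):
    """Return required clauses the bid did not acknowledge, in request order."""
    seen = set(acknowledged)
    # Name and detail must both match, so the wrong standard counts as a gap.
    return [clause for clause in required if clause not in seen]


# Illustrative values only.
required = [
    Clause("Certification", "IATF 16949"),
    Clause("Material certification"),
    Clause("Lot traceability"),
]
bid = [Clause("Certification", "ISO 9001"), Clause("Material certification")]
gaps = unquoted_clauses(required, bid)
```

Here `gaps` holds the IATF 16949 certification and lot traceability, so the
bid's price is not comparable with one that covers all three clauses.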

**PPAP level is not a detail.** Level 1 is essentially the part submission
warrant alone; level 3 adds a full package with dimensional results, material
and performance test results, process flow, PFMEA, and control plan. A bid
priced at the wrong level leaves that work unpriced, and it is one of the more
common cost surprises.
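
The cost gap between levels is easiest to see as a set difference. This sketch
models only levels 1 and 3 and only the items named in this section, which is
not the complete PPAP element list; `PPAP_CONTENTS` and `unpriced_ppap_items`
are hypothetical names.

```python
# Hypothetical, partial mapping: only the items named in this document.
PPAP_CONTENTS = {
    1: {"warrant"},
    3: {
        "warrant",
        "dimensional results",
        "material and performance test results",
        "process flow",
        "PFMEA",
        "control plan",
    },
}


def unpriced_ppap_items(required_level, quoted_level):
    """Return items the required level needs but the quoted level omits."""
    for level in (required_level, quoted_level):
        if level not in PPAP_CONTENTS:
            # Refuse to guess the contents of a level that is not modelled.
            raise ValueError(f"PPAP level {level} is not modelled")
    return sorted(PPAP_CONTENTS[required_level] - PPAP_CONTENTS[quoted_level])


missing = unpriced_ppap_items(required_level=3, quoted_level=1)
```

A level-1 bid against a level-3 requirement leaves all five supporting items in
`missing`.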

---

## Revision matters as much here as on the drawing

**Quote against the clause list at its current revision.** A superseded clause
list produces invalid bids in exactly the way a superseded drawing does, and it
is far less likely to be caught, because nobody reads the clause list twice.
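
A sketch of checking both revisions the same way, assuming each bid records the
drawing and clause-list revisions it was priced against. The `Bid` fields,
`stale_reasons`, and the revision letters are hypothetical, and treating a
missing revision as stale is an assumption.

```python
from dataclasses import dataclass
from typing import Optional


@dataclass(frozen=True)
class Bid:
    """Hypothetical record of the revisions a supplier priced against."""

    supplier: str
    drawing_rev: Optional[str]
    clause_rev: Optional[str]


def stale_reasons(bid, current_drawing_rev, current_clause_rev):
    """Return one reason per revision mismatch; an empty list means current."""
    checks = [
        ("drawing", bid.drawing_rev, current_drawing_rev),
        ("clause list", bid.clause_rev, current_clause_rev),
    ]
    # Exact equality: a missing revision (None) also fails, by assumption.
    return [
        f"{label} quoted at {quoted}, current is {current}"
        for label, quoted, current in checks
        if quoted != current
    ]


# Right drawing, superseded clause list.
reasons = stale_reasons(Bid("Supplier A", "D", "B"), "D", "C")
```

Comparing for equality rather than order avoids assuming how the plant's
revision scheme sorts.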

Where the clause set captured during `onboarding` is unavailable, **list the
clauses found on the current part record and flag the whole set as unverified.**
Do not assemble a plausible standard list from what plants usually require. A
confidently wrong clause list is worse than an admitted gap, because the buyer
will not re-check it.
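
The fallback rule can be sketched as a function with exactly two sources and no
default list. `ClauseSet` and `resolve_clause_set` are hypothetical names, and
using `None` to mean "the `onboarding` set is unavailable" is an assumption.

```python
from dataclasses import dataclass


@dataclass(frozen=True)
class ClauseSet:
    """Hypothetical result type carrying its own provenance."""

    clauses: tuple
    source: str
    verified: bool


def resolve_clause_set(onboarding_clauses, part_record_clauses):
    """Prefer the onboarding set; otherwise fall back and flag as unverified."""
    # Assumption: None marks the onboarding set as unavailable.
    if onboarding_clauses is not None:
        return ClauseSet(tuple(onboarding_clauses), "onboarding", True)
    # Only what the part record holds, even if that is nothing at all.
    return ClauseSet(tuple(part_record_clauses), "part record", False)


fallback = resolve_clause_set(None, ["Certificate of conformance"])
```

The flag sits on the whole set rather than on each clause.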

---

## Clauses vary by customer program: surface the variation, never merge it

The same part number can carry different requirements depending on which
customer's program it is being built for. One customer flows down AS9100 plus a
level-3 PPAP; another takes the same part under ISO 9001 with a certificate of
conformance.

**Surface the variation and let the buyer decide.** Do not merge the sets.

Merging fails in both directions and both are bad: take the union and you have
quoted the most expensive requirements onto every unit, so the price is wrong
and the plant loses money quietly forever. Take the intersection and you have
sourced parts that cannot legally ship to the stricter customer, which is a
nonconformance you have manufactured on purpose.
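
A small sketch using the two-customer example from this section: it reports the
sets side by side and computes both merges only to show how they go wrong. The
program names and `surface_variation` are hypothetical.

```python
def surface_variation(by_program):
    """Report each program's clauses separately and whether they differ."""
    distinct = {frozenset(clauses) for clauses in by_program.values()}
    return {
        "varies": len(distinct) > 1,
        "per_program": {p: sorted(c) for p, c in by_program.items()},
    }


# Hypothetical program names; the clauses are the ones from the example.
by_program = {
    "Program X": {"AS9100", "PPAP level 3"},
    "Program Y": {"ISO 9001", "Certificate of conformance"},
}
report = surface_variation(by_program)

# The two merges to avoid, computed only for comparison.
union = set.union(*by_program.values())  # every clause on every unit
intersection = set.intersection(*by_program.values())  # empty here
```

The union loads all four clauses onto every unit and the intersection, compared
by name, keeps none. `report` preserves both sets for the buyer to choose from.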

---

## Candidate suppliers

List the existing qualified suppliers for this commodity from the ERP vendor
records, plus the current supplier for comparison.

Where the trigger was a supplier-caused flag, the implicated supplier stays on
the list, clearly marked. The buyer needs to see the incumbent's price next to
the alternates, and sometimes the answer is a corrective action with the
incumbent rather than a switch.
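
These selection rules might look like the following. It is a sketch, not an ERP
integration: the vendor mapping, `build_candidates`, the mark labels, and the
sample suppliers are all hypothetical.

```python
def build_candidates(vendors, commodity, incumbent, implicated=None):
    """Return (supplier, marks) pairs, sorted by supplier name.

    `vendors` is hypothetical sample data: it maps each
    supplier name to the set of commodities it is qualified for.
    """
    names = {name for name, quals in vendors.items() if commodity in quals}
    names.add(incumbent)  # always shown for price comparison
    if implicated is not None:
        names.add(implicated)  # stays on the list, clearly marked
    candidates = []
    for name in sorted(names):
        marks = []
        if name == incumbent:
            marks.append("incumbent")
        if name == implicated:
            marks.append("implicated in trigger")
        candidates.append((name, marks))
    return candidates


vendors = {
    "Supplier A": {"castings"},
    "Supplier B": {"castings", "forgings"},
    "Supplier C": {"forgings"},
}
candidates = build_candidates(
    vendors, "castings", incumbent="Supplier A", implicated="Supplier A"
)
```

Supplier A stays in with both marks, Supplier B appears as the alternate, and
Supplier C drops out because it is not qualified for the commodity.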

### Single-source risk is the finding

**If exactly one qualified supplier exists, flag it loudly.** That is usually
more important than the sourcing package it appeared in.

When a part has one qualified supplier, a quality problem at that supplier
stops production, with no path around it. Sourcing an alternate is insurance:
by the time you discover you need it, it is too late to get it. That is
precisely why Chain 5 exists.
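
A minimal sketch of the check. `sourcing_risk_flag` and the message wording are
hypothetical.

```python
def sourcing_risk_flag(part_number, qualified_suppliers):
    """Return a headline flag when exactly one supplier qualifies, else None."""
    # De-duplicate so repeated vendor records do not hide a single source.
    unique = sorted(set(qualified_suppliers))
    if len(unique) == 1:
        return f"SINGLE SOURCE: {part_number} depends on {unique[0]}"
    return None


# Hypothetical part number; two records, one supplier.
flag = sourcing_risk_flag("PN-1001", ["Supplier A", "Supplier A"])
```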

### Requalification lead time is why starting early pays

An alternate supplier cannot simply start shipping. They have to be qualified
for this part: sample parts, first article inspection, often a full PPAP,
sometimes a site audit. **That takes weeks to months.**

State the expected requalification path with the candidate list, so nobody reads
an alternate source as available next month. The whole argument for starting a
sourcing action off the back of a quality finding is that the clock is long and
it has just started.
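
One way to attach that path to each alternate:
`requalification_note` and its flags are hypothetical.

```python
def requalification_note(supplier, ppap_level=None, site_audit=False):
    """Describe the expected requalification path for one alternate."""
    steps = ["sample parts", "first article inspection"]  # always required
    if ppap_level is not None:
        steps.append(f"PPAP level {ppap_level}")
    if site_audit:
        steps.append("site audit")
    # No ship date is computed: only the broad range is known at this point.
    return f"{supplier}: {', '.join(steps)} (weeks to months before shipping)"


note = requalification_note("Supplier B", ppap_level=3, site_audit=True)
```

The note names steps rather than a date, so an estimate nobody has confirmed
cannot be mistaken for a delivery commitment.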
