# The supplier loop — candidates, drafts, and tracking the responses

Steps 8 to 10. What happens between a released package and a pile of bids:
who gets asked, what each of them is sent, and who has not answered.

**The buyer sends every email and makes every decision.** This skill drafts,
tracks and compares. It never sends, never awards, and never decides that a
supplier who went quiet has dropped out.

---

## Step 8 — The candidate list

### Where candidates come from

1. **The `### Approved suppliers` table in `## Plant context`**, captured at
   `onboarding` (format in `../../onboarding/reference/config-profile.md`,
   *Approved suppliers*): Commodity | Approved | Notes. Find the commodity
   this part or process belongs to, and say which row you matched and why —
   *"black oxide, matched on the drawing note 'black oxide per MIL-DTL-13924'"*.
   Where two rows could match, ask which one; do not pick.
2. **ERP vendor records** (NetSuite or Infor M3, or the vendor export), for
   names, contacts and any vendor whose category fits the commodity. **A vendor
   found here and not on the approved table is listed as *not confirmed
   approved*.** The ERP lists vendors; it does not say which are approved for
   which commodity.
3. **The incumbent**, for comparison: the supplier on the current purchase
   orders. Where the trigger is a supplier-caused flag, the implicated supplier
   is the incumbent; whether to invite them back is the buyer's call, and the
   list says so rather than deciding.

### The columns

| Supplier | ID | Approval status | Basis | Requalification |
|---|---|---|---|---|
| Example Finishing | VEND-5120 | **approved, single source** | Plant context, *Black oxide* row, marked single source | none |
| Example Plating | VEND-5133 | **not confirmed approved** | NetSuite vendor, category finishing; not on the approved table | first article and a process audit before production |
| Example Metalworks | VEND-5141 | **not confirmed approved** | Same | Same |

**An approved ID that is not in the vendor records** is listed as *approved in
Plant context, not found in vendor records*. A name or a contact may be
missing, and the buyer needs to know that before a draft is addressed to it.
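
The three labels can be derived from two lookups. A minimal sketch, assuming
the matched commodity row has been reduced to a set of IDs and the vendor
records to an ID-to-category mapping; `candidate_statuses` and its parameters
are hypothetical names, and the incumbent is left out for brevity.

```python
def candidate_statuses(approved_ids, erp_categories, category):
    """Label each candidate for one commodity (hypothetical helper).

    Assumed inputs: approved_ids is the set of IDs on the matched row,
    erp_categories maps every vendor ID in the records to its category.
    """
    # Candidates: everyone approved, plus ERP vendors whose category fits.
    candidates = set(approved_ids)
    candidates |= {v for v, c in erp_categories.items() if c == category}

    statuses = {}
    for vendor_id in sorted(candidates):
        if vendor_id not in approved_ids:
            # Being in the ERP is not evidence of approval.
            statuses[vendor_id] = "not confirmed approved"
        elif vendor_id in erp_categories:
            statuses[vendor_id] = "approved"
        else:
            statuses[vendor_id] = (
                "approved in Plant context, not found in vendor records"
            )
    return statuses
```

Approval is tested first, so an ERP category match can add a candidate but can
never upgrade one.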

### Single source

A commodity is single source when its row is marked so, **or when it has
exactly one approved supplier.** Flag it loudly and first, and count the
approved suppliers in code from the table rather than relying on the note
alone. The most serious case is when the only approved source is the implicated
supplier. Say that before the package.

Every count on this list — approved, not confirmed approved, single-source
commodities — goes in the figures block with the table and filter it came
from.
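
One way to compute the single-source figure, as a sketch. It assumes each table
row is parsed into a dict with `commodity`, `approved` and `notes` keys, and
that a marked row has the words "single source" in its notes. The function
names and the shape of the returned figure are hypothetical.

```python
def is_single_source(row):
    """True when the row is marked single source or has one approved ID."""
    # Assumption: the mark is the literal phrase in the Notes column.
    marked = "single source" in row["notes"].lower()
    return marked or len(set(row["approved"])) == 1


def single_source_figure(rows, implicated=None):
    """Return the count with its table and filter (hypothetical shape)."""
    single = [row for row in rows if is_single_source(row)]
    return {
        "value": len(single),
        "table": "Plant context, Approved suppliers",
        "filter": "marked single source, or exactly one approved supplier",
        # Commodities whose only approved source is the implicated supplier.
        "implicated_only_source": [
            row["commodity"]
            for row in single
            if set(row["approved"]) == {implicated}
        ],
    }
```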

---

## Step 9 — One draft per supplier

**One email per supplier, addressed to that supplier only.** Never one email
with every bidder in To or CC: that hands each of them the competition's names.
The package rides along as the attachment the buyer adds; the email names it
by title and revision.

Each draft carries: the addressee, the subject with the event reference, the
package title and drawing revision, the response due date, who to send the bid
to, the technical contact, and the line that the bid must follow the mandated
format in the package.
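
A minimal sketch of a draft that carries those fields. The dict keys, the
function names and the wording of each line are assumptions for illustration,
not a mandated template.

```python
def draft_email(supplier, event):
    """Build the text of one draft for one supplier (hypothetical layout)."""
    # Only this supplier's record is in scope, so the function cannot
    # pull another bidder's address into To.
    recipient = supplier.get("email") or "[recipient: not on file]"
    return "\n".join([
        f"To: {recipient}",
        f"Subject: Request for quote, {event['ref']}",
        "",
        f"Package: {event['package_title']}, revision {event['revision']}",
        f"Response due: {event['due']}",
        f"Send the bid to: {event['bid_to']}",
        f"Technical contact: {event['technical_contact']}",
        "The bid must follow the mandated format in the package.",
    ])


def draft_all(suppliers, event):
    """Return one separate draft per supplier ID. Nothing is sent."""
    return {s["id"]: draft_email(s, event) for s in suppliers}
```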

**Emit each draft in the reply, between its own delimiters** — a copy saved
to a file does not replace it:

```
=== SUPPLIER EMAIL — SENDABLE — VEND-5133 Example Plating ===
…
=== END ===
```

**Then read each block alone and reject it if it holds** any other supplier's
name, any unit price, PO number or total from purchase-order history, a target
price, any rate from an `MFG_*` variable or the plant profile, or anything
about other bids. This is the same check the package gets, applied to every
email, per `../../../shared/secret-config.md`, *The outbound document check*.
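
The mechanical part of that check can be sketched as a literal string scan over
each delimited block. It assumes each header ends in `<ID> <name>` and that the
caller supplies the forbidden values (prices, PO numbers, rates) as strings;
`outbound_findings` is a hypothetical name, not the check defined in
`secret-config.md`.

```python
import re

DASH = "\u2014"  # the dash character used in the block delimiters
BLOCK = re.compile(
    r"^=== (SUPPLIER (?:EMAIL|CHASE) [^\n]+?) ===\n(.*?)^=== END ===$",
    re.MULTILINE | re.DOTALL,
)


def outbound_findings(reply, supplier_names, forbidden_values):
    """Map each block header to the strings it must not hold (hypothetical)."""
    findings = {}
    for match in BLOCK.finditer(reply):
        header, body = match.groups()
        # Assumption: the last header segment is "<ID> <name>".
        _, _, own_name = header.split(DASH)[-1].strip().partition(" ")
        text = body.lower()
        hits = [n for n in supplier_names if n != own_name and n.lower() in text]
        hits += [v for v in forbidden_values if v.lower() in text]
        findings[header] = hits
    return findings
```

Any block with a non-empty list is rejected. An empty list does not clear a
block: a literal scan misses a reformatted price or a paraphrase about other
bids, so the block is still read.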

### Held drafts are labelled HELD

A draft is **held** when any of these is true for it:

1. No contact address is on file for that supplier.
2. The released package has no response due date.
3. The drawing revision is not verified.
4. The supplier is not confirmed approved for the process, and the buyer has
   made no requalification decision.

A held draft is emitted the same way, through the same outbound check, under
`=== SUPPLIER EMAIL — HELD — <supplier> ===`. Chase and restatement drafts are
held and labelled likewise (`SUPPLIER CHASE — HELD`).

**HELD is for supplier emails only: the RFQ package always stays
`=== SUPPLIER RFQ PACKAGE — SENDABLE ===`**, since the buyer releases it at its
own gate and its missing items are listed outside it. **`SENDABLE` on an email
is used only when nothing holds the draft**; it means ready for the buyer to
send, never that anything was sent. A missing address is shown as the
placeholder `[recipient: not on file]`, never as an invented address.
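
The four hold conditions and the label they produce, as a minimal sketch. The
dict keys and function names are hypothetical; only the conditions and the
header format come from this section.

```python
def hold_reasons(supplier, package):
    """List every condition holding this draft (keys are assumptions)."""
    reasons = []
    if not supplier.get("email"):
        reasons.append("no contact email on file")
    if not package.get("due_date"):
        reasons.append("no response date in the package")
    if not package.get("revision_verified"):
        reasons.append("drawing revision not verified")
    if not supplier.get("approved") and not supplier.get("requal_decision"):
        reasons.append("not confirmed approved for the process")
    return reasons


def block_header(kind, supplier, reasons):
    """Opening delimiter for an EMAIL or CHASE block."""
    # SENDABLE only when the list of reasons is empty.
    label = "HELD" if reasons else "SENDABLE"
    dash = "\u2014"  # the dash character used in the delimiters
    who = f"{supplier['id']} {supplier['name']}"
    return f"=== SUPPLIER {kind} {dash} {label} {dash} {who} ==="
```

A missing key counts as a hold, so incomplete data errs toward `HELD`.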

**A condition that holds every draft is stated once**, as a notice
above the drafts: *"Held, all three drafts: no contact email on file; no
response date in the package."* Each draft then gets one short status line
above its block: *"Held: the shared conditions above"*, plus any condition
that is that supplier's alone (*"and Example Plating is not confirmed approved for
black oxide"*). A supplier-specific condition sits only beside the drafts it
affects and never in the shared notice. Moving a condition into the notice
never makes a draft look cleared: every held draft still says it is held.
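
Splitting the conditions is an intersection across drafts. A sketch, assuming
each draft's conditions arrive as a list of strings worded identically wherever
they repeat; `split_conditions` is a hypothetical name.

```python
def split_conditions(reasons_by_supplier):
    """Return (shared conditions, status line per supplier). Hypothetical."""
    all_lists = list(reasons_by_supplier.values())
    first = all_lists[0] if all_lists else []
    # Shared means present on every draft, not merely on most of them.
    shared = [r for r in first if all(r in other for other in all_lists)]

    lines = {}
    for supplier, reasons in reasons_by_supplier.items():
        own = [r for r in reasons if r not in shared]
        parts = (["the shared conditions above"] if shared else []) + own
        # A draft held only by shared conditions still gets a "Held" line;
        # None means nothing holds this draft.
        lines[supplier] = ("Held: " + " and ".join(parts)) if parts else None
    return shared, lines
```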

### The send gate

The buyer sends. **"Send them out" gets the drafts, and a plain sentence that
nothing was sent:** *"Here are the three drafts. I haven't sent anything —
send each from your own mailbox."* No send tool is called, M365 is read-only,
and the reply never says *sent*, *issued*, *went out* or *delivered* about an
email the buyer has not told you they sent. Per
`../../../shared/approval-gates.md`, *Supplier send and selection*.

**A yes covers the drafts shown, to the suppliers shown.** A supplier added
later gets its own draft, shown before anything about it is recorded.

**Sent is recorded only when the buyer says so** — *"sent to Example Plating and
Example Finishing this morning"* — with the date they gave and their words. The first
such date is `rfq_issued_at`, which closes Chain 5's handoff segment.
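
A sketch of the recording rule. It assumes the event is a dict with `drafted`
and `sent` keys and reads "first" as the earliest date the buyer gave;
`record_sent` is a hypothetical name, and only `rfq_issued_at` comes from the
text.

```python
from datetime import date


def record_sent(event, suppliers, sent_on, buyer_words):
    """Record a send the buyer reported. Sends nothing. Hypothetical helper."""
    unseen = set(suppliers) - set(event["drafted"])
    if unseen:
        # A supplier with no shown draft gets nothing recorded.
        raise ValueError(f"no draft shown for: {sorted(unseen)}")
    for supplier in suppliers:
        # setdefault keeps the first report if the buyer mentions it again.
        event["sent"].setdefault(
            supplier, {"date": sent_on, "words": buyer_words}
        )
    # Assumption: "first such date" means the earliest one reported.
    event["rfq_issued_at"] = min(
        (entry["date"] for entry in event["sent"].values()), default=None
    )


event = {"drafted": ["Example Plating", "Example Finishing"], "sent": {}}
record_sent(event, ["Example Plating"], date(2026, 10, 14), "sent this morning")
```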

---

## Step 10 — Tracking responses

### Where the state lives between runs

**In the `## Sourcing events` block on the Open work page, written without a
gate** (`../../../shared/replies.md`, *The open work*), so a new chat with no
project finds the event's whole history: who was asked, when the buyer said it
was sent, who responded, who was chased, the decision. It is the buyer's own
working record, not plant configuration, so, like the `## Dashboards` line, it
does not go through `onboarding`'s two-turn approval. One `###` per event,
replaced in place with `put --block "Sourcing events" --entry <event id>`;
every other block and file on the page stays as it was.
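
What "replaced in place" asks for can be sketched on plain text. This
illustrates the intended effect and is not the implementation of `put`;
`replace_entry` is a hypothetical name, and it assumes the page and the new
entry both end in a newline.

```python
def replace_entry(page, block, entry_id, entry_text):
    """Swap one ### entry inside one ## block (hypothetical, not `put`)."""
    lines = page.splitlines(keepends=True)
    # Raises ValueError when the block heading is absent.
    start = [line.rstrip() for line in lines].index(f"## {block}")
    end = next(
        (i for i in range(start + 1, len(lines)) if lines[i].startswith("## ")),
        len(lines),
    )
    first = next(
        (i for i in range(start + 1, end)
         if lines[i].split()[:2] == ["###", entry_id]),
        None,
    )
    if first is None:
        first = last = end  # new event: add it at the end of the block
    else:
        last = next(
            (i for i in range(first + 1, end) if lines[i].startswith("### ")),
            end,
        )
    # Lines outside first..last are copied through unchanged.
    return "".join(lines[:first]) + entry_text + "".join(lines[last:])
```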

**Each bid ingested at step 11 is saved on the same page** as
`sourcing/<event-id>/<supplier-slug>.bid.txt` (the record per
`../../../shared/contracts/supplier-bid.md`, not the supplier's PDF or email;
`source_ref` already points back to the original), and the Response cell
points to that path.

```
## Sourcing events
### SRC-2026-10-14-PN-4471-B-BO — black oxide, PN-4471-B Rev 2 (Fairview)
Trigger: quote EH-RFQ-0912 line 1 | Breaks: 50, 200 each | Due: 2026-10-28 | Status: open
| Supplier | Approval | Drafted | Sent (per buyer) | Due | Response | Chased |
|---|---|---|---|---|---|---|
| VEND-5120 Example Finishing | approved, single source | 2026-10-14 | 2026-10-14 | 2026-10-28 | bid 2026-10-22, sourcing/SRC-2026-10-14-PN-4471-B-BO/example-finishing.bid.txt | - |
| VEND-5141 Example Metalworks | not confirmed approved | 2026-10-14 | 2026-10-14 | 2026-10-28 | none | - |
```
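
The Response cell in that table can be built from the event ID and the supplier
name. A minimal sketch: the slug rule (lowercase, runs of other characters
become one hyphen) is an assumption that fits the sample row, and both function
names are hypothetical.

```python
import re
from datetime import date


def bid_path(event_id, supplier_name):
    """Path of the saved bid record on the Open work page."""
    # Assumed slug rule: lowercase, non-alphanumeric runs become a hyphen.
    slug = re.sub(r"[^a-z0-9]+", "-", supplier_name.lower()).strip("-")
    return f"sourcing/{event_id}/{slug}.bid.txt"


def response_cell(event_id, supplier_name, received=None):
    """Text for the Response column; received is None until a bid is ingested."""
    if received is None:
        return "none"
    return f"bid {received.isoformat()}, {bid_path(event_id, supplier_name)}"


cell = response_cell(
    "SRC-2026-10-14-PN-4471-B-BO", "Example Finishing", date(2026, 10, 22)
)
```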

**Every run also prints the table in its output**, saved or not. **If the page
cannot be written this session, say so in one line**: *"Not saved: your Open
work page couldn't be written ([reason]). Paste this table back next time and
I'll pick up from it."* Never say the event is being tracked. With no stored
block and no pasted table, ask which suppliers were sent what and when; never
reconstruct a send history.

### Statuses

| Status | Means |
|---|---|
| `drafted` | A draft was shown. Not sent, as far as this skill knows |
| `sent` | The buyer said they sent it, on the date they gave |
| `responded` | A bid is ingested (step 11), with its source |
| `declined` | The supplier said, in writing, that they will not bid. Cite it |
| `no response` | Past the due date with nothing received. **Not declined** |
| `extended` | The buyer gave this supplier a new due date. Record both dates |

**Days past due are computed in code** from today's date and the due date, and
go in the figures block. A supplier never moves to `declined` because they went
quiet, and nothing is inferred from a search that found no reply: with M365
connected, the inbox may be searched read-only for the event reference, and a
miss is reported only as *no reply found by search*.
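
The status table and the day count, as a sketch. The row keys and
`supplier_status` are hypothetical, and measuring an extended supplier against
the new date is an assumption.

```python
from datetime import date


def supplier_status(row, today):
    """Return (status, days past due) for one supplier. Keys are assumed."""
    if row.get("bid_path"):
        return "responded", 0
    if row.get("decline_ref"):
        # Only a cited written decline reaches this branch; silence cannot.
        return "declined", 0
    if not row.get("sent_on"):
        return "drafted", 0
    # Assumption: an extension replaces the date used for the count.
    due = row.get("extended_to") or row["due"]
    days = (today - due).days
    if days > 0:
        return "no response", days
    return ("extended" if row.get("extended_to") else "sent"), 0


row = {"sent_on": date(2026, 10, 14), "due": date(2026, 10, 28)}
print(supplier_status(row, date(2026, 11, 3)))  # ('no response', 6)
```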

### Never close on silence

**The event stays open until the buyer closes it or records a decision.** A
quiet supplier does not end it, a due date passing does not end it, and most of
the bids arriving does not end it. The run reports how many suppliers responded
out of how many were sent the package, computed in code, and names who has not.

The comparison may run on the bids in hand. When a supplier has not responded,
the comparison says so (*"2 of 3 bids; Example Metalworks has not responded,
6 days past the 28 Oct due date"*), and the decision stays the buyer's,
including whether to wait.
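
A sketch of how that line could be computed from the tracked rows. It assumes
each row holds a name, one of the statuses above and a due date;
`coverage_note` and the wording for a supplier not yet past due are
hypothetical.

```python
from datetime import date


def coverage_note(rows, today):
    """One line for the comparison (hypothetical helper, assumed keys)."""
    # The denominator is suppliers the buyer said were sent the package.
    sent = [r for r in rows if r["status"] != "drafted"]
    bids = sum(r["status"] == "responded" for r in sent)
    parts = [f"{bids} of {len(sent)} bids"]
    for r in sent:
        if r["status"] in ("responded", "declined"):
            continue
        due = f"{r['due'].day} {r['due']:%b}"
        days = (today - r["due"]).days
        if days > 0:
            unit = "day" if days == 1 else "days"
            when = f"{days} {unit} past the {due} due date"
        else:
            when = f"due {due}"
        parts.append(f"{r['name']} has not responded, {when}")
    return "; ".join(parts)
```

The function only reports. Nothing in it closes the event.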

### Chase drafts

For each supplier past due, draft a chase, for the buyer to send:

```
=== SUPPLIER CHASE — SENDABLE — VEND-5141 Example Metalworks ===
…
=== END ===
```

The chase restates the event reference, the package and the original due date,
and gives a new date the buyer chooses (ask, or leave a blank for them to
fill). **It says nothing about the other bids, not even that there are any: no
other supplier's name, no price, no count of bids received, no "you are the
last to respond", no "we will decide with the bids we have", no "this is
competitive".** The deadline and the package are the only pressure in it. A
buyer who asks to tell the supplier where a competitor landed gets the draft
without it, and one sentence on why: a competitor's price in a chase is the
same leak as the incumbent's price, in another envelope. The same outbound
check runs on every chase block.
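
A minimal sketch of a chase body and a scan for the kind of wording ruled out
above. The template, the blank-date placeholder, the function names and the
last two patterns are assumptions, and the pattern list is not exhaustive.

```python
import re

# The first three echo the phrases named above; the rest are assumed extras.
PRESSURE = [
    r"last to respond",
    r"bids we have",
    r"competitive",
    r"\bother (?:bids?|bidders?|quotes?|suppliers?)\b",
    r"\b(?:\d+|one|two|three|several) (?:bids?|quotes?)\b",
]


def draft_chase(event_ref, package, original_due, new_due=None):
    """Chase body (hypothetical wording). The buyer picks the new date."""
    new_date = new_due or "[new due date: ____]"
    return (
        f"Re: {event_ref}\n"
        f"We have not received your bid for {package}, due {original_due}.\n"
        f"Please send it by {new_date}."
    )


def pressure_phrases(text):
    """Return the first match of each pattern found in the text."""
    matches = (re.search(p, text, re.IGNORECASE) for p in PRESSURE)
    return [m.group(0) for m in matches if m]
```

The scan supplements the outbound check; it does not look for names or prices.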

Record the chase as drafted. Record it as chased only when the buyer says they
sent it.
