---
name: trade-study-report
description: "Turns a filled-in trade study matrix and its analysis results into a scored comparison and a decision memo, with every score cited to its source. Runs the sensitivity analysis every time — where the winner flips, which criterion the decision actually rests on, whether an option never wins under any plausible weighting — because a recommendation with no sensitivity check is a spreadsheet, not a decision. Disqualifies options that violate a hard constraint rather than scoring them low. Consumes design-space-explore's variant manifest when one exists, or a matrix filled in by hand when it doesn't. Use when someone says \"compare these options,\" \"write the trade study,\" \"which design should we pick,\" \"score these against the requirements,\" or \"how sensitive is this decision to the weighting.\""
compatibility: "Requires none. Reads a trade study matrix and analysis results from Microsoft 365 documents, a variant manifest from design-space-explore when one exists, and the ERP (Oracle NetSuite or Infor M3) for cost when connected. Runs entirely from a filled-in matrix and pasted figures, with no connector and no CAD backend."
---

# Trade Study Report

A trade study is the formal way an engineering team chooses between design
options: criteria that matter, weights on how much, options scored against
each one, a weighted total that ranks them, and a memo that defends the pick
in review.

**The analysis is the expert work; the memo is assembly.** An engineer runs
the simulations, then loses a day or more turning results into a document:
assembling scores, writing up the reasoning, formatting a table, and
defending the pick the first time someone asks "what if cost mattered more?"
This skill does the assembly.

**It does not run analysis.** It reads scores that already exist — from
`design-space-explore`'s variant manifest, from a simulation report, from
engineering judgment stated plainly as judgment — and turns them into a
ranked, defensible comparison.

**Quick start**

```
→ Load the matrix: criteria, weights, options, scores. Weights sum to 100?
→ Every option scored against every criterion? Report the gap, never impute
→ Compute weighted totals and rank
→ Run the sensitivity analysis. Always — never optional
→ Check constraint compliance separately. A violation disqualifies, never
  just lowers a score
→ Write the memo: recommendation, reasoning, what was ruled out, risks
→ Produce the scored comparison table, reviewable
```

---

## Inputs

**First, find the plant setup.** From the task's own folder (never `cd` into
the plugin), run
`python3 -I <this skill's folder>/../../shared/scripts/plant_setup.py find`
and complete its `setup_page_first` step. Then read the profile at
`profile_path` and any rates at `rates_path`, per `../../shared/replies.md`.

| Input | Source | Form |
|---|---|---|
| Trade study matrix — criteria, weights, options | M365 (Excel/Word), or defined in conversation | XLSX / DOCX / conversation |
| Analysis results per option | M365 (simulation reports, test data, spreadsheets) | Documents / CSV |
| Variant manifest | `design-space-explore` output | `../../shared/contracts/variant-manifest.md` |
| Requirements and constraints | M365 requirements document | Documents |
| The plant's trade study memo template | `## Plant context`, captured during `onboarding` | Template |
| Prior trade studies | M365 | Documents — for format and precedent |
| Cost data per option | ERP cost: NetSuite standard cost, or Infor M3 last purchase price (`../../shared/erp-connectors.md`); or estimates | Connector / documents |

---

## Workflow

### Step 1 — Load the matrix

Criteria, weights, options, scores. **Validate that weights sum to 100**,
and that every option is scored against every criterion.

**Report gaps rather than imputing a score.** An unscored cell is a
finding, not a zero — filling it in with a guess is exactly the failure
this step exists to prevent. Read `reference/matrix-and-scoring.md`.
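
A minimal sketch of both checks, assuming the matrix has already been read
into plain dictionaries. The function name, the data shapes, and every
criterion, option, and number here are hypothetical.

```python
import math


def validate_matrix(weights, options, scores):
    """Return a list of findings; an empty list means the matrix is complete.

    Assumed shapes: weights maps criterion -> percent, and scores maps
    (option, criterion) -> raw score.
    """
    findings = []
    total = sum(weights.values())
    if not math.isclose(total, 100.0, abs_tol=1e-6):
        # Reported as found; the weights are never rescaled here.
        findings.append(f"Weights sum to {total:g}, not 100")
    for option in options:
        for criterion in weights:
            # `is None` keeps a real score of 0 distinct from an empty cell.
            if scores.get((option, criterion)) is None:
                findings.append(f"{option} is unscored on {criterion}")
    return findings


# Hypothetical matrix with one bad weight total and one empty cell.
weights = {"cost": 30, "mass": 25, "stiffness": 40}
scores = {
    ("A", "cost"): 4, ("A", "mass"): 0, ("A", "stiffness"): 3,
    ("B", "cost"): 2, ("B", "mass"): 5,
}
findings = validate_matrix(weights, ["A", "B"], scores)
print(findings)  # ['Weights sum to 95, not 100', 'B is unscored on stiffness']
```

The function only returns findings. It has no code path that repairs the
matrix, so a gap cannot be filled by accident.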

**When the options come from a `design-space-explore` manifest, three
manifest-level signals surface here, before any scoring happens** — per
`../../shared/contracts/variant-manifest.md`:

- A variant with `status: regeneration_failed` or `status: skipped` is
  listed as an unevaluated option, excluded from the ranking, and stated
  as excluded — never scored, never silently dropped from the list.
- A non-empty `requested_not_driving` means part of the requested design
  space was never explored. Say so.
- `variant_count_confirmed: false` means the variant set itself was never
  confirmed with the engineer before generation. Note that in the report.
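
The three signals can be sketched as a triage pass over a parsed manifest.
The contract file defines the full schema.

```python
UNEVALUATED = {"regeneration_failed", "skipped"}


def triage_manifest(manifest):
    """Split variants into rankable and unevaluated, and collect report notes."""
    rankable, unevaluated, notes = [], [], []
    for variant in manifest["variants"]:
        if variant["status"] in UNEVALUATED:
            # Kept in its own list and stated as excluded, never scored.
            unevaluated.append(variant["variant_id"])
            notes.append(f"{variant['variant_id']} excluded: {variant['status']}")
        else:
            rankable.append(variant["variant_id"])
    unexplored = manifest.get("parametric_check", {}).get("requested_not_driving")
    if unexplored:  # a list of parameter names
        notes.append("Never explored: " + ", ".join(unexplored))
    if manifest.get("variant_count_confirmed") is False:
        notes.append("Variant set was not confirmed before generation")
    return rankable, unevaluated, notes


# Hypothetical manifest that trips all three signals.
manifest = {
    "variants": [
        {"variant_id": "V1", "status": "generated"},
        {"variant_id": "V2", "status": "regeneration_failed"},
    ],
    "parametric_check": {"requested_not_driving": ["rib_count"]},
    "variant_count_confirmed": False,
}
rankable, unevaluated, notes = triage_manifest(manifest)
print(rankable, unevaluated)  # ['V1'] ['V2']
```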

### Step 2 — Ingest analysis results

Map each result to its criterion and option, **citing the source document
for every score.**

Where the source is `design-space-explore`'s variant manifest, read scores
from each variant's `properties` and `analysis_results` — never re-derive a
number the manifest already computed, and never re-run an analysis this
skill doesn't perform.
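
One way to keep the citation attached is to make the source part of the
score itself. In the manifest, each entry under `properties` carries its
unit, a property the model could not compute is absent, and
`analysis_results` can be null; the file name and the values are
hypothetical.

```python
from typing import NamedTuple


class CitedScore(NamedTuple):
    value: dict  # the manifest entry, with its uom
    source: str  # where the number was read from


def read_scores(variant, field_map, manifest_name):
    """Copy values out of one manifest variant, each with its citation.

    field_map (assumed shape) maps criterion -> (section, field).
    Returns the cited scores and the criteria that had no value.
    """
    scores, gaps = {}, []
    for criterion, (section, field) in field_map.items():
        value = (variant.get(section) or {}).get(field)
        if value is None:
            gaps.append(criterion)  # reported, not derived from other fields
            continue
        source = f"{manifest_name}: {variant['variant_id']}.{section}.{field}"
        scores[criterion] = CitedScore(value, source)
    return scores, gaps


# Hypothetical variant with a mass value but no volume and no analysis yet.
variant = {
    "variant_id": "V1",
    "properties": {"mass": {"value": 2.4, "uom": "kg"}},
    "analysis_results": None,
}
field_map = {
    "mass": ("properties", "mass"),
    "volume": ("properties", "volume"),
}
scores, gaps = read_scores(variant, field_map, "manifest.yaml")
print(scores["mass"].source)  # manifest.yaml: V1.properties.mass
print(gaps)                   # ['volume']
```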

### Step 3 — Compute weighted totals and rank

Normalized score × weight, summed across criteria, gives each option's
total. Rank the options by that total.

**Criterion direction must be explicit and verified before this step
runs.** Some criteria are lower-is-better — mass, cost — and some are
higher-is-better. Getting one backward silently inverts the result, and
nothing about the arithmetic will look wrong when it happens. Read
`reference/matrix-and-scoring.md`.
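
A minimal sketch of the arithmetic, using ratio normalization (the default
method for a measured criterion in the reference file). The
criteria, weights, and raw values are hypothetical, and the second call
shows what one backward direction does to the result.

```python
def normalize(column, direction):
    """Ratio-normalize option -> raw value onto 0..1, where 1 is best."""
    if direction not in ("higher", "lower"):
        raise ValueError(f"direction must be explicit, got {direction!r}")
    if direction == "lower":
        best = min(column.values())
        return {opt: best / v for opt, v in column.items()}
    best = max(column.values())
    return {opt: v / best for opt, v in column.items()}


def rank(criteria, raw):
    """criteria (assumed shape) maps name -> (weight, direction)."""
    totals = dict.fromkeys(raw, 0.0)
    for name, (weight, direction) in criteria.items():
        column = {opt: raw[opt][name] for opt in raw}
        for opt, score in normalize(column, direction).items():
            totals[opt] += weight * score
    ranked = sorted(totals.items(), key=lambda item: item[1], reverse=True)
    return [(opt, round(total, 1)) for opt, total in ranked]


# Hypothetical raw values in their own units.
raw = {
    "A": {"cost": 100, "mass": 4.0, "stiffness": 50},
    "B": {"cost": 150, "mass": 2.0, "stiffness": 90},
    "C": {"cost": 200, "mass": 3.0, "stiffness": 70},
}
criteria = {"cost": (30, "lower"), "mass": (25, "lower"), "stiffness": (45, "higher")}
print(rank(criteria, raw))  # [('B', 90.0), ('A', 67.5), ('C', 66.7)]

# Same data with stiffness marked backward: the second-place option now wins.
backward = {**criteria, "stiffness": (45, "lower")}
print(rank(backward, raw))  # [('A', 87.5), ('B', 70.0), ('C', 63.8)]
```

Both rankings are plausible-looking numbers between 0 and 100, which is why
the direction has no default value in the sketch.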

### Step 4 — Run the sensitivity analysis

**Always. Never optional.** Vary the weights across a plausible range and
report where the winner flips, which criterion the decision actually rests
on, and which options win under which weighting regimes.

**This is the most valuable part of the skill and the part most often
skipped.** Weights are subjective: somebody decided cost counts for 30% and
mass for 25%. A recommendation with no sensitivity check hides how much the
result depends on that choice. Read
`reference/sensitivity-analysis.md`.
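
A sketch of one approach, a one-at-a-time weight sweep: move a single weight
and rescale the others proportionally so the total stays at 100. The ±15
point range, the whole-number weights, and the normalized scores are
assumptions for illustration.

```python
def winner(weights, scores):
    """Option with the highest weighted total under these weights."""
    return max(scores, key=lambda o: sum(w * scores[o][c] for c, w in weights.items()))


def reweight(weights, criterion, value):
    """Set one weight and rescale the rest so all weights still sum to 100."""
    rest = 100 - weights[criterion]  # assumes the other weights are not all zero
    return {c: value if c == criterion else w * (100 - value) / rest
            for c, w in weights.items()}


def sweep(weights, scores, span=15):  # span is an assumed plausible range
    """Return the baseline winner, nearest flip per criterion, and non-winners."""
    baseline = winner(weights, scores)
    flips, seen = {}, {baseline}
    for criterion, base in weights.items():
        values = range(max(0, base - span), min(100, base + span) + 1)
        # Visit weights nearest the baseline first, so the first flip is the closest.
        for value in sorted(values, key=lambda v: abs(v - base)):
            won = winner(reweight(weights, criterion, value), scores)
            seen.add(won)
            if won != baseline and criterion not in flips:
                flips[criterion] = (value, won)
    return baseline, flips, set(scores) - seen


# Hypothetical weights and already-normalized scores (1.0 is best).
weights = {"cost": 30, "mass": 25, "stiffness": 45}
scores = {
    "A": {"cost": 1.0, "mass": 0.4, "stiffness": 0.6},
    "B": {"cost": 0.4, "mass": 0.9, "stiffness": 0.8},
    "C": {"cost": 0.2, "mass": 0.3, "stiffness": 0.5},
}
baseline, flips, never_wins = sweep(weights, scores)
# The criterion needing the smallest move to change the winner.
pivot = min(flips, key=lambda c: abs(flips[c][0] - weights[c]))
print(baseline, pivot, never_wins)  # B cost {'C'}
print(flips)  # {'cost': (34, 'A'), 'mass': (19, 'A'), 'stiffness': (33, 'A')}
```

In this made-up case B wins, but raising cost from 30 to 34 hands the
decision to A. A one-at-a-time sweep does not cover regimes where several
weights move together; those can be checked by passing each named regime to
`winner` directly.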

### Step 5 — Check constraint compliance, separately from scoring

An option that violates a hard requirement is **disqualified, not
low-scoring.** These are different things, mixing them is a common error,
and this skill keeps them apart throughout — a disqualified option never
appears in the ranked comparison, only in its own list with the violated
requirement named.
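
A minimal sketch of the split, assuming each hard requirement can be written
as a comparison against a limit. The requirement labels, fields, limits, and
option values are hypothetical.

```python
import operator


def split_by_compliance(options, constraints):
    """Separate compliant options from disqualified ones.

    constraints (assumed shape): (label, field, comparison, limit) tuples.
    A missing field raises KeyError instead of passing silently.
    """
    compliant, disqualified = [], {}
    for name, values in options.items():
        violated = [label for label, field, holds, limit in constraints
                    if not holds(values[field], limit)]
        if violated:
            disqualified[name] = violated  # listed with its cause, never ranked
        else:
            compliant.append(name)
    return compliant, disqualified


# Hypothetical hard requirements and option values.
constraints = [
    ("REQ-1: mass at most 3.5 kg", "mass_kg", operator.le, 3.5),
    ("REQ-2: safety factor at least 1.5", "safety_factor", operator.ge, 1.5),
]
options = {
    "A": {"mass_kg": 4.0, "safety_factor": 2.1},
    "B": {"mass_kg": 2.0, "safety_factor": 1.8},
}
compliant, disqualified = split_by_compliance(options, constraints)
print(compliant)     # ['B']
print(disqualified)  # {'A': ['REQ-1: mass at most 3.5 kg']}
```

No weight or score enters this check. If the normalization depends on the
set of options, as min-max scaling does, removing an option can shift the
remaining scores, so Steps 3 and 4 would need recomputing on the compliant
set.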

### Step 6 — Write the decision memo

Recommendation, reasoning, the sensitivity finding, what was ruled out and
why, and the residual risks in the recommended option. Read
`reference/decision-memo.md`.

**Write it in the plant's own memo template where one was captured at
`onboarding`.** A trade study goes into the design record and gets defended
in a review, so it has to arrive in the shape that record expects. Without a
template, fall back to prior trade studies for format, then to a neutral
structure, and name which was used, so nobody mistakes a fallback format for
the plant's own.

### Step 7 — Produce the scored comparison table

In a reviewable format, per Output below.

---

## Approval gates

**This skill recommends; it does not decide.** The memo is a draft an
engineer reviews, signs, and defends in the design review. Nothing here
commits the plant to a design choice, just as `customer-inquiry-intake` only
recommends a bid and `root-cause-capa` ranks candidate causes without
concluding.

Nothing is written back to any system of record.

---

## Output

**Every document this skill produces is printed in the reply, in full.**
Saving a copy to a file as well is fine (Word or Excel per
`../../shared/replies.md`, never `.txt`); a file *instead of* the reply is not.
The person reads the reply, and every delimited block and outbound check lives
in it — a document only on disk has been neither seen nor checked.
**A record handed to another skill is saved and summarised, never pasted as
raw YAML**; memory blocks are written where the plant's memory lives; and the
name on an approval is asked, never taken from the account. All three per
`../../shared/replies.md`.

**The scored comparison table** — options × criteria, weighted, ranked,
with every score cited to its source. **Each cell shows its contribution**
(normalized score × weight) beside the raw score, so a reader can see where a
total came from without a calculator, and **the table carries an explicit
rank column** rather than leaving the order to be inferred from the totals.
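
One possible layout, sketched as a Markdown table where each cell reads
`raw (contribution) [source]`. The normalized scores use ratio
normalization; the source tags and raw values are hypothetical.

```python
def comparison_table(weights, cells):
    """Render a ranked table.

    cells (assumed shape): option -> criterion -> (raw, normalized, source).
    """
    def row(items):
        return "| " + " | ".join(items) + " |"

    totals = {opt: sum(w * cells[opt][c][1] for c, w in weights.items())
              for opt in cells}
    header = ["Rank", "Option", *(f"{c} ({w}%)" for c, w in weights.items()), "Total"]
    lines = [row(header), row(["---"] * len(header))]
    ranked = sorted(totals, key=totals.get, reverse=True)
    for rank, opt in enumerate(ranked, start=1):
        parts = []
        for criterion, weight in weights.items():
            raw, normalized, source = cells[opt][criterion]
            # Contribution = normalized score x weight, shown beside the raw score.
            parts.append(f"{raw} ({normalized * weight:.1f}) [{source}]")
        lines.append(row([str(rank), opt, *parts, f"{totals[opt]:.1f}"]))
    return "\n".join(lines)


# Hypothetical two-option study; S1 and S2 stand in for source documents.
# Both criteria are lower-is-better, so each normalized score is best / value.
weights = {"cost": 40, "mass": 60}
cells = {
    "A": {"cost": (100, 1.0, "S1"), "mass": (4.0, 2.0 / 4.0, "S2")},
    "B": {"cost": (150, 100 / 150, "S1"), "mass": (2.0, 1.0, "S2")},
}
table = comparison_table(weights, cells)
print(table)
# | Rank | Option | cost (40%) | mass (60%) | Total |
# | --- | --- | --- | --- | --- |
# | 1 | B | 150 (26.7) [S1] | 2.0 (60.0) [S2] | 86.7 |
# | 2 | A | 100 (40.0) [S1] | 4.0 (30.0) [S2] | 70.0 |
```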

**The sensitivity analysis** — flip points, the most decision-sensitive
criterion, and the regime-by-regime winners.

**The decision memo** — recommendation, reasoning, the sensitivity finding,
ruled-out options with their cause, and the residual risks in the
recommended option.

**The constraint compliance summary** — disqualified options listed
separately from the ranked ones, each with the requirement it violated.

**The memo is a controlled document**: it follows the plant's own trade study
template, per `../../shared/artifact-style.md`, and is never restyled. Where
no template is on file, fall back to prior trade studies for format, then to
a plain neutral format, and say the template is missing. Only a separate
internal comparison view, which the team refers back to in review, uses the
house artifact style.

---

## Edge cases and failure modes

- **Weights don't sum to 100** — report it. Do not normalize silently.
- **An option is unscored on a criterion** — report the gap. Never impute a
  score.
- **Two options are within noise of each other** — say so explicitly rather
  than presenting a false winner.
- **Scores are on inconsistent scales** — 1–5 against 1–10 against raw
  units. Normalize, and show the normalization.
- **Some criteria are lower-is-better, some higher-is-better** — direction
  must be explicit per criterion. Getting it wrong silently inverts the
  result.
- **No analysis results yet, only the matrix** — produce the scored
  comparison and clearly mark it as judgment-based, not analysis-based.
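
The within-noise case can be sketched as a margin check on the weighted
totals. The noise margin is an assumption the engineer would supply from the
uncertainty in the scores; the totals here are hypothetical.

```python
def leading_group(totals, noise):
    """Options whose total is within `noise` points of the best, best first.

    More than one name means the study has no clear winner at that margin.
    """
    ranked = sorted(totals, key=totals.get, reverse=True)
    best = totals[ranked[0]]
    return [opt for opt in ranked if best - totals[opt] <= noise]


# Hypothetical totals; the noise margins are assumed inputs, not plant defaults.
totals = {"A": 67.0, "B": 70.5, "C": 36.0}
print(leading_group(totals, noise=5.0))  # ['B', 'A']
print(leading_group(totals, noise=2.0))  # ['B']
```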

---

## Degradation

Runs entirely from a filled-in matrix and pasted figures, with no
connector and no CAD backend at all.

| Not available | What happens |
|---|---|
| A variant manifest from `design-space-explore` | The matrix and its options come from a document or conversation instead. A hand-authored manifest with `cad_backend: none` is a valid, complete input, not a fallback — per `../../shared/contracts/variant-manifest.md` |
| Analysis results, on every option | The comparison runs on judgment alone and **says so, throughout** — every score reads as judgment-based, never presented as analysis-based |
| Analysis results, on some options | Score what is analyzed, report the gap per unanalyzed option, and **never impute a score** to fill it in |
| ERP cost | Price from a supplied estimate or a document, with its source, rather than leaving cost unscored |
| The plant's memo template | Fall back to prior trade studies for format; failing that, a neutral memo structure — and **say which**, because `onboarding`'s gaps list promises exactly this degradation |
| Prior trade studies | Use a neutral memo structure and say the plant's own format was not available |

---

## Chain position

**Not part of a named chain.** Consumes from `design-space-explore`
directly — the same producer-consumer relationship `breakdown-diagnosis`
has with `daily-production-report` in Chain 4.

**Metric.** Design decisions per quarter; design cycle time.

---

## Reference files

| File | Load when |
|---|---|
| `reference/matrix-and-scoring.md` | Steps 1 to 3 — validating the matrix, citing scores, normalization, criterion direction |
| `reference/sensitivity-analysis.md` | Step 4 — always, before ranking is presented as final |
| `reference/decision-memo.md` | Steps 5 to 7 — constraint compliance, the memo, the comparison table |
| `../../shared/contracts/variant-manifest.md` | Steps 1 and 2: surfacing manifest-level signals, then reading scores from a generated or hand-authored manifest |
