# Constraint compliance, the memo, and the comparison table

---

## Disqualified, not low-scoring

An option that violates a hard requirement — exceeds the envelope, misses
a mandatory certification, fails a pass/fail load case — is **disqualified,
not low-scoring.**

Mixing the two is a common error and it fails in a specific, dangerous
way: a disqualified option folded into the scored ranking can still win on
weighted total if it scores well enough on everything else, and a reviewer
skimming the ranking sees a winner rather than a design that legally
cannot ship.

**Keep the two lists separate throughout:**

- The **ranked comparison** holds only options that meet every hard
  requirement.
- The **constraint compliance summary** holds every disqualified option,
  with the specific requirement it violated named plainly. A disqualified
  option never appears at the bottom of the ranking as a low score.

> *"Option D is excluded from the ranking: it exceeds the 400 mm envelope
> constraint at 412 mm. This is disqualifying, not a scoring penalty; see
> the constraint compliance summary."*
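
One way to keep the lists separate is to filter before sorting, so a
disqualified option never reaches the ranking step. A minimal sketch,
assuming the weighted totals are already computed. The `Option` type, the
helper names, and every number except Option D's 412 mm against the 400 mm
limit are hypothetical.

```python
from dataclasses import dataclass
from typing import Callable, Optional


@dataclass(frozen=True)
class Option:  # hypothetical shape, for illustration only
    name: str
    envelope_mm: float
    weighted_total: float


# A check returns a violation message, or None when the option passes.
Check = Callable[[Option], Optional[str]]


def envelope_check(limit_mm: float) -> Check:
    def check(option: Option) -> Optional[str]:
        if option.envelope_mm > limit_mm:
            return (f"exceeds the {limit_mm:g} mm envelope constraint "
                    f"at {option.envelope_mm:g} mm")
        return None
    return check


def split_options(options: list[Option], checks: list[Check]):
    """Return (ranked comparison, constraint compliance summary)."""
    ranked: list[Option] = []
    compliance: dict[str, list[str]] = {}
    for option in options:
        violations = [msg for check in checks
                      if (msg := check(option)) is not None]
        if violations:
            compliance[option.name] = violations  # kept out of the ranking
        else:
            ranked.append(option)
    ranked.sort(key=lambda o: o.weighted_total, reverse=True)
    return ranked, compliance


# Hypothetical data: D has the highest total but breaks the envelope.
options = [Option("A", 380, 0.71), Option("B", 395, 0.78),
           Option("D", 412, 0.91)]
ranked, compliance = split_options(options, [envelope_check(400)])
print([o.name for o in ranked])  # ['B', 'A']
print(compliance)
```

Had D been sorted with the others, its 0.91 would have put it first.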

---

## What the memo contains

The memo is the document that gets read in the review and defended
afterward. It carries:

| Section | Content |
|---|---|
| Recommendation | The option, stated plainly, in the first line |
| Reasoning | Why — grounded in the scored comparison, not restated from scratch |
| Sensitivity finding | Stable, or fragile and at what weighting it flips — always present, per `sensitivity-analysis.md` |
| Ruled-out options | Each one, with its specific cause: disqualified, never won under any plausible weighting, or won only under a weighting other than the stated one |
| Residual risks | What the recommended option still carries, even after winning |

### Residual risks are not optional

**Every design has open risk, including the winner.** A memo that
recommends an option and lists no risks reads as though the analysis
found none, which is a stronger claim than any real trade study supports.
Name what's still unresolved — an untested load case, a supplier not yet
qualified for the material, a tolerance close to demonstrated capability —
even when none of it changes the recommendation.
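
The five required sections can be checked mechanically before the memo
goes out. A minimal sketch, assuming the draft is held as a mapping from
section name to text; the function name, the placeholder list, and the
draft content are hypothetical.

```python
REQUIRED_SECTIONS = (
    "Recommendation",
    "Reasoning",
    "Sensitivity finding",
    "Ruled-out options",
    "Residual risks",
)

# Assumption: these entries count as leaving a section empty.
PLACEHOLDERS = {"", "none", "n/a", "tbd"}


def missing_sections(memo: dict[str, str]) -> list[str]:
    """List required sections that are absent or hold only a placeholder."""
    return [section for section in REQUIRED_SECTIONS
            if memo.get(section, "").strip().lower() in PLACEHOLDERS]


# Hypothetical draft: no sensitivity finding, and "None" given for risks.
draft = {
    "Recommendation": "Option B.",
    "Reasoning": "Highest weighted total among compliant options.",
    "Ruled-out options": "Option D: exceeds the envelope constraint.",
    "Residual risks": "None",
}
print(missing_sections(draft))  # ['Sensitivity finding', 'Residual risks']
```

A check like this catches an empty section, not a weak one. Whether the
listed risks are the real ones is still the engineer's call.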

---

## Ruled-out options get their cause, not just their absence

A reviewer scanning the memo should be able to tell **why** each option
was not recommended, without re-deriving the reason from the table:

- Disqualified — name the constraint.
- Never won under any plausible weighting — say so, per the sensitivity
  analysis.
- Won under some weightings but not the stated one — name where it does
  win, so a reviewer who weights things differently can see it wasn't
  ignored.

An option that simply disappears from the memo with no stated reason
invites the review to re-litigate a question this skill already answered.
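
The three causes can be sketched as one decision, with disqualification
checked first. This assumes the sensitivity analysis yields a winner for
each weighting it tested, including one labeled `"stated"`; the function
name, the weighting labels, and the results are hypothetical.

```python
def ruled_out_cause(option: str,
                    violations: dict[str, str],
                    winners: dict[str, str]) -> str:
    """Give the memo's cause line for an option that was not recommended.

    violations maps a disqualified option to the constraint it broke.
    winners maps a weighting label to the option that won under it.
    """
    if option in violations:
        return f"Disqualified: {violations[option]}"
    if winners["stated"] == option:  # assumed label for the stated weights
        raise ValueError(f"{option} won under the stated weighting")
    wins = [label for label, winner in winners.items() if winner == option]
    if not wins:
        return "Never won under any plausible weighting"
    return f"Wins under {', '.join(wins)}, but not the stated weighting"


# Hypothetical results: B is the recommendation.
violations = {"D": "exceeds the 400 mm envelope constraint at 412 mm"}
winners = {"stated": "B", "cost-heavy": "A", "mass-heavy": "B"}
for name in ("A", "C", "D"):
    print(f"{name}: {ruled_out_cause(name, violations, winners)}")
```

Every ruled-out option gets a cause line, so none can drop out of the memo
silently. "Never won" is only as strong as the range of weightings tested.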

---

## The comparison table, in a reviewable format

Options as rows, criteria as columns, each cell showing the raw score, the
normalized score, and — for the winning combination of weights — the
contribution to the total. The weighted total per option, ranked. Every
score's source cited per `matrix-and-scoring.md`.
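
A minimal sketch of that layout, assuming scores arrive already normalized
(higher is better), only compliant options are passed in, and a cell's
contribution is its weight times its normalized score. The `Score` type,
the cell format, and all data and source labels are hypothetical.

```python
from dataclasses import dataclass


@dataclass(frozen=True)
class Score:  # hypothetical shape, for illustration only
    raw: str
    normalized: float
    source: str


def comparison_table(weights: dict[str, float],
                     scores: dict[str, dict[str, Score]]) -> str:
    """Render a markdown table; cells read raw / normalized / contribution."""
    # Weighted total = sum of weight * normalized score.
    totals = {
        option: sum(w * cells[c].normalized for c, w in weights.items())
        for option, cells in scores.items()
    }
    header = ["Rank", "Option",
              *(f"{c} (w={w:.2f})" for c, w in weights.items()), "Total"]
    rows = [header, ["---"] * len(header)]
    ranked = sorted(totals, key=totals.get, reverse=True)
    for rank, option in enumerate(ranked, start=1):
        cells = []
        for criterion, w in weights.items():
            s = scores[option][criterion]
            cells.append(f"{s.raw} / {s.normalized:.2f} / "
                         f"{w * s.normalized:.2f} ({s.source})")
        rows.append([str(rank), option, *cells, f"{totals[option]:.2f}"])
    return "\n".join("| " + " | ".join(row) + " |" for row in rows)


# Hypothetical data.
weights = {"mass": 60, "cost": 40}
scores = {
    "A": {"mass": Score("2.6 kg", 0.5, "CAD model"),
          "cost": Score("$40", 1.0, "supplier quote")},
    "B": {"mass": Score("2.1 kg", 1.0, "CAD model"),
          "cost": Score("$48", 0.5, "supplier quote")},
}
table = comparison_table(weights, scores)
print(table)
```

Showing the contribution beside the raw value lets a reviewer check each
total by adding across the row.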

The memo follows the plant's trade study template, a controlled document
per `../../../shared/artifact-style.md`. If no template is on file, use a
plain neutral format and name the missing template. **A separate internal
comparison view may use the house artifact style**; the memo itself never
does. The header counts the scores by basis: *"14 analysis, 5 estimate,
6 judgment."*
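
The basis count can be tallied from the scores rather than typed by hand.
A minimal sketch, assuming each score carries exactly one of the three
basis labels; the function name is hypothetical.

```python
from collections import Counter

BASES = ("analysis", "estimate", "judgment")


def basis_header(score_bases: list[str]) -> str:
    """Count scores by basis, always reporting all three in fixed order."""
    counts = Counter(score_bases)
    unknown = set(counts) - set(BASES)
    if unknown:  # assumption: an unrecognized label is an error to fix
        raise ValueError(f"unrecognized basis: {sorted(unknown)}")
    return ", ".join(f"{counts[basis]} {basis}" for basis in BASES)


bases = ["analysis"] * 14 + ["estimate"] * 5 + ["judgment"] * 6
print(basis_header(bases))  # 14 analysis, 5 estimate, 6 judgment
```

A basis with no scores still prints as zero, so a study with no
analysis-backed scores says so in its header.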

---

## The bar the memo has to clear

**It should read like something an engineer would put their name on.**
It is not a summary of the arithmetic but a document that states a recommendation,
defends it with the evidence and the sensitivity finding, names what
didn't make it and why, and is honest about what's still unresolved. If it
reads like a printout of the scoring table with a sentence bolted on top,
it has not done the job this skill exists to do.
