# Loading the matrix, and scoring it honestly

---

## The matrix

Four parts, and the whole skill is built around them:

| Part | What it is |
|---|---|
| Criteria | What matters — cost, mass, manufacturability, lead time, stiffness, thermal performance, serviceability |
| Weights | How much each criterion matters, usually percentages summing to 100 |
| Options | The candidate designs — often the variants from `design-space-explore` |
| Scores | Each option rated against each criterion |
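
A minimal sketch of how the four parts could fit together, assuming the
weighted total is a plain weighted sum of normalized scores. The `Matrix`
class, its field names, and all values are hypothetical.

```python
from dataclasses import dataclass


@dataclass
class Matrix:
    """Hypothetical layout for the four parts of the matrix."""
    weights: dict[str, float]             # criterion -> percent; keys are the criteria
    options: list[str]                    # candidate designs
    scores: dict[tuple[str, str], float]  # (option, criterion) -> normalized score

    def weighted_total(self, option: str) -> float:
        # Assumption: total = sum(weight * score) / 100.
        # Direct indexing raises KeyError on an empty cell instead of using zero.
        return sum(
            weight * self.scores[(option, criterion)]
            for criterion, weight in self.weights.items()
        ) / 100


# Illustrative values only.
matrix = Matrix(
    weights={"cost": 60, "mass": 40},
    options=["A", "B"],
    scores={
        ("A", "cost"): 1.0, ("A", "mass"): 0.5,
        ("B", "cost"): 0.75, ("B", "mass"): 1.0,
    },
)

for name in matrix.options:
    print(f"{name}: {matrix.weighted_total(name):.2f}")
# A: 0.80
# B: 0.85
```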

---

## Validate before computing anything

**Weights must sum to 100.** Where they don't, **report it and stop; do
not normalize silently.** A total of 94 or 108 is either a typo or a
deliberate choice (such as a criterion left out on purpose), and silently
rescaling to 100 picks one reading without asking which was meant. Show
the total and ask.
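
One way to sketch the report-and-stop rule. The name `check_weights`, the
message wording, the `1e-6` tolerance, and the sample weights are
assumptions.

```python
import math


def check_weights(weights: dict[str, float]) -> None:
    """Hypothetical check: raise with the actual total, never rescale."""
    total = math.fsum(weights.values())
    # Assumed tolerance: absorbs floating-point noise, not rounding by the author.
    if not math.isclose(total, 100.0, abs_tol=1e-6):
        raise ValueError(
            f"Weights total {total:g}, not 100. Typo or intentional?"
        )


try:
    check_weights({"cost": 40, "mass": 30, "lead_time": 24})  # illustrative
except ValueError as err:
    print(err)
# Weights total 94, not 100. Typo or intentional?
```

With a tolerance this tight, three weights of 33.3 (total 99.9) are also
reported rather than accepted.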

**Every option must be scored against every criterion.** An empty cell is
a gap, not a zero. **Report the option and the criterion, and never impute
a value to fill it in.** Once it's in the table, a filled-in guess is
indistinguishable from a real score, and it will be weighted and ranked
exactly like one.
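
A small sketch of the gap check, assuming an empty cell arrives either as a
missing key or as `None`. The name `find_gaps` and the sample data are
hypothetical.

```python
from typing import Optional


def find_gaps(
    options: list[str],
    criteria: list[str],
    scores: dict[tuple[str, str], Optional[float]],
) -> list[tuple[str, str]]:
    """Hypothetical check: list every (option, criterion) pair with no score."""
    # "is None" keeps a real score of 0 from being reported as a gap.
    return [
        (option, criterion)
        for option in options
        for criterion in criteria
        if scores.get((option, criterion)) is None
    ]


# Illustrative data: A/mass is a real zero, B/cost is None, B/mass is absent.
scores = {("A", "cost"): 0.9, ("A", "mass"): 0.0, ("B", "cost"): None}
gaps = find_gaps(["A", "B"], ["cost", "mass"], scores)

for option, criterion in gaps:
    print(f"No score: option {option}, criterion {criterion}")
# No score: option B, criterion cost
# No score: option B, criterion mass
```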

---

## Cite every score to its source

A score with no citation is an assertion. For each cell:

- **From `design-space-explore`'s variant manifest**: cite the variant ID
  and the `properties` or `analysis_results` field the value came from.
- **From a simulation report or test data**: cite the document and the
  specific result within it. Every other skill in this plugin applies the
  same discipline to a derived number.
- **From engineering judgment**: say so explicitly. A judgment-based score
  is legitimate input, but it stops being legitimate the moment it's
  presented as though it came from analysis.
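
The three source types could be sketched as records that a score cannot be
built without. The class names and the citation wording are hypothetical;
`properties` and `analysis_results` come from the manifest description above,
and the variant ID `V-001` and the field `mass` come from the variant
manifest's worked example.

```python
from dataclasses import dataclass
from typing import Union


@dataclass(frozen=True)
class ManifestSource:
    variant_id: str
    section: str  # "properties" or "analysis_results"
    field: str

    def cite(self) -> str:
        return f"variant {self.variant_id}, {self.section}.{self.field}"


@dataclass(frozen=True)
class ReportSource:
    document: str
    result: str  # the specific result within the document

    def cite(self) -> str:
        return f"{self.document}, {self.result}"


@dataclass(frozen=True)
class JudgmentSource:
    person: str

    def cite(self) -> str:
        # The label is fixed so a rating cannot pass as analysis.
        return f"engineering judgment, {self.person}"


@dataclass(frozen=True)
class Score:
    value: float
    # No default: omitting the source raises TypeError at construction.
    source: Union[ManifestSource, ReportSource, JudgmentSource]


# Variant ID and field name from the manifest's worked example.
mass = Score(0.351, ManifestSource("V-001", "properties", "mass"))
machinability = Score(3, JudgmentSource("J. Okafor"))

print(mass.source.cite())           # variant V-001, properties.mass
print(machinability.source.cite())  # engineering judgment, J. Okafor
```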

---

## Normalize inconsistent scales, and show the work

Scores rarely arrive on one scale. One criterion might be rated 1–5 by an
engineer, another measured in raw units from a simulation, a third scored
1–10 by a different reviewer on a prior study.

**Normalize onto one comparable scale before weighting, and show the
normalization** — the raw value, the scale it came from, and the
normalized value side by side. A reviewer checking the math needs to see
both, or the weighted total is unverifiable even when it's correct.
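
A minimal sketch of the side-by-side display for rated criteria. It assumes
higher ratings are better and divides each rating by its scale maximum,
which is one possible convention rather than a prescribed one. The function
name and the ratings are hypothetical.

```python
def rating_row(criterion: str, raw: float, low: int, high: int) -> dict:
    """Hypothetical helper: keep raw value, scale, and normalized value together."""
    if not low <= raw <= high:
        raise ValueError(f"{criterion}: {raw} is outside {low}-{high}")
    return {
        "criterion": criterion,
        "raw": raw,
        "scale": f"{low}-{high}",
        # Assumed convention: rating divided by the top of its scale.
        "normalized": raw / high,
    }


# Illustrative ratings from two reviewers on different scales.
rows = [
    rating_row("manufacturability", 4, 1, 5),
    rating_row("serviceability", 7, 1, 10),
]

for row in rows:
    print("| {criterion} | {raw} | {scale} | {normalized:.2f} |".format(**row))
# | manufacturability | 4 | 1-5 | 0.80 |
# | serviceability | 7 | 1-10 | 0.70 |
```

The raw 7 looks larger than the raw 4, but on a common scale it is the
weaker rating, which is only checkable with the scale column shown.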

**The default method for a measured criterion is ratio normalization**, so
proportions survive: a lower-is-better criterion scores `best ÷ value`
(`best` is the lowest value among the options), and a higher-is-better
criterion scores `value ÷ best` (`best` is the highest). Name the method on
the table. **Do not use min-max with fewer than about four options**: it
maps the worst option to 0 and the best to 1 however small the gap between
them, and can flip the ranking on the same data. Use another method only
where the user asks, and say which.
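
A sketch of both methods on the same two options, to show the flip. The
function names, raw values, and weights are hypothetical, and the total is
assumed to be a weighted sum divided by 100.

```python
def ratio(raw: dict[str, float], lower_is_better: bool) -> dict[str, float]:
    """Ratio normalization: best / value or value / best."""
    # Assumed guard: ratios are only meaningful for positive values.
    if min(raw.values()) <= 0:
        raise ValueError("ratio normalization needs positive values")
    if lower_is_better:
        best = min(raw.values())
        return {k: best / v for k, v in raw.items()}
    best = max(raw.values())
    return {k: v / best for k, v in raw.items()}


def min_max(raw: dict[str, float], lower_is_better: bool) -> dict[str, float]:
    """Min-max normalization: worst maps to 0, best maps to 1."""
    low, high = min(raw.values()), max(raw.values())
    if low == high:
        return {k: 1.0 for k in raw}  # assumed handling of a tie
    if lower_is_better:
        return {k: (high - v) / (high - low) for k, v in raw.items()}
    return {k: (v - low) / (high - low) for k, v in raw.items()}


# Illustrative data: (weight, lower_is_better, raw values).
criteria = [
    (60, True, {"A": 0.351, "B": 0.355}),  # mass in kg, about 1% apart
    (40, True, {"A": 100.0, "B": 70.0}),   # cost, B is 30% cheaper
]


def totals(method) -> dict[str, float]:
    """Weighted total per option under the given normalization method."""
    result = {"A": 0.0, "B": 0.0}
    for weight, lower_is_better, raw in criteria:
        for option, score in method(raw, lower_is_better).items():
            result[option] += weight * score / 100
    return result


for method in (ratio, min_max):
    t = totals(method)
    print(f"{method.__name__}: A={t['A']:.3f} B={t['B']:.3f}")
# ratio: A=0.880 B=0.993
# min_max: A=0.600 B=0.400
```

Ratio normalization ranks B first, because a 4 g mass penalty costs it
little. Min-max treats that 4 g as the whole range and hands A the full 60
points. A lower-is-better value of zero (a defect rate of 0, say) has no
usable ratio, so this sketch raises instead of guessing.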

**Every score carries its basis**, one of three, shown per cell and counted in
the memo header:

| Basis | What it is | Example |
|---|---|---|
| `analysis` | A result from simulation, test or the manifest's `analysis_results` | FEA deflection 0.12 mm |
| `estimate` | Computed from model values by a stated formula, with its inputs | Stiffness scaled as t³ from `wall_thickness` |
| `judgment` | A person's rating | Machinability 3 of 5, J. Okafor |

An estimate is neither analysis nor opinion. Label it `estimate`, print the
formula and inputs beside it, and never let it be read as either.
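
A sketch of the per-cell label and the header count, reusing the table's
three examples. The `Cell` class, the label format, and the reference
values `k_ref` and `t_ref` are assumptions; `t` stands in for
`wall_thickness`.

```python
from collections import Counter
from dataclasses import dataclass, field

BASES = ("analysis", "estimate", "judgment")


@dataclass
class Cell:
    """Hypothetical score cell that always carries its basis."""
    value: float
    basis: str
    formula: str = ""
    inputs: dict[str, float] = field(default_factory=dict)

    def __post_init__(self) -> None:
        if self.basis not in BASES:
            raise ValueError(f"unknown basis: {self.basis}")
        # An estimate is rejected unless its formula and inputs come with it.
        if self.basis == "estimate" and not (self.formula and self.inputs):
            raise ValueError("an estimate needs its formula and inputs")

    def label(self) -> str:
        if self.basis != "estimate":
            return f"{self.value:.4g} [{self.basis}]"
        shown = ", ".join(f"{k}={v}" for k, v in self.inputs.items())
        return f"{self.value:.4g} [estimate: {self.formula}; {shown}]"


# Hypothetical inputs: reference stiffness and thickness, then new thickness.
k_ref, t_ref, t = 100.0, 2.0, 2.5
cells = [
    Cell(0.12, "analysis"),  # FEA deflection, mm
    Cell(
        k_ref * (t / t_ref) ** 3,
        "estimate",
        "k_ref * (t / t_ref)**3",
        {"k_ref": k_ref, "t_ref": t_ref, "t": t},
    ),
    Cell(3, "judgment"),  # machinability, 3 of 5
]

counts = Counter(cell.basis for cell in cells)
header = ", ".join(f"{counts[basis]} {basis}" for basis in BASES)

print(header)
print(cells[1].label())
# 1 analysis, 1 estimate, 1 judgment
# 195.3 [estimate: k_ref * (t / t_ref)**3; k_ref=100.0, t_ref=2.0, t=2.5]
```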

---

## Criterion direction — get this wrong and everything downstream is wrong

Every criterion is either:

- **Lower is better** — mass, cost, lead time, defect rate
- **Higher is better** — stiffness, first-pass yield, demonstrated margin

**State the direction explicitly, per criterion, before computing a single
weighted total.** This is not a formality. A cost criterion scored so that
the *higher* cost wins produces a table that looks completely normal: every
cell is populated, every total computes, and the ranking is internally
consistent. It also favors the most expensive option with full
confidence. Nothing about the arithmetic signals the error; only checking
the stated direction against what was actually computed catches it.

> *"Mass: lower is better, so a 0.351 kg variant scores higher than a
> 0.418 kg one on this criterion. Confirmed against the matrix header
> before computing totals."*

Say it plainly for every criterion, even the obvious ones. The failure mode
here is not confusion about which direction is correct. It's a scoring
convention entered backward in a spreadsheet cell and never checked again.
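
One possible form of that check, using the two masses from the quoted
example: compare the stated direction against the computed scores, pair by
pair. The name `direction_holds` and the option labels are hypothetical.

```python
from itertools import permutations


def direction_holds(
    raw: dict[str, float],
    scores: dict[str, float],
    lower_is_better: bool,
) -> bool:
    """Hypothetical check: a better raw value must always get a higher score."""
    for a, b in permutations(raw, 2):
        a_is_better = raw[a] < raw[b] if lower_is_better else raw[a] > raw[b]
        if a_is_better and scores[a] <= scores[b]:
            return False
    return True


mass_kg = {"A": 0.351, "B": 0.418}

# Correct for lower-is-better: best / value.
correct = {k: min(mass_kg.values()) / v for k, v in mass_kg.items()}
# Entered backward: value / best, as if heavier were better.
backward = {k: v / max(mass_kg.values()) for k, v in mass_kg.items()}

print(direction_holds(mass_kg, correct, lower_is_better=True))   # True
print(direction_holds(mass_kg, backward, lower_is_better=True))  # False
```

Both score sets contain the same two numbers, 1.00 and about 0.84, assigned
to opposite options, so neither looks wrong on its own. The check is only
useful if `lower_is_better` is read from the matrix header rather than from
the cell that drove the scoring.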
