# The sensitivity analysis — the most valuable part, and the most skipped

**This runs every time. It is never optional**, regardless of how confident
the ranking looks or how much time is left before the review.

---

## Why weights deserve suspicion

A weighted total looks objective. It is arithmetic on numbers someone
typed in, and one set of those numbers, the weights, is a judgment call
dressed up as a fact. Somebody in a room decided cost was 30% and mass was
25%, and a different reasonable person in the same room might have said
28% and 27%.

**If the ranking only holds at exactly the weights as typed, it isn't a
finding. It's an artifact of where the sliders happened to sit.** The
sensitivity analysis is what tells the two apart.
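
A minimal sketch of how little it can take. Only the 30/25 and 28/27 splits
between cost and mass come from the text; the options, the scores, the two
remaining criteria and their weights, and the `weighted_total` helper are
hypothetical, chosen to sit near a flip.

```python
# Hypothetical scores on a 0-10 scale (illustration only).
SCORES = {
    "A": {"cost": 8, "mass": 5, "manufacturability": 6, "reliability": 7},
    "B": {"cost": 5, "mass": 8, "manufacturability": 7, "reliability": 6},
}

# Weights in whole percent. Manufacturability and reliability are assumed.
AS_TYPED = {"cost": 30, "mass": 25, "manufacturability": 25, "reliability": 20}
OTHER_VIEW = {"cost": 28, "mass": 27, "manufacturability": 25, "reliability": 20}


def weighted_total(scores, weights):
    """Sum of score times weight, with weights given in percent."""
    return sum(weights[c] * scores[c] for c in weights) / 100


for weights in (AS_TYPED, OTHER_VIEW):
    print({name: weighted_total(s, weights) for name, s in SCORES.items()})
# {'A': 6.55, 'B': 6.45}
# {'A': 6.49, 'B': 6.51}
```

No score changed. Two points of weight moved from cost to mass, and the
winner moved with them.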

---

## What to compute

Vary the weights across a plausible range: not every mathematically
possible combination, but the range a reasonable reviewer would actually
consider. Keep the weights summing to 100% at every step, so raising one
always lowers the others. Then answer four questions:

### 1. Does the winner change?

Recompute the ranking at each weighting in the range. If the same option
wins throughout, that is a strong, defensible recommendation and the memo
should say so plainly.
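
One way to run that check, sketched as a one-at-a-time sweep of the cost
weight. It assumes the other weights rescale in proportion so the total
stays at 1, and that 25% to 35% is the plausible range. The scores, the
manufacturability and reliability weights, and the helper names are
hypothetical.

```python
# Hypothetical scores and weights (illustration only).
SCORES = {
    "A": {"cost": 8, "mass": 5, "manufacturability": 6, "reliability": 7},
    "B": {"cost": 5, "mass": 8, "manufacturability": 7, "reliability": 6},
    "C": {"cost": 6, "mass": 6, "manufacturability": 6, "reliability": 6},
}
WEIGHTS = {"cost": 0.30, "mass": 0.25, "manufacturability": 0.25, "reliability": 0.20}


def reweight(weights, criterion, new_weight):
    """Set one weight and rescale the rest proportionally (an assumption)."""
    scale = (1 - new_weight) / (1 - weights[criterion])
    return {
        c: new_weight if c == criterion else w * scale
        for c, w in weights.items()
    }


def winner(scores, weights):
    """Name of the option with the highest weighted total."""
    return max(scores, key=lambda o: sum(w * scores[o][c] for c, w in weights.items()))


# Assumed plausible range: cost weight from 25% to 35% in 1-point steps.
winners = {
    pct: winner(SCORES, reweight(WEIGHTS, "cost", pct / 100))
    for pct in range(25, 36)
}
stable = len(set(winners.values())) == 1
print(winners)
print("stable:", stable)  # stable: False
```

Proportional rescaling is one convention among several. Whichever rule the
study uses, the memo should state it, because it affects where a flip lands.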

### 2. At what weighting does it flip?

Where the winner does change, **name the specific weighting where it
flips** — not "the ranking is sensitive to weighting" as a vague caveat,
but the actual numbers.

> *"Option A wins at the stated weighting — cost 30%, mass 25%. It also
> wins everywhere cost stays above 27%. Below that, Option B takes it. The
> two are separated by 0.03 on the weighted total at the stated weighting,
> which is inside the flip zone, not clear of it."*

That is a materially more useful statement than "Option A wins, 6.8 to
6.5." The second number tells a reviewer nothing about how much to trust
the first.
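
The flip point need not come from a fine grid. Assuming the other weights
rescale proportionally, the gap between two options is linear in the weight
being varied, so the crossing can be solved directly. A minimal sketch, with
hypothetical scores, weights, and a hypothetical `flip_weight` helper (these
are not the numbers behind the quoted example):

```python
import math

# Hypothetical scores and weights (illustration only).
A = {"cost": 8, "mass": 5, "manufacturability": 6, "reliability": 7}
B = {"cost": 5, "mass": 8, "manufacturability": 7, "reliability": 6}
WEIGHTS = {"cost": 0.30, "mass": 0.25, "manufacturability": 0.25, "reliability": 0.20}


def flip_weight(a, b, weights, criterion):
    """Weight on `criterion` at which a and b tie, or None if they never cross.

    Assumes the other weights rescale proportionally, which gives
    gap(w) = w * lead_here + (1 - w) * lead_elsewhere.
    """
    lead_here = a[criterion] - b[criterion]
    # Weighted-average lead of a over b on every other criterion.
    lead_elsewhere = sum(
        w * (a[c] - b[c]) for c, w in weights.items() if c != criterion
    ) / (1 - weights[criterion])
    if math.isclose(lead_here, lead_elsewhere):
        return None  # constant gap, so the weight has no effect
    w_flip = lead_elsewhere / (lead_elsewhere - lead_here)
    return w_flip if 0 <= w_flip <= 1 else None


print(f"{flip_weight(A, B, WEIGHTS, 'cost'):.1%}")  # 27.6%
```

This compares one pair. With three or more options, check the leader against
each rival and report the crossing nearest the stated weight.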

### 3. Which criterion is the decision actually sensitive to?

Some criteria can have their weights moved across a wide range without
changing the outcome. One criterion
often decides everything. **Name it.** A decision that rests entirely on
the cost weighting is a different conversation from one that rests on
manufacturability, even if both currently point to the same option.
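
A sketch of one way to find it: move each weight in turn and record the
smallest shift that changes the winner. It assumes proportional rescaling of
the other weights and a plausible range of ±5 points; the scores, weights,
and helper names are hypothetical.

```python
# Hypothetical scores and weights (illustration only).
SCORES = {
    "A": {"cost": 8, "mass": 5, "manufacturability": 6, "reliability": 7},
    "B": {"cost": 5, "mass": 8, "manufacturability": 7, "reliability": 6},
}
WEIGHTS = {"cost": 0.30, "mass": 0.25, "manufacturability": 0.25, "reliability": 0.20}


def winner(scores, weights):
    """Name of the option with the highest weighted total."""
    return max(scores, key=lambda o: sum(w * scores[o][c] for c, w in weights.items()))


def smallest_flip(scores, weights, criterion, span=5):
    """Smallest signed shift, in points, that changes the winner, or None."""
    baseline = winner(scores, weights)
    for step in range(1, span + 1):  # span=5 is the assumed plausible range
        for shift in (-step, step):
            new_weight = weights[criterion] + shift / 100
            if not 0 <= new_weight <= 1:
                continue
            # Assumption: the other weights rescale proportionally.
            scale = (1 - new_weight) / (1 - weights[criterion])
            trial = {c: w * scale for c, w in weights.items()}
            trial[criterion] = new_weight
            if winner(scores, trial) != baseline:
                return shift
    return None


margins = {c: smallest_flip(SCORES, WEIGHTS, c) for c in WEIGHTS}
print(margins)
# {'cost': -3, 'mass': 3, 'manufacturability': None, 'reliability': None}
```

With these made-up scores the decision rests on the trade between cost and
mass, and the other two weights cannot flip it alone within the range.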

### 4. Is there an option that never wins under any plausible weighting?

**Say so.** An option that loses across the entire plausible range isn't a
close alternative. It is out of contention, and the memo can
recommend dropping it from further consideration rather than carrying it
forward as a hedge.
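
Moving one weight at a time can miss a combination that favors the trailing
option, so this sketch varies all the weights together on a grid. It assumes
±5 points per weight in 1-point steps and counts a tie for first as a win;
the scores, weights, and `never_wins` helper are hypothetical.

```python
from itertools import product

# Hypothetical scores, and weights in whole percent (illustration only).
SCORES = {
    "A": {"cost": 8, "mass": 5, "manufacturability": 6, "reliability": 7},
    "B": {"cost": 5, "mass": 8, "manufacturability": 7, "reliability": 6},
    "C": {"cost": 6, "mass": 6, "manufacturability": 6, "reliability": 6},
}
WEIGHTS = {"cost": 30, "mass": 25, "manufacturability": 25, "reliability": 20}


def never_wins(scores, weights, span=5):
    """Options that are never first, or tied for first, anywhere on the grid."""
    # span=5 is the assumed plausible range around each stated weight.
    ranges = [range(max(0, w - span), w + span + 1) for w in weights.values()]
    contenders = set()
    for combo in product(*ranges):
        if sum(combo) != 100:
            continue  # keep only weightings that sum to 100%
        totals = {
            option: sum(w * s[c] for c, w in zip(weights, combo))
            for option, s in scores.items()
        }
        best = max(totals.values())
        contenders.update(o for o, t in totals.items() if t == best)
    return set(scores) - contenders


print(never_wins(SCORES, WEIGHTS))  # {'C'}
```

Option C here beats A on mass and B on cost, so a column-by-column read of
the score table would not rule it out. The grid does.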

---

## When two options are within noise

Where the weighted totals sit closer together than the scores' own
precision can resolve (a 6.8 against a 6.7 built from inputs good to one
decimal place), **say so explicitly rather than presenting a false
winner.**

> *"Options B and C separate by 0.1 on a scale where the individual scores
> are only confident to about 0.3. That is not a distinguishable result.
> The recommendation below is based on [stated reason beyond the score],
> not on B's marginally higher total."*

A ranked table with two rows that differ inside their own noise floor is
technically ordered and practically meaningless, and presenting it as a
clean win is worse than saying it's a toss-up.
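
One way to put a number on the noise floor is to propagate the score
uncertainty through the weighted sum. This sketch uses the 0.1 gap and the
0.3 score confidence from the quoted example. The last two weights and the
helper name are hypothetical, and the root-sum-square figure assumes every
scoring error is independent and of the same size.

```python
import math

# Cost and mass as stated; the last two weights are hypothetical.
WEIGHTS = [0.30, 0.25, 0.25, 0.20]
SCORE_UNCERTAINTY = 0.3  # assumed to apply equally to every score


def gap_noise(weights, u):
    """Uncertainty on the gap between two totals: (root-sum-square, worst case)."""
    # Both options carry an error on every criterion, hence the factor of 2.
    rss = math.sqrt(2 * sum((w * u) ** 2 for w in weights))  # assumes independence
    worst = 2 * sum(w * u for w in weights)  # every error pushes the gap the same way
    return rss, worst


gap = 6.8 - 6.7
rss, worst = gap_noise(WEIGHTS, SCORE_UNCERTAINTY)
print(f"gap {gap:.2f}, noise {rss:.2f} to {worst:.2f}")  # gap 0.10, noise 0.21 to 0.60
print("distinguishable:", gap > rss)  # distinguishable: False
```

The gap fails even the more generous of the two bounds. When one person
scored every row, independence is doubtful and the worst case is the safer
comparison.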

---

## Report the finding even when it's boring

A sensitivity analysis that comes back "stable across the whole plausible
range, no flip found" is not a wasted step. It's the evidence that makes
the recommendation strong, and it belongs in the memo with the same prominence
as a finding that the decision is fragile. **The absence of sensitivity is
itself the finding**, and it's the one that lets a reviewer sign off
without re-running the numbers themselves.
